---
title: Academy
url: https://platform.claude.com/docs/en/api/organization/academy
---

# Academy

## Academy › Enrollments

### List Academy Enrollments

**GET** `/v1/organizations/academy/enrollments`

List the Academy Enrollments of the organization's members. Each enrollment shows one member's progress in one Claude Academy course.

The list includes only current members' enrollments that count toward the organization. An enrollment usually counts toward the organization that the member was signed in to when they enrolled. An enrollment can leave the list without notice, such as when a member leaves the organization or deletes their Claude Academy data.
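
Because an enrollment can leave the list without notice, one way to detect removals is to compare two snapshots of enrollment IDs. The following is a minimal sketch, assuming you save the `id` of every enrollment from a complete, unfiltered listing to a file, one per line. The function name `removed_enrollments` and the snapshot files are hypothetical and are not part of the API.

```bash
# Hypothetical helper: print IDs found in the previous snapshot but not in the current one.
# Assumption: each file holds one enrollment ID per line, from a complete, unfiltered listing.
removed_enrollments() {
  previous=$1
  current=$2
  # -F matches fixed strings, -x matches whole lines, -v prints the lines that do not match.
  # grep exits with 1 when it prints nothing, which here means no enrollment was removed.
  grep -Fxv -f "$current" "$previous" || [ $? -eq 1 ]
}
```

For example, `removed_enrollments yesterday.txt today.txt` prints the IDs to drop from a local copy.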

**Accepted credentials:** an Admin API key with the `read:academy` scope.

This endpoint is available to Claude Enterprise organizations only. It is not available to Claude Platform (Claude Console) organizations, or to organizations with HIPAA readiness enabled.

#### Query parameters

- `limit: optional number`

  Number of items to return per page.

  Defaults to `20`. Ranges from `1` to `1000`.

  default: 20, minimum: 1, maximum: 1000

- `order: optional "asc" or "desc"`

  Sort direction. Defaults to `desc`, newest first.

  default: desc

  - `"asc"`

  - `"desc"`

- `order_by: optional "created_at" or "updated_at"`

  Timestamp field to sort by. Defaults to `created_at`. Enrollments with the same timestamp are sorted by `id`.

  default: created_at

  - `"created_at"`

  - `"updated_at"`

- `page: optional string`

  Set to the `next_page` token from the previous response to retrieve the next page.

  minLength: 1, maxLength: 1024

- `"updated_at[gt]": optional string`

  Return enrollments whose `updated_at` is after this RFC 3339 timestamp. Also set `order_by=updated_at`. You can combine `[gte]`, `[gt]`, `[lte]` and `[lt]`. `[gte]` and `[gt]` also return enrollments updated slightly before the timestamp.

  format: date-time

- `"updated_at[gte]": optional string`

  Return enrollments whose `updated_at` is at or after this RFC 3339 timestamp. Also set `order_by=updated_at`. You can combine `[gte]`, `[gt]`, `[lte]` and `[lt]`. `[gte]` and `[gt]` also return enrollments updated slightly before the timestamp.

  format: date-time

- `"updated_at[lt]": optional string`

  Return enrollments whose `updated_at` is before this RFC 3339 timestamp. Also set `order_by=updated_at`. You can combine `[gte]`, `[gt]`, `[lte]` and `[lt]`. `[gte]` and `[gt]` also return enrollments updated slightly before the timestamp.

  format: date-time

- `"updated_at[lte]": optional string`

  Return enrollments whose `updated_at` is at or before this RFC 3339 timestamp. Also set `order_by=updated_at`. You can combine `[gte]`, `[gt]`, `[lte]` and `[lt]`. `[gte]` and `[gt]` also return enrollments updated slightly before the timestamp.

  format: date-time
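
The `updated_at` filters above can be combined to request one time window. The following is a minimal sketch that fetches the first page of such a window, oldest first. The function name `list_updated_between` is hypothetical, and the sketch assumes that `ANTHROPIC_API_KEY` holds an Admin API key with the `read:academy` scope and that the server accepts literal brackets in parameter names.

```bash
# Hypothetical helper: fetch the first page of enrollments updated from $1 up to, but not including, $2.
# Assumptions: ANTHROPIC_API_KEY holds an Admin API key with the read:academy scope,
# and the server accepts literal brackets in parameter names.
list_updated_between() {
  # --get sends the data as a query string, and --globoff turns off curl's URL globbing.
  # --data-urlencode encodes each value, such as the "+" in a UTC offset.
  curl --silent --show-error --fail --get --globoff \
    https://api.anthropic.com/v1/organizations/academy/enrollments \
    -H 'anthropic-version: 2026-10-21' \
    -H "Authorization: Bearer $ANTHROPIC_API_KEY" \
    --data-urlencode 'order_by=updated_at' \
    --data-urlencode 'order=asc' \
    --data-urlencode "updated_at[gte]=$1" \
    --data-urlencode "updated_at[lt]=$2"
}
```

For example, call `list_updated_between 2026-12-01T00:00:00Z 2026-12-09T00:00:00Z`. Because `[gte]` also returns enrollments updated slightly before the lower bound, adjacent windows can overlap. Storing results keyed by `id` is one way to keep the repeats harmless.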

#### Headers

- `"anthropic-version": optional string`

  The version of the Claude API you want to use.

  Read more about [versioning and our version history](https://platform.claude.com/docs/en/api/versioning?sdk=http).

#### Returns

- `data: array of AcademyEnrollment`

  - `type: "academy_enrollment"`

    default: academy_enrollment

  - `id: string`

    Tagged ID of the enrollment (`acen_` prefix).

  - `actor: AcademyEnrollmentActor`

    The member this enrollment belongs to. Check `type` before reading the other fields, because new types may be added.

    - `AcademyEnrollmentUserActor object`

      The member this enrollment belongs to.

      - `type: "user_actor"`

        default: user_actor

      - `email_address: string or null`

        The member's email address; null when the member has no verified address.

      - `user_id: string`

        Tagged ID of the user (`user_` prefix).

  - `badge_issued_at: string or null`

    RFC 3339 timestamp of when the member's badge for the course was issued; null while the member has no badge.

    format: date-time

  - `course_id: string`

    ID of the course (`acco_` prefix).

  - `course_title: string or null`

    The course's current title, in English; null when the course is no longer offered to the organization.

  - `created_at: string`

    RFC 3339 timestamp of when the member first enrolled.

    format: date-time

  - `status: AcademyEnrollmentStatus`

    The member's progress in the course. Treat a `type` that you do not recognize as not completed.

    - `AcademyEnrollmentEnrolledStatus object`

      The member has enrolled.

      - `type: "enrolled"`

        default: enrolled

    - `AcademyEnrollmentInProgressStatus object`

      The member has started a lesson.

      - `type: "in_progress"`

        default: in_progress

    - `AcademyEnrollmentCompletedStatus object`

      The member has completed the course.

      - `type: "completed"`

        default: completed

      - `completed_at: string or null`

        RFC 3339 timestamp of when the member completed the course; null when the date is not known.

        format: date-time

    - `AcademyEnrollmentWithdrawnStatus object`

      The member has withdrawn from the course.

      - `type: "withdrawn"`

        default: withdrawn

  - `updated_at: string`

    RFC 3339 timestamp of the latest of three events: Claude Academy recording the enrollment, the last change to `status` or `badge_issued_at`, and the member moving the enrollment to this organization.

    format: date-time

- `next_page: string or null`

  Token to provide as `page` in the next request to retrieve the next page of data.
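
The `next_page` token and the `page` parameter together form a paging loop. The following is a minimal sketch, assuming that a null `next_page` marks the last page and that tokens contain no quote characters. The function name `list_all_pages` is hypothetical.

```bash
# Hypothetical helper: print the response body of every page in order.
# Assumptions: a null next_page marks the last page, and tokens contain no quote characters.
list_all_pages() {
  page=''
  while :; do
    # Rebuild the query arguments, adding "page" only after the first request.
    set -- --data-urlencode 'limit=1000'
    if [ -n "$page" ]; then
      set -- "$@" --data-urlencode "page=$page"
    fi

    # Stop with an error if the request fails.
    body=$(curl --silent --show-error --fail --get \
      https://api.anthropic.com/v1/organizations/academy/enrollments \
      -H 'anthropic-version: 2026-10-21' \
      -H "Authorization: Bearer $ANTHROPIC_API_KEY" \
      "$@") || return 1
    printf '%s\n' "$body"

    # Extract a string token; a null value does not match and leaves page empty.
    page=$(printf '%s\n' "$body" | sed -n 's/.*"next_page": *"\([^"]*\)".*/\1/p')
    [ -n "$page" ] || break
  done
}
```

The sketch uses `sed` only to avoid an extra dependency. A JSON parser is the safer choice in production code.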

#### Example

```bash
curl https://api.anthropic.com/v1/organizations/academy/enrollments \
    -H 'anthropic-version: 2026-10-21' \
    -H "Authorization: Bearer $ANTHROPIC_API_KEY"
```

##### Response (200)

```json
{
  "data": [
    {
      "id": "acen_01HXYZABCDEFGH",
      "actor": {
        "email_address": "user@example.com",
        "type": "user_actor",
        "user_id": "user_01WxYzAbCdEfGhJkMnPqRsTu"
      },
      "badge_issued_at": "2026-12-08T18:04:10Z",
      "course_id": "acco_tk9do23ky8ac",
      "course_title": "Claude Code 101",
      "created_at": "2026-12-03T16:20:00Z",
      "status": {
        "type": "enrolled"
      },
      "type": "academy_enrollment",
      "updated_at": "2026-12-08T18:04:10Z"
    }
  ],
  "next_page": "next_page"
}
```
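
A response like this one has several nullable fields and two fields, `actor` and `status`, whose `type` must be checked. The following is a minimal sketch of handling them, assuming `jq` is installed. The function name `summarize_enrollments`, the fallback values and the output labels are illustrative choices, not part of the API.

```bash
# Hypothetical helper: read one response body on stdin and print one tab-separated
# row per enrollment (member, course, completion). Assumption: jq is installed.
summarize_enrollments() {
  jq -r '
    .data[]
    | [
        # Read user fields only for the known actor type; email_address may be null.
        (if .actor.type == "user_actor"
         then (.actor.email_address // .actor.user_id)
         else "unknown actor" end),
        # course_title is null when the course is no longer offered.
        (.course_title // .course_id),
        # Any other status type, including an unrecognized one, is not completed.
        (if .status.type == "completed" then "completed" else "not completed" end)
      ]
    | @tsv'
}
```

For the response above, the row holds `user@example.com`, `Claude Code 101` and `not completed`.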