---
title: Add a Telemetry Destination Workspace
url: https://platform.claude.com/docs/en/api/organization/telemetry_destinations/workspaces/add
---

# Add a Telemetry Destination Workspace

**POST** `/v1/organizations/telemetry_destinations/{destination_id}/workspaces/{workspace_id}`

Add one workspace to a destination's workspace list.

The effect depends on the destination's `workspaces.type`. Under `include`, the workspace's spans start going to the destination. Under `exclude`, they stop. A list holds at most 1,000 workspaces.
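
The same list entry has opposite effects under the two types, which a small local model can make concrete. This is a minimal sketch, not API behavior: `covers` is a hypothetical helper, the workspace IDs are placeholders, and it assumes that unlisted workspaces are not covered under `include` and are covered under `exclude`.

```bash
# Hypothetical helper, not part of the API.
# Usage: covers TYPE WORKSPACE_ID [LISTED_ID...]
# Succeeds if the destination would receive the workspace's spans.
covers() {
  list_type=$1
  ws=$2
  shift 2

  # Check whether the workspace appears among the listed IDs.
  listed=no
  for id in "$@"; do
    if [ "$id" = "$ws" ]; then listed=yes; fi
  done

  # Assumption: include covers only listed workspaces, exclude covers only unlisted ones.
  case $list_type in
    include) [ "$listed" = yes ] ;;
    exclude) [ "$listed" = no ] ;;
    *) return 2 ;;
  esac
}

# wrkspc_a is a placeholder ID that is on the list in both calls.
covers include wrkspc_a wrkspc_a && echo "include: spans sent"
covers exclude wrkspc_a wrkspc_a || echo "exclude: spans not sent"
```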

Adding a workspace that is already on the list changes nothing and returns the existing entry. You can't add an archived workspace that isn't already on the list. A destination whose `workspaces.type` is `all` has no list, so the API returns 400. To change which workspaces such a destination covers, update its `workspaces` field.
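
A script can branch on the status code to tell these outcomes apart. This is a minimal sketch: `add_workspace` is a hypothetical wrapper, and it assumes a repeated add returns 200 like a first add. It treats `workspaces.type` being `all` as one possible cause of a 400, not the only one.

```bash
# Hypothetical wrapper around this endpoint, not part of any SDK or CLI.
# Usage: add_workspace DESTINATION_ID WORKSPACE_ID
add_workspace() {
  # Discard the body and capture only the HTTP status code.
  code=$(curl -sS -o /dev/null -w '%{http_code}' -X POST \
    "https://api.anthropic.com/v1/organizations/telemetry_destinations/$1/workspaces/$2" \
    -H 'Content-Length: 0' \
    -H 'anthropic-version: 2026-10-21' \
    -H "Authorization: Bearer $ANTHROPIC_API_KEY") || return 1

  case $code in
    # Assumption: a workspace that was already listed also returns 200.
    200) echo "$2: on the list" ;;
    400) echo "$2: rejected (400), check whether workspaces.type is all" >&2; return 1 ;;
    *) echo "$2: unexpected status $code" >&2; return 1 ;;
  esac
}
```

Because a repeated add changes nothing, rerunning `add_workspace "$DESTINATION_ID" "$WORKSPACE_ID"` after a network failure should be safe.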

See the [OpenTelemetry export guide](https://platform.claude.com/docs/en/manage-claude/opentelemetry/api?sdk=http#choose-workspaces-for-a-destination) to learn more about choosing workspaces for a destination.

## Path parameters

- `destination_id: string`

  ID of the destination (`tdst_...`).

- `workspace_id: string`

  ID of the workspace to add (`wrkspc_...`).
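
Both IDs go in the path, so swapped arguments are an easy mistake. A minimal sketch that checks the prefixes before building the path, assuming IDs always start with `tdst_` and `wrkspc_`. The `workspace_path` helper and the example IDs are hypothetical.

```bash
# Hypothetical helper: prints the request path, or fails on an unexpected prefix.
# Usage: workspace_path DESTINATION_ID WORKSPACE_ID
workspace_path() {
  # Assumption: destination IDs start with tdst_ and workspace IDs with wrkspc_.
  case $1 in
    tdst_?*) ;;
    *) echo "not a destination ID: $1" >&2; return 1 ;;
  esac
  case $2 in
    wrkspc_?*) ;;
    *) echo "not a workspace ID: $2" >&2; return 1 ;;
  esac
  printf '/v1/organizations/telemetry_destinations/%s/workspaces/%s\n' "$1" "$2"
}

# Placeholder IDs for illustration.
workspace_path tdst_example wrkspc_example
# /v1/organizations/telemetry_destinations/tdst_example/workspaces/wrkspc_example
```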

## Headers

- `"anthropic-version": optional string`

  The version of the Claude API you want to use.

  Read more about [versioning and our version history](https://platform.claude.com/docs/en/api/versioning?sdk=http).

## Returns

- `TelemetryDestinationWorkspace object`

  A workspace on a telemetry destination's workspace list.

  Under `include`, the destination covers the workspace. Under `exclude`, the destination covers every workspace that isn't on the list, so it doesn't cover this one. The entry doesn't have an `id`; its `telemetry_destination_id` and `workspace_id` together identify it.

  - `type: "telemetry_destination_workspace"`

  - `created_at: string`

    Time the workspace was added to the list.

    format: date-time

  - `telemetry_destination_id: string`

    ID of the telemetry destination (`tdst_...`).

  - `workspace_id: string`

    ID of the workspace (`wrkspc_...`).
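
Since the entry has no `id`, a client that stores entries can key them on the two IDs. This is a minimal sketch: `field` and `entry_key` are hypothetical helpers, the IDs are placeholders, and the `/` separator is an arbitrary choice that assumes neither ID contains a slash.

```bash
# Hypothetical helper: prints one string field from a single flat JSON object.
# Usage: field NAME JSON
field() {
  printf '%s\n' "$2" | sed -n "s/.*\"$1\": *\"\([^\"]*\)\".*/\1/p"
}

# Hypothetical helper: joins the two identifying fields into one key.
# Assumption: neither ID contains a slash.
entry_key() {
  printf '%s/%s\n' "$(field telemetry_destination_id "$1")" "$(field workspace_id "$1")"
}

# Placeholder entry with the documented fields.
entry='{
  "created_at": "2019-12-27T18:11:19.117Z",
  "telemetry_destination_id": "tdst_example",
  "type": "telemetry_destination_workspace",
  "workspace_id": "wrkspc_example"
}'

entry_key "$entry"
# tdst_example/wrkspc_example
```

The `sed` pattern keeps the sketch free of extra dependencies and only suits a flat object like this one. A JSON parser such as `jq` is sturdier for anything more complex.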

## Example

```bash
curl "https://api.anthropic.com/v1/organizations/telemetry_destinations/$DESTINATION_ID/workspaces/$WORKSPACE_ID" \
    -X POST \
    -H 'Content-Length: 0' \
    -H 'anthropic-version: 2026-10-21' \
    -H "Authorization: Bearer $ANTHROPIC_API_KEY"
```

### Response (200)

```json
{
  "created_at": "2019-12-27T18:11:19.117Z",
  "telemetry_destination_id": "telemetry_destination_id",
  "type": "telemetry_destination_workspace",
  "workspace_id": "workspace_id"
}
```

## Example (Claude Platform on AWS)

```bash
curl "https://aws-external-anthropic.$AWS_REGION.api.aws/v1/organizations/telemetry_destinations/$DESTINATION_ID/workspaces/$WORKSPACE_ID" \
    -X POST \
    -H 'anthropic-version: 2026-10-21' \
    --aws-sigv4 "aws:amz:$AWS_REGION:aws-external-anthropic" \
    --user "$AWS_ACCESS_KEY_ID:$AWS_SECRET_ACCESS_KEY" \
    -H "x-amz-security-token: $AWS_SESSION_TOKEN" \
    -H "anthropic-workspace-id: $ANTHROPIC_AWS_WORKSPACE_ID"
```

## Example (Google Cloud, Anthropic managed)

```bash
curl "https://claude.googleapis.com/v1/projects/$ANTHROPIC_GOOGLE_CLOUD_PROJECT/locations/global/claudeOrganization/invoke/v1/organizations/telemetry_destinations/$DESTINATION_ID/workspaces/$WORKSPACE_ID" \
    -X POST \
    -H 'Content-Length: 0' \
    -H 'anthropic-version: 2026-10-21' \
    -H "Authorization: Bearer $(gcloud auth application-default print-access-token)"
```