---
title: Add Federation Rule Workspace
url: https://platform.claude.com/docs/en/api/organization/federation/rules/workspaces/add
---

# Add Federation Rule Workspace

**POST** `/v1/organizations/federation_rules/{federation_rule_id}/workspaces`

**Requires an OAuth access token with the `org:admin` scope**, from `ant auth login --scope org:admin` or a workload identity federation rule; Admin API keys are not accepted. See [Manage WIF with the Admin API](https://platform.claude.com/docs/en/manage-claude/wif-admin-api?sdk=http).

Enable a federation rule for a workspace.

This call is idempotent: enabling a rule that is already enabled for the
workspace returns the existing enablement. The rule and the workspace must
both belong to your organization, and archived rules are rejected with
HTTP 400.

Enablement does not check whether the rule's target service account is a
member of the workspace. The check happens later: token exchange into the
workspace is rejected unless the target is a member. The target is
implicitly a member of the default workspace.

With an OAuth token, you can manage rules whose `oauth_scope` is
`workspace:developer` or `workspace:inference`. For other scopes, you may
need a Console session. See
[Permissions and constraints](https://platform.claude.com/docs/en/manage-claude/wif-admin-api?sdk=http#permissions-and-constraints).
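
The scope and membership rules above can be restated as local preflight checks. This is a minimal sketch: both function names and the `yes`/`no` arguments are hypothetical, it makes no API calls, and the server remains the authority on what is allowed.

```bash
# Hypothetical helper: succeeds when the rule's oauth_scope is one that
# an OAuth token can manage. Other scopes may need a Console session.
oauth_can_manage_scope() {
  case "$1" in
    workspace:developer | workspace:inference) return 0 ;;
    *) return 1 ;;
  esac
}

# Hypothetical helper: succeeds when the membership requirement for
# token exchange is met.
#   $1: "yes" if the workspace is the default workspace
#   $2: "yes" if the target service account is an explicit member
membership_allows_exchange() {
  [ "$1" = yes ] || [ "$2" = yes ]
}
```

The second check is worth running separately because a successful enablement says nothing about membership.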

## Path parameters

- `federation_rule_id: string`

  ID of the federation rule to enable.

## Headers

- `"anthropic-version": optional string`

  The version of the Claude API you want to use.

  Read more about [versioning and our version history](https://platform.claude.com/docs/en/api/versioning?sdk=http).

## Body parameters

- `workspace_id: string`

  Tagged ID of the workspace to enable this rule for.
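
The rule ID goes in the path and the workspace ID goes in the body. A minimal sketch of building both follows; the helper names are hypothetical.

```bash
# Hypothetical helper: prints the endpoint URL for a federation rule ID.
enable_url() {
  printf 'https://api.anthropic.com/v1/organizations/federation_rules/%s/workspaces\n' "$1"
}

# Hypothetical helper: prints the JSON request body for a workspace ID.
enable_body() {
  printf '{"workspace_id": "%s"}\n' "$1"
}
```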

## Returns

- `FederationRuleWorkspace object`

  - `type: "federation_rule_workspace"`

    default: federation_rule_workspace

  - `created_at: string`

    When this workspace was enabled for the rule.

    format: date-time

  - `created_by_actor_id: string or null`

    Tagged ID (`user_...` or `svac_...`) of the actor that enabled this workspace for the rule, if known.

  - `federation_rule_id: string`

    Tagged ID of the federation rule.

  - `workspace_id: string`

    Tagged ID of the workspace this rule is enabled for.

  - `workspace_name: string or null`

    Workspace display name. Populated when listing; null in the enable response.
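
Two of these fields are nullable, so callers should handle missing values. One way to read the object, assuming flat JSON with no escaped quotes in its values, is sketched here; both helper names and the summary format are hypothetical.

```bash
# Hypothetical helper: reads JSON on stdin and prints the string value of
# key $1. Prints nothing when the value is null or the key is absent.
# Assumption: flat object, no escaped quotes inside values.
json_string_field() {
  sed -n "s/.*\"$1\"[[:space:]]*:[[:space:]]*\"\([^\"]*\)\".*/\1/p"
}

# Hypothetical helper: prints a one-line summary of the object in $1.
summarize_enablement() {
  rule=$(printf '%s\n' "$1" | json_string_field federation_rule_id)
  workspace=$(printf '%s\n' "$1" | json_string_field workspace_id)
  actor=$(printf '%s\n' "$1" | json_string_field created_by_actor_id)
  # created_by_actor_id may be null, so fall back to "unknown".
  printf '%s enabled for %s by %s\n' "$rule" "$workspace" "${actor:-unknown}"
}
```

The summary uses `workspace_id` rather than `workspace_name` because the name is null in the enable response. A real JSON parser such as `jq` is a safer choice outside a quick script.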

## Errors

Any method can also return the general [HTTP errors](https://platform.claude.com/docs/en/api/errors?sdk=http).

Each code below is the value of `error.details.error_code` in the response body.

- `sandbox_egress_restricted` (HTTP status 403)

  The request came from a Claude sandbox with restricted network access, and such sandboxes cannot call this endpoint. Send the request from outside the sandbox, or from a sandbox with unrestricted network access.
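
A caller can branch on the HTTP status together with the error code. This is a minimal sketch: the helper name and messages are hypothetical, and it assumes `error_code` appears at most once in the response body.

```bash
# Hypothetical helper: prints a hint for a failed request.
#   $1: HTTP status code
#   $2: response body
describe_failure() {
  # Assumption: "error_code" occurs at most once in the body.
  code=$(printf '%s\n' "$2" |
    sed -n 's/.*"error_code"[[:space:]]*:[[:space:]]*"\([^"]*\)".*/\1/p')
  case "$1:$code" in
    403:sandbox_egress_restricted)
      echo "resend from outside the restricted sandbox" ;;
    400:*)
      # An archived rule is one documented cause of 400, not the only one.
      echo "bad request: check whether the rule is archived" ;;
    *)
      echo "HTTP $1${code:+ ($code)}: see the general HTTP errors" ;;
  esac
}
```

Matching on both values avoids treating every 403 as a sandbox restriction.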

## Example

```bash
curl https://api.anthropic.com/v1/organizations/federation_rules/$FEDERATION_RULE_ID/workspaces \
    -H 'Content-Type: application/json' \
    -H 'anthropic-version: 2026-10-21' \
    -H "Authorization: Bearer $ANTHROPIC_API_KEY" \
    -d '{
          "workspace_id": "wrkspc_01AbCdEfGhJkLmNpQrStUvWx"
        }'
```

### Response (200)

```json
{
  "created_at": "2024-10-30T23:58:27.427722Z",
  "created_by_actor_id": "created_by_actor_id",
  "federation_rule_id": "federation_rule_id",
  "type": "federation_rule_workspace",
  "workspace_id": "workspace_id",
  "workspace_name": "workspace_name"
}
```
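
Because the call is idempotent, it should be safe to retry and to rerun over a list of workspaces. A minimal sketch follows; the function name and the retry count are assumptions, and `--fail-with-body` needs curl 7.76.0 or later.

```bash
# Hypothetical helper: enables rule $1 for each remaining workspace ID.
# ANTHROPIC_API_KEY holds an org:admin OAuth access token.
enable_rule_for_workspaces() {
  rule_id=$1
  shift
  for workspace_id in "$@"; do
    # --retry repeats the request on transient errors such as timeouts;
    # --fail-with-body exits nonzero on HTTP errors but keeps the body.
    curl -sS --fail-with-body --retry 3 \
      "https://api.anthropic.com/v1/organizations/federation_rules/$rule_id/workspaces" \
      -H 'Content-Type: application/json' \
      -H 'anthropic-version: 2026-10-21' \
      -H "Authorization: Bearer $ANTHROPIC_API_KEY" \
      -d "{\"workspace_id\": \"$workspace_id\"}" || return 1
  done
}

# Usage:
#   enable_rule_for_workspaces "$FEDERATION_RULE_ID" wrkspc_01AbCdEfGhJkLmNpQrStUvWx
```

The loop stops at the first failure; rerunning it returns the existing enablement for workspaces that already succeeded.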