---
title: Add RBAC Group Member
url: https://platform.claude.com/docs/en/api/organization/rbac_groups/members/add
---

# Add RBAC Group Member

**POST** `/v1/organizations/rbac_groups/{rbac_group_id}/members`

Add a User to an RBAC Group. Membership of groups provisioned by an identity provider (source type `"scim"`) cannot be modified via the API.

The RBAC Groups API is available to Claude Enterprise organizations only.

## Path parameters

- `rbac_group_id: string`

  ID of the RBAC Group.

## Headers

- `"anthropic-version": optional string`

  The version of the Claude API you want to use.

  For the versioning policy and version history, see [Versioning](https://platform.claude.com/docs/en/api/versioning?sdk=http).

## Body parameters

- `user_id: string`

  ID of the User.

## Returns

- `RBACGroupMember object`

  - `type: "rbac_group_member"`

    Object type.

    For RBAC Group Members, this is always `"rbac_group_member"`.

    default: rbac_group_member

  - `created_at: string`

    RFC 3339 timestamp of when the User was added to the RBAC Group.

    format: date-time

  - `email: string`

    Email of the User.

  - `rbac_group_id: string`

    ID of the RBAC Group.

  - `user_id: string`

    ID of the User.
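
A script may want to confirm that the returned object describes the membership it asked for. This is a minimal sketch of that check. The helpers `member_field` and `is_expected_member` are hypothetical names, and the `sed` extraction assumes a flat object whose string values contain no escaped quotes.

```bash
# Hypothetical helper: print one string field of a flat JSON object read from stdin.
# Assumption: values contain no escaped double quotes.
member_field() {
  tr -d '\n' | sed -n "s/.*\"$1\"[[:space:]]*:[[:space:]]*\"\([^\"]*\)\".*/\1/p"
}

# Hypothetical helper: succeed only if the response is an RBAC Group Member
# object for the given group ID and user ID.
is_expected_member() {
  local response="$1" group_id="$2" user_id="$3"
  [ "$(printf '%s' "$response" | member_field type)" = "rbac_group_member" ] &&
    [ "$(printf '%s' "$response" | member_field rbac_group_id)" = "$group_id" ] &&
    [ "$(printf '%s' "$response" | member_field user_id)" = "$user_id" ]
}
```

The `sed` approach avoids extra dependencies. A real JSON parser such as `jq` is the safer choice when one is available.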

## Errors

Each code below is the value of `error.details.error_code` in the response body.

In addition to these codes, any method can return the general [HTTP errors](https://platform.claude.com/docs/en/api/errors?sdk=http).

- `rbac_group_grants_owner_access` (HTTP status 400)

  A role attached to an RBAC Group in the request grants owner access, so this API does not add members to that group (directly or through an invite), remove its members, or delete it. Make the change in the organization's admin settings in Claude.

- `rbac_group_owner_access_unconfirmed` (HTTP status 400)

  The API could not finish checking whether an RBAC Group in the request grants owner access, so it made no change. Retrying the same request will not help. Make the change in the organization's admin settings in Claude.

- `sandbox_egress_restricted` (HTTP status 403)

  The request came from a Claude sandbox with restricted network access, and such sandboxes are not allowed to make this request. Send it from outside the sandbox, or from a sandbox with unrestricted network access.
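
The codes above can be mapped to a next step for whoever runs the request. This is one possible sketch: `explain_member_error` and its messages are hypothetical, and the `sed` extraction assumes `error_code` appears at most once in the body.

```bash
# Hypothetical helper: read an error response body on stdin and print a suggested next step.
# Assumption: "error_code" appears at most once, at error.details.error_code.
explain_member_error() {
  local code
  code=$(tr -d '\n' | sed -n 's/.*"error_code"[[:space:]]*:[[:space:]]*"\([^"]*\)".*/\1/p')
  case "$code" in
    rbac_group_grants_owner_access | rbac_group_owner_access_unconfirmed)
      # Both owner-access codes (HTTP 400) point to the admin settings.
      echo "Make this change in the organization's admin settings in Claude."
      ;;
    sandbox_egress_restricted)
      # HTTP 403: the problem is where the request was sent from.
      echo "Resend from outside the sandbox or from one with unrestricted network access."
      ;;
    *)
      # No code, or a code not listed for this endpoint.
      echo "Check the general HTTP errors."
      ;;
  esac
}
```

Branching on `error_code` rather than on the HTTP status keeps these cases separate from other errors that may share the same status.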

## Example

```bash
# Set RBAC_GROUP_ID and ANTHROPIC_API_KEY first. With -d, curl sends a POST request.
curl "https://api.anthropic.com/v1/organizations/rbac_groups/$RBAC_GROUP_ID/members" \
    -H 'Content-Type: application/json' \
    -H 'anthropic-version: 2026-10-21' \
    -H "Authorization: Bearer $ANTHROPIC_API_KEY" \
    -d '{
          "user_id": "user_01WxYzAbCdEfGhJkMnPqRsTu"
        }'
```

### Response (200)

```json
{
  "created_at": "2024-10-30T23:58:27.427722Z",
  "email": "user@example.com",
  "rbac_group_id": "rbac_group_012rppKaSVsmTo6NqRDXQXNF",
  "type": "rbac_group_member",
  "user_id": "user_01WxYzAbCdEfGhJkMnPqRsTu"
}
```
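
The request body takes a single `user_id`, so adding several Users means one request each. This is a minimal sketch of such a loop, reusing the URL and headers from the example. The function name `add_group_members` is hypothetical, and the sketch assumes IDs need no URL or JSON escaping and that only HTTP 200 means success.

```bash
# Hypothetical helper: add each given User to one RBAC Group, one request per User.
# Usage: add_group_members GROUP_ID USER_ID...
# Assumptions: ANTHROPIC_API_KEY is set, IDs need no escaping, HTTP 200 means success.
add_group_members() {
  local group_id="$1" user_id http_status failures=0
  shift
  for user_id in "$@"; do
    # Discard the response body and capture only the HTTP status code.
    http_status=$(curl -sS -o /dev/null -w '%{http_code}' \
      "https://api.anthropic.com/v1/organizations/rbac_groups/${group_id}/members" \
      -H 'Content-Type: application/json' \
      -H 'anthropic-version: 2026-10-21' \
      -H "Authorization: Bearer $ANTHROPIC_API_KEY" \
      -d "{\"user_id\": \"${user_id}\"}") || true
    if [ "$http_status" = "200" ]; then
      echo "added ${user_id}"
    else
      echo "failed (${http_status}) ${user_id}" >&2
      failures=$((failures + 1))
    fi
  done
  # Return non-zero if any request failed.
  [ "$failures" -eq 0 ]
}
```

The loop continues past a failed request, so one rejected User does not block the rest, and the exit status still reports the failure.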