---
title: Add Workspace To Service Account
url: https://platform.claude.com/docs/en/api/organization/service_accounts/workspaces/add
---

# Add Workspace To Service Account

**POST** `/v1/organizations/service_accounts/{service_account_id}/workspaces`

**Requires an OAuth access token with the `org:admin` scope**, obtained from `ant auth login --scope org:admin` or through a workload identity federation (WIF) rule. Admin API keys are not accepted. See [Manage WIF with the Admin API](https://platform.claude.com/docs/en/manage-claude/wif-admin-api?sdk=http).

Add a service account to a workspace with the given `workspace_role`.

This endpoint mirrors `POST /workspaces/{workspace_id}/service_accounts`, addressed from the service-account side; both create the same membership. If the service account is already an explicit member of the workspace, its `workspace_role` is replaced with the value supplied here. Requests that target an archived workspace return 400, and requests to add an archived service account are rejected.
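
Because an existing explicit role is replaced, the same request can serve both to add a member and to change its role. The following is a minimal sketch of that pattern. The helper names `set_workspace_role` and `add_then_promote` are hypothetical, `ANTHROPIC_AUTH_TOKEN` holds the `org:admin` access token, and the IDs are assumed to need no JSON or URL escaping.

```bash
# Hypothetical helper: add the service account, or replace its explicit role.
# ANTHROPIC_AUTH_TOKEN holds an OAuth token with the org:admin scope.
# Assumption: the arguments contain no characters that need JSON or URL escaping.
set_workspace_role() {
  local service_account_id="$1" workspace_id="$2" role="$3"
  curl --silent --show-error --fail \
    "https://api.anthropic.com/v1/organizations/service_accounts/${service_account_id}/workspaces" \
    -H 'Content-Type: application/json' \
    -H 'anthropic-version: 2026-10-21' \
    -H "Authorization: Bearer ${ANTHROPIC_AUTH_TOKEN}" \
    -d "{\"workspace_id\": \"${workspace_id}\", \"workspace_role\": \"${role}\"}"
}

# Hypothetical helper: the first call creates the membership, and the second
# call (made only if the first succeeds) replaces the role on that membership.
add_then_promote() {
  set_workspace_role "$1" "$2" workspace_user &&
    set_workspace_role "$1" "$2" workspace_developer
}
```

For example, `add_then_promote "$SERVICE_ACCOUNT_ID" "$WORKSPACE_ID"` should leave the service account with the `workspace_developer` role. The `--fail` flag makes `curl` exit non-zero on an HTTP error such as the 400 for an archived workspace, so the second call is skipped.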

## Path parameters

- `service_account_id: string`

  ID of the service account to add to the workspace.

## Headers

- `"anthropic-version": optional string`

  The version of the Claude API you want to use.

  Read more about [versioning and the version history](https://platform.claude.com/docs/en/api/versioning?sdk=http).

## Body parameters

- `workspace_id: string`

  Tagged ID (`wrkspc_...`) of the workspace to add the service account to.

- `workspace_role: NoBillingWorkspaceRole`

  Role to assign to the service account in this workspace.

  - `"workspace_admin"`

  - `"workspace_developer"`

  - `"workspace_restricted_developer"`

  - `"workspace_user"`
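
A client can check the role against these four values before sending the request. This is a minimal sketch: `build_membership_body` is a hypothetical helper, and it assumes the workspace ID contains no characters that need JSON escaping.

```bash
# Hypothetical helper: print the JSON request body, or fail on a role
# that is not one of the four NoBillingWorkspaceRole values.
build_membership_body() {
  local workspace_id="$1" role="$2"
  case "$role" in
    workspace_admin|workspace_developer|workspace_restricted_developer|workspace_user) ;;
    *)
      echo "unsupported workspace_role: $role" >&2
      return 1
      ;;
  esac
  # Assumption: workspace_id needs no JSON escaping.
  printf '{"workspace_id": "%s", "workspace_role": "%s"}\n' "$workspace_id" "$role"
}
```

The output can be passed to `curl` with `-d "$body"` after `body="$(build_membership_body "$WORKSPACE_ID" workspace_developer)"` succeeds. A value such as `workspace_billing` fails locally, without a round trip to the API.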

## Returns

- `ServiceAccountWorkspaceMember object`

  - `type: "service_account_workspace_member"`

    default: `service_account_workspace_member`

  - `created_by_actor_id: string or null`

    Tagged ID (`user_...`/`svac_...`) of the actor who created this membership.

  - `implicit: boolean or null`

    `true` when this is the implicit default-workspace membership, which every service account has when no explicit membership exists. Implicit memberships have the role `workspace_user` and cannot be removed.

  - `service_account_id: string`

    Tagged service account ID (`svac_...`).

  - `workspace_id: string`

    Tagged workspace ID (`wrkspc_...`).

  - `workspace_role: WorkspaceRole`

    Role of the service account in this workspace. Service accounts cannot hold the `workspace_billing` role.

    - `"workspace_admin"`

    - `"workspace_billing"`

    - `"workspace_developer"`

    - `"workspace_restricted_developer"`

    - `"workspace_user"`
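
Since `implicit` is nullable, a caller may want to handle all three values rather than test only for `true`. The sketch below uses a hypothetical helper, `membership_kind`. It assumes that `false` marks an explicit membership, treats `null` or a missing field as unknown, and uses a simple `sed` match that expects the key and its value on the same line.

```bash
# Hypothetical helper: classify a ServiceAccountWorkspaceMember JSON string.
membership_kind() {
  local value
  # Assumption: "implicit" appears once, with its value on the same line.
  value="$(printf '%s\n' "$1" |
    sed -n 's/.*"implicit"[[:space:]]*:[[:space:]]*\([a-z]*\).*/\1/p')"
  case "$value" in
    true)  echo implicit ;;  # default-workspace membership; cannot be removed
    false) echo explicit ;;  # assumption: false means an explicit membership
    *)     echo unknown ;;   # null, or the field is missing
  esac
}
```

A real JSON parser is more robust where one is available; `jq '.implicit'` reads the same field.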

## Errors

Any method can also return the general [HTTP errors](https://platform.claude.com/docs/en/api/errors?sdk=http).

Each code below is the value of `error.details.error_code` in the response body.

- `sandbox_egress_restricted` (HTTP status 403)

  The request came from a Claude sandbox with restricted network access, and such sandboxes are not allowed to call this endpoint. Send the request from outside the sandbox, or from a sandbox with unrestricted network access.
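
One way to act on these responses is to branch on the HTTP status together with the error code. This is a minimal sketch: `describe_failure` and its messages are hypothetical, and the `sed` match assumes that `error_code` appears once in the body, with its value on the same line.

```bash
# Hypothetical helper: map an HTTP status and response body to a short hint.
describe_failure() {
  local http_status="$1" body="$2" code
  # Assumption: "error_code" appears once, with its value on the same line.
  code="$(printf '%s\n' "$body" |
    sed -n 's/.*"error_code"[[:space:]]*:[[:space:]]*"\([^"]*\)".*/\1/p')"
  case "${http_status}:${code}" in
    403:sandbox_egress_restricted)
      echo "retry outside the sandbox or with unrestricted network access" ;;
    400:*)
      # An archived workspace is one documented cause of a 400; there may be others.
      echo "bad request: check whether the workspace is archived" ;;
    *)
      echo "HTTP ${http_status}: see the general HTTP errors" ;;
  esac
}
```

To supply both arguments, `curl -o response.json -w '%{http_code}'` writes the body to a file and prints the status code. With `jq` installed, `jq -r '.error.details.error_code'` reads the code by its full path.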

## Example

```bash
curl https://api.anthropic.com/v1/organizations/service_accounts/$SERVICE_ACCOUNT_ID/workspaces \
    -H 'Content-Type: application/json' \
    -H 'anthropic-version: 2026-10-21' \
    -H "Authorization: Bearer $ANTHROPIC_API_KEY" \
    -d '{
          "workspace_id": "workspace_id",
          "workspace_role": "workspace_admin"
        }'
```

### Response (200)

```json
{
  "created_by_actor_id": "created_by_actor_id",
  "implicit": true,
  "service_account_id": "service_account_id",
  "type": "service_account_workspace_member",
  "workspace_id": "workspace_id",
  "workspace_role": "workspace_admin"
}
```