---
title: Analytics
url: https://platform.claude.com/docs/en/api/organization/analytics
---

# Analytics

## Domain types

### Analytics Artifact Activity

- `AnalyticsArtifactActivity object`

  Artifact-creation activity for one (`artifact_type`, `is_shared`) bucket
  on a given day.

  The buckets form a small fixed grid: the canonical MIME type (8 values,
  including `other`) crossed with shared versus private. The response is
  therefore the full set of non-empty buckets, not a ranked or paginated list.
  Claude Code and Cowork artifacts report under `text/html` and are counted
  from 2026-08-17 onward; earlier days contain claude.ai chat artifacts only.
  With `group_by[]=product`, `user_id`, or `rbac_group_id`, each row is further
  split by the flat group keys, and its counts are scoped to that cut.

  - `artifact_type: string`

    Canonical artifact MIME type (e.g. `text/markdown`, `application/vnd.ant.react`, `image/svg+xml`), or `other`. Claude Code and Cowork artifacts report as `text/html`.

  - `artifacts_created_count: number`

    Number of artifacts created in this bucket on the requested day.

  - `distinct_user_count: number`

    Number of distinct users who created artifacts in this bucket on the requested day.

  - `is_shared: boolean`

    Whether the artifacts in this bucket have ever been shared. A Claude Code or Cowork artifact counts as shared once anyone other than its creator can open it: named members, the whole organization, or anyone with the link.

  - `published_artifacts_created_count: number`

    Number of artifacts created in this bucket that have been published (for Claude Code and Cowork artifacts, open to anyone with the link). Never exceeds `artifacts_created_count`.

  - `product: optional string or null`

    Product that produced this row's activity: one of `chat`, `claude_code`, `cowork`, `office_agent`, or `chat_cowork_unified` (Chat and Cowork unified). These are the canonical Cost & Usage product names; an `office_agent` row's per-surface breakdown is in its `office_metrics`. Present only when the request grouped by `product`.

    The possible values depend on the endpoint. On `/plugins`, only `cowork`, `claude_code`, and `chat_cowork_unified` occur (the only surfaces with plugin attribution). On `/artifacts`, only `chat`, `claude_code`, `cowork`, and `chat_cowork_unified` occur (the surfaces that create artifacts). `/apps/chat/projects` does not support the product dimension and rejects a `product` entry in `group_by[]` or `filter[]`.

  - `rbac_group_id: optional string or null`

    Tagged RBAC group identifier (`rbac_group_...`), matching the spend-limits API spelling. Present only when the request grouped by `rbac_group_id`.

  - `rbac_group_name: optional string or null`

    Resolved RBAC group display name, alongside `rbac_group_id` when name resolution is available. Null if the group has been deleted or its name could not be resolved; `rbac_group_id` remains the stable key.

  - `user_id: optional string or null`

    Tagged user identifier (e.g. `user_...`). Present only when the request grouped by `user_id`.
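
Because an ungrouped response holds at most one shared and one private bucket per type, per-type totals come from folding the two buckets together. A minimal sketch, assuming the rows are already parsed into dictionaries; the sample values and the `totals_by_type` helper are hypothetical.

```python
from collections import defaultdict

# Hypothetical rows shaped like `AnalyticsArtifactActivity`; values are made up.
rows = [
    {"artifact_type": "text/markdown", "is_shared": False,
     "artifacts_created_count": 12, "published_artifacts_created_count": 0},
    {"artifact_type": "text/markdown", "is_shared": True,
     "artifacts_created_count": 4, "published_artifacts_created_count": 1},
    {"artifact_type": "text/html", "is_shared": True,
     "artifacts_created_count": 6, "published_artifacts_created_count": 2},
]


def totals_by_type(rows):
    """Hypothetical helper: merge the shared and private buckets of each type."""
    totals = defaultdict(lambda: {"created": 0, "shared": 0, "published": 0})
    for row in rows:
        entry = totals[row["artifact_type"]]
        entry["created"] += row["artifacts_created_count"]
        entry["published"] += row["published_artifacts_created_count"]
        if row["is_shared"]:
            # Every artifact in a shared bucket has been shared at least once.
            entry["shared"] += row["artifacts_created_count"]
    return dict(totals)


totals = totals_by_type(rows)
print(totals["text/markdown"])  # {'created': 16, 'shared': 4, 'published': 1}
```

The sketch leaves `distinct_user_count` out on purpose: a user who created artifacts in several buckets counts in each of them, so adding the field across buckets can overcount.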

### Analytics Artifact Group By

- `AnalyticsArtifactGroupBy = "product" or "rbac_group_id" or "user_id"`

  A dimension to group artifact activity by.

  - `"product"`

  - `"rbac_group_id"`

  - `"user_id"`
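
These values are passed through the `group_by[]` query parameter. A minimal sketch of building that part of the query string, assuming several dimensions are sent by repeating the parameter; the `group_by_query` helper is hypothetical.

```python
from urllib.parse import urlencode

# The three values of `AnalyticsArtifactGroupBy`.
ARTIFACT_GROUP_BY = {"product", "rbac_group_id", "user_id"}


def group_by_query(dimensions):
    """Hypothetical helper: encode dimensions as `group_by[]` parameters."""
    unknown = set(dimensions) - ARTIFACT_GROUP_BY
    if unknown:
        raise ValueError(f"unsupported dimensions: {sorted(unknown)}")
    # Assumption: one `group_by[]` entry per dimension.
    # `safe="[]"` keeps the brackets literal instead of percent-encoding them.
    return urlencode([("group_by[]", d) for d in dimensions], safe="[]")


query = group_by_query(["product", "user_id"])
print(query)  # group_by[]=product&group_by[]=user_id
```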

### Analytics Chat Cowork Unified Chat Metrics

- `AnalyticsChatCoworkUnifiedChatMetrics object`

  Chat activity recorded while members had Chat and Cowork unified turned
  on.

  - `connectors_used_count: number`

    Same measure as `chat_metrics.connectors_used_count`, for activity recorded while members had Chat and Cowork unified turned on.

  - `distinct_artifacts_created_count: number`

    Same measure as `chat_metrics.distinct_artifacts_created_count`, for activity recorded while members had Chat and Cowork unified turned on. Exact in date-range mode: a creation belongs to exactly one day, so the per-day counts never overlap and their sum over the window is the exact count of distinct creations in it.

  - `distinct_connectors_used_count: number or null`

    Same measure as `chat_metrics.distinct_connectors_used_count`, for activity recorded while members had Chat and Cowork unified turned on. Approximate (typical error <2%) in date-range mode. Null on aggregated rows where a distinct count cannot be computed.

  - `distinct_conversation_count: number or null`

    Number of distinct chat conversations the user participated in while they had Chat and Cowork unified turned on. A chat can be excluded on a day when all of its messages count toward `sessions.message_count`. Approximate (typical error <2%) in date-range mode. Null on aggregated rows where a distinct count cannot be computed.

  - `distinct_files_uploaded_count: number or null`

    Number of distinct files linked to the user while they had Chat and Cowork unified turned on, such as files they upload and images Claude's tools return while it works. Unlike `chat_metrics.distinct_files_uploaded_count`, it often includes files Claude delivers to them in Chat. Long text pasted into Chat usually counts as one file. Approximate (typical error <2%) in date-range mode. Null on aggregated rows where a distinct count cannot be computed.

  - `distinct_projects_created_count: number`

    Same measure as `chat_metrics.distinct_projects_created_count`, for activity recorded while members had Chat and Cowork unified turned on. Exact in date-range mode: a creation belongs to exactly one day, so the per-day counts never overlap and their sum over the window is the exact count of distinct creations in it.

  - `distinct_projects_used_count: number or null`

    Same measure as `chat_metrics.distinct_projects_used_count`, for activity recorded while members had Chat and Cowork unified turned on. Approximate (typical error <2%) in date-range mode. Null on aggregated rows where a distinct count cannot be computed.

  - `distinct_shared_artifacts_viewed_count: number or null`

    Always null: shared-artifact views are not currently measured.

  - `distinct_skills_used_count: number or null`

    Same measure as `chat_metrics.distinct_skills_used_count`, for activity recorded while members had Chat and Cowork unified turned on. Approximate (typical error <2%) in date-range mode. Null on aggregated rows where a distinct count cannot be computed.

  - `message_count: number`

    Number of chat messages sent while members had Chat and Cowork unified
    turned on. A chat can start counting as a Cowork session, for example when
    Claude runs code or edits a file in it. Later messages in that chat can then
    count in `sessions.message_count` instead of here, so this count is not
    directly comparable with `chat_metrics.message_count`.

  - `shared_conversations_viewed_count: number`

    Same measure as `chat_metrics.shared_conversations_viewed_count`, for activity recorded while members had Chat and Cowork unified turned on.

  - `thinking_message_count: number`

    Number of chat messages that used extended thinking while members had
    Chat and Cowork unified turned on. Excludes messages counted in
    `sessions.message_count`; `sessions` has no equivalent thinking count.
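
Since `thinking_message_count` excludes messages counted in `sessions.message_count`, a thinking rate is best computed against this object's own `message_count`. A minimal sketch, assuming every thinking message is also counted in `message_count`; the `thinking_share` helper and sample values are hypothetical.

```python
def thinking_share(chat):
    """Hypothetical helper: fraction of chat messages that used extended thinking."""
    if chat["message_count"] == 0:
        return None  # No chat messages, so the share is undefined.
    # Assumption: thinking messages are a subset of `message_count`.
    return chat["thinking_message_count"] / chat["message_count"]


# Made-up values shaped like `AnalyticsChatCoworkUnifiedChatMetrics`.
chat = {"message_count": 40, "thinking_message_count": 10}
print(thinking_share(chat))  # 0.25
```

Adding `sessions.message_count` to the denominator would understate the rate, because session messages have no thinking count to add to the numerator.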

### Analytics Chat Cowork Unified Metrics

- `AnalyticsChatCoworkUnifiedMetrics object`

  Activity in Chat and Cowork unified for one user on one day: `chat` holds
  chat activity and `sessions` holds Cowork session activity.

  - `chat: AnalyticsChatCoworkUnifiedChatMetrics`

    Chat activity recorded while members had Chat and Cowork unified turned
    on.

    - `connectors_used_count: number`

      Same measure as `chat_metrics.connectors_used_count`, for activity recorded while members had Chat and Cowork unified turned on.

    - `distinct_artifacts_created_count: number`

      Same measure as `chat_metrics.distinct_artifacts_created_count`, for activity recorded while members had Chat and Cowork unified turned on. Exact in date-range mode: a creation belongs to exactly one day, so the per-day counts never overlap and their sum over the window is the exact count of distinct creations in it.

    - `distinct_connectors_used_count: number or null`

      Same measure as `chat_metrics.distinct_connectors_used_count`, for activity recorded while members had Chat and Cowork unified turned on. Approximate (typical error <2%) in date-range mode. Null on aggregated rows where a distinct count cannot be computed.

    - `distinct_conversation_count: number or null`

      Number of distinct chat conversations the user participated in while they had Chat and Cowork unified turned on. A chat can be excluded on a day when all of its messages count toward `sessions.message_count`. Approximate (typical error <2%) in date-range mode. Null on aggregated rows where a distinct count cannot be computed.

    - `distinct_files_uploaded_count: number or null`

      Number of distinct files linked to the user while they had Chat and Cowork unified turned on, such as files they upload and images Claude's tools return while it works. Unlike `chat_metrics.distinct_files_uploaded_count`, it often includes files Claude delivers to them in Chat. Long text pasted into Chat usually counts as one file. Approximate (typical error <2%) in date-range mode. Null on aggregated rows where a distinct count cannot be computed.

    - `distinct_projects_created_count: number`

      Same measure as `chat_metrics.distinct_projects_created_count`, for activity recorded while members had Chat and Cowork unified turned on. Exact in date-range mode: a creation belongs to exactly one day, so the per-day counts never overlap and their sum over the window is the exact count of distinct creations in it.

    - `distinct_projects_used_count: number or null`

      Same measure as `chat_metrics.distinct_projects_used_count`, for activity recorded while members had Chat and Cowork unified turned on. Approximate (typical error <2%) in date-range mode. Null on aggregated rows where a distinct count cannot be computed.

    - `distinct_shared_artifacts_viewed_count: number or null`

      Always null: shared-artifact views are not currently measured.

    - `distinct_skills_used_count: number or null`

      Same measure as `chat_metrics.distinct_skills_used_count`, for activity recorded while members had Chat and Cowork unified turned on. Approximate (typical error <2%) in date-range mode. Null on aggregated rows where a distinct count cannot be computed.

    - `message_count: number`

      Number of chat messages sent while members had Chat and Cowork unified
      turned on. A chat can start counting as a Cowork session, for example when
      Claude runs code or edits a file in it. Later messages in that chat can then
      count in `sessions.message_count` instead of here, so this count is not
      directly comparable with `chat_metrics.message_count`.

    - `shared_conversations_viewed_count: number`

      Same measure as `chat_metrics.shared_conversations_viewed_count`, for activity recorded while members had Chat and Cowork unified turned on.

    - `thinking_message_count: number`

      Number of chat messages that used extended thinking while members had
      Chat and Cowork unified turned on. Excludes messages counted in
      `sessions.message_count`; `sessions` has no equivalent thinking count.

  - `sessions: AnalyticsChatCoworkUnifiedSessionsMetrics`

    Cowork session activity recorded while members had Chat and Cowork
    unified turned on.

    - `action_count: number`

      Same measure as `cowork_metrics.action_count`, for activity recorded while members had Chat and Cowork unified turned on.

    - `artifacts_created_count: number`

      Same measure as `cowork_metrics.artifacts_created_count`, for activity recorded while members had Chat and Cowork unified turned on. Exact in date-range mode: a creation belongs to exactly one day, so the per-day counts never overlap and their sum over the window is the exact count of distinct creations in it.

    - `connectors_used_count: number`

      Same measure as `cowork_metrics.connectors_used_count`, for activity recorded while members had Chat and Cowork unified turned on.

    - `dispatch_turn_count: number`

      Same measure as `cowork_metrics.dispatch_turn_count`, for activity recorded while members had Chat and Cowork unified turned on.

    - `distinct_connectors_used_count: number or null`

      Same measure as `cowork_metrics.distinct_connectors_used_count`, for activity recorded while members had Chat and Cowork unified turned on. Approximate (typical error <2%) in date-range mode. Null on aggregated rows where a distinct count cannot be computed.

    - `distinct_plugins_used_count: number or null`

      Same measure as `cowork_metrics.distinct_plugins_used_count`, for activity recorded while members had Chat and Cowork unified turned on. Approximate (typical error <2%) in date-range mode. Null on aggregated rows where a distinct count cannot be computed.

    - `distinct_session_count: number or null`

      Same measure as `cowork_metrics.distinct_session_count`, for activity recorded while members had Chat and Cowork unified turned on. Approximate (typical error <2%) in date-range mode. Null on aggregated rows where a distinct count cannot be computed.

    - `distinct_skills_used_count: number or null`

      Same measure as `cowork_metrics.distinct_skills_used_count`, for activity recorded while members had Chat and Cowork unified turned on. Approximate (typical error <2%) in date-range mode. Null on aggregated rows where a distinct count cannot be computed.

    - `edit_tool_count: number or null`

      Same measure as `cowork_metrics.edit_tool_count`, for activity recorded while members had Chat and Cowork unified turned on.

    - `file_edit_count: number or null`

      Same measure as `cowork_metrics.file_edit_count`, for activity recorded while members had Chat and Cowork unified turned on.

    - `message_count: number`

      Same measure as `cowork_metrics.message_count`, for activity recorded while members had Chat and Cowork unified turned on.

    - `multi_edit_tool_count: number or null`

      Same measure as `cowork_metrics.multi_edit_tool_count`, for activity recorded while members had Chat and Cowork unified turned on. Claude no longer has a multi-edit tool, so expect 0 when not null; each edit is now a separate Edit tool call, counted in `edit_tool_count` and `file_edit_count`.

    - `notebook_edit_tool_count: number or null`

      Same measure as `cowork_metrics.notebook_edit_tool_count`, for activity recorded while members had Chat and Cowork unified turned on.

    - `plugins_used_count: number or null`

      Same measure as `cowork_metrics.plugins_used_count`, for activity recorded while members had Chat and Cowork unified turned on.

    - `sessions_with_file_edits_count: number or null`

      Same measure as `cowork_metrics.sessions_with_file_edits_count`, for activity recorded while members had Chat and Cowork unified turned on. Approximate (typical error <2%) in date-range mode. Null on aggregated rows where a distinct count cannot be computed.

    - `skills_used_count: number`

      Same measure as `cowork_metrics.skills_used_count`, for activity recorded while members had Chat and Cowork unified turned on.

    - `write_tool_count: number or null`

      Same measure as `cowork_metrics.write_tool_count`, for activity recorded while members had Chat and Cowork unified turned on.
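
A conversation's messages can be split between `chat` and `sessions`, so an overall message figure needs both halves. A minimal sketch, assuming each message counts in exactly one of the two `message_count` fields; the `message_split` helper and sample values are hypothetical.

```python
def message_split(unified):
    """Hypothetical helper: total messages and the share counted as sessions."""
    chat = unified["chat"]["message_count"]
    sessions = unified["sessions"]["message_count"]
    # Assumption: a message is counted in `chat` or in `sessions`, never both.
    total = chat + sessions
    share = sessions / total if total else None
    return {"total": total, "session_share": share}


# Made-up values shaped like `AnalyticsChatCoworkUnifiedMetrics`.
unified = {"chat": {"message_count": 30}, "sessions": {"message_count": 10}}
print(message_split(unified))  # {'total': 40, 'session_share': 0.25}
```

The same addition is unsafe for fields such as `distinct_connectors_used_count`, because a connector used in both chats and sessions would be counted twice.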

### Analytics Chat Cowork Unified Sessions Metrics

- `AnalyticsChatCoworkUnifiedSessionsMetrics object`

  Cowork session activity recorded while members had Chat and Cowork
  unified turned on.

  - `action_count: number`

    Same measure as `cowork_metrics.action_count`, for activity recorded while members had Chat and Cowork unified turned on.

  - `artifacts_created_count: number`

    Same measure as `cowork_metrics.artifacts_created_count`, for activity recorded while members had Chat and Cowork unified turned on. Exact in date-range mode: a creation belongs to exactly one day, so the per-day counts never overlap and their sum over the window is the exact count of distinct creations in it.

  - `connectors_used_count: number`

    Same measure as `cowork_metrics.connectors_used_count`, for activity recorded while members had Chat and Cowork unified turned on.

  - `dispatch_turn_count: number`

    Same measure as `cowork_metrics.dispatch_turn_count`, for activity recorded while members had Chat and Cowork unified turned on.

  - `distinct_connectors_used_count: number or null`

    Same measure as `cowork_metrics.distinct_connectors_used_count`, for activity recorded while members had Chat and Cowork unified turned on. Approximate (typical error <2%) in date-range mode. Null on aggregated rows where a distinct count cannot be computed.

  - `distinct_plugins_used_count: number or null`

    Same measure as `cowork_metrics.distinct_plugins_used_count`, for activity recorded while members had Chat and Cowork unified turned on. Approximate (typical error <2%) in date-range mode. Null on aggregated rows where a distinct count cannot be computed.

  - `distinct_session_count: number or null`

    Same measure as `cowork_metrics.distinct_session_count`, for activity recorded while members had Chat and Cowork unified turned on. Approximate (typical error <2%) in date-range mode. Null on aggregated rows where a distinct count cannot be computed.

  - `distinct_skills_used_count: number or null`

    Same measure as `cowork_metrics.distinct_skills_used_count`, for activity recorded while members had Chat and Cowork unified turned on. Approximate (typical error <2%) in date-range mode. Null on aggregated rows where a distinct count cannot be computed.

  - `edit_tool_count: number or null`

    Same measure as `cowork_metrics.edit_tool_count`, for activity recorded while members had Chat and Cowork unified turned on.

  - `file_edit_count: number or null`

    Same measure as `cowork_metrics.file_edit_count`, for activity recorded while members had Chat and Cowork unified turned on.

  - `message_count: number`

    Same measure as `cowork_metrics.message_count`, for activity recorded while members had Chat and Cowork unified turned on.

  - `multi_edit_tool_count: number or null`

    Same measure as `cowork_metrics.multi_edit_tool_count`, for activity recorded while members had Chat and Cowork unified turned on. Claude no longer has a multi-edit tool, so expect 0 when not null; each edit is now a separate Edit tool call, counted in `edit_tool_count` and `file_edit_count`.

  - `notebook_edit_tool_count: number or null`

    Same measure as `cowork_metrics.notebook_edit_tool_count`, for activity recorded while members had Chat and Cowork unified turned on.

  - `plugins_used_count: number or null`

    Same measure as `cowork_metrics.plugins_used_count`, for activity recorded while members had Chat and Cowork unified turned on.

  - `sessions_with_file_edits_count: number or null`

    Same measure as `cowork_metrics.sessions_with_file_edits_count`, for activity recorded while members had Chat and Cowork unified turned on. Approximate (typical error <2%) in date-range mode. Null on aggregated rows where a distinct count cannot be computed.

  - `skills_used_count: number`

    Same measure as `cowork_metrics.skills_used_count`, for activity recorded while members had Chat and Cowork unified turned on.

  - `write_tool_count: number or null`

    Same measure as `cowork_metrics.write_tool_count`, for activity recorded while members had Chat and Cowork unified turned on.
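
Many of these fields are nullable, so ratios derived from them should carry null through rather than treat it as 0. A minimal sketch computing file edits per session that edited a file; the `edits_per_editing_session` helper and sample values are hypothetical.

```python
def edits_per_editing_session(sessions):
    """Hypothetical helper: mean file edits across sessions that edited files."""
    edits = sessions["file_edit_count"]
    editing_sessions = sessions["sessions_with_file_edits_count"]
    if edits is None or editing_sessions is None:
        return None  # A null input means the ratio is unknown, not zero.
    if editing_sessions == 0:
        return None  # No editing sessions, so the ratio is undefined.
    return edits / editing_sessions


# Made-up values shaped like `AnalyticsChatCoworkUnifiedSessionsMetrics`.
sessions = {"file_edit_count": 18, "sessions_with_file_edits_count": 6}
print(edits_per_editing_session(sessions))  # 3.0
```

In date-range mode the denominator is approximate, so the ratio is approximate too.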

### Analytics Chat Metrics

- `AnalyticsChatMetrics object`

  Claude.ai activity metrics for a single user on a given day.

  - `connectors_used_count: number`

    Number of MCP connector invocations.

  - `distinct_artifacts_created_count: number`

    Number of distinct artifacts created. Exact in date-range mode: a creation belongs to exactly one day, so the per-day counts never overlap and their sum over the window is the exact count of distinct creations in it.

  - `distinct_connectors_used_count: number or null`

    Distinct claude.ai connectors this user used. Excludes calls whose connector could not be identified and all calls from organizations with zero data retention. Approximate (typical error <2%) in date-range mode. Null on aggregated rows where a distinct count cannot be computed.

  - `distinct_conversation_count: number or null`

    Number of distinct conversations the user participated in. Approximate (typical error <2%) in date-range mode. Null on aggregated rows where a distinct count cannot be computed.

  - `distinct_files_uploaded_count: number or null`

    Number of distinct files linked to the user. This includes files they upload and images Claude's tools return while it works, but usually not files Claude delivers to them in Chat. An image or PDF uploaded to a chat while code execution and file creation is on often counts as two files. Long text pasted into Chat usually counts as one file. Approximate (typical error <2%) in date-range mode. Null on aggregated rows where a distinct count cannot be computed.

  - `distinct_projects_created_count: number`

    Number of distinct projects created. Exact in date-range mode: a creation belongs to exactly one day, so the per-day counts never overlap and their sum over the window is the exact count of distinct creations in it.

  - `distinct_projects_used_count: number or null`

    Number of distinct projects used. Approximate (typical error <2%) in date-range mode. Null on aggregated rows where a distinct count cannot be computed.

  - `distinct_shared_artifacts_viewed_count: number or null`

    Number of distinct shared artifacts the user viewed. Approximate (typical error <2%) in date-range mode. Null on aggregated rows where a distinct count cannot be computed.

  - `distinct_skills_used_count: number or null`

    Number of distinct skills used. Approximate (typical error <2%) in date-range mode. Null on aggregated rows where a distinct count cannot be computed.

  - `message_count: number`

    Number of messages sent.

  - `shared_conversations_viewed_count: number`

    Number of times the user opened a shared conversation in a project.

  - `thinking_message_count: number`

    Number of messages that used extended thinking.
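
The creation counts are exact in date-range mode because a creation belongs to exactly one day. A minimal sketch that sums the two creation counts across per-day rows and shows why a usage count such as `distinct_projects_used_count` cannot be summed the same way; the `sum_creations` helper, project ids, and sample values are hypothetical.

```python
# A creation belongs to exactly one day, so these per-day counts add up exactly.
CREATION_FIELDS = ("distinct_artifacts_created_count", "distinct_projects_created_count")


def sum_creations(daily_rows):
    """Hypothetical helper: exact window totals for the creation counts."""
    return {f: sum(row[f] for row in daily_rows) for f in CREATION_FIELDS}


# Made-up per-day values shaped like `AnalyticsChatMetrics`.
daily_rows = [
    {"distinct_artifacts_created_count": 3, "distinct_projects_created_count": 1},
    {"distinct_artifacts_created_count": 2, "distinct_projects_created_count": 0},
]
creations = sum_creations(daily_rows)

# Usage is different: hypothetical project "b" is used on both days.
projects_used_by_day = [{"a", "b"}, {"b", "c"}]
naive_sum = sum(len(day) for day in projects_used_by_day)
true_distinct = len(set().union(*projects_used_by_day))
print(naive_sum, true_distinct)  # 4 3
```

For usage counts over a window, the date-range value (approximate, typical error <2%) avoids this double counting.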

### Analytics Claude Code Metrics

- `AnalyticsClaudeCodeMetrics object`

  Claude Code activity metrics for a single user on a given day.

  - `core_metrics: AnalyticsCoreCodeMetrics`

    Core Claude Code activity metrics for a single user on a given day.

    - `artifacts_created_count: number`

      Number of artifacts created in Claude Code sessions: an artifact counts once, on the day a session first saves it. Counted from 2026-08-17; 0 on earlier days. Exact in date-range mode: a creation belongs to exactly one day, so the per-day counts never overlap and their sum over the window is the exact count of distinct creations in it.

    - `commit_count: number`

      Number of commits made via Claude Code.

    - `distinct_session_count: number or null`

      Number of distinct Claude Code sessions. On aggregated rows and in date-range mode, this is the sum of the per-day distinct counts. A session almost never crosses a UTC day boundary, so in practice the sum equals the true distinct count.

    - `lines_of_code: AnalyticsLinesOfCode`

      Lines of code added and removed via Claude Code.

      - `added_count: number`

        Lines of code added.

      - `removed_count: number`

        Lines of code removed.

    - `pull_request_count: number`

      Number of pull requests created via Claude Code.

  - `tool_actions: AnalyticsToolActions`

    Per-tool accepted/rejected counts for Claude Code file modification tools.

    - `edit_tool: AnalyticsToolActionCounts`

      Accepted/rejected counts for a single Claude Code tool type.

      - `accepted_count: number`

        Number of tool proposals accepted.

      - `rejected_count: number`

        Number of tool proposals rejected.

    - `multi_edit_tool: AnalyticsToolActionCounts`

      Accepted/rejected counts for a single Claude Code tool type.

    - `notebook_edit_tool: AnalyticsToolActionCounts`

      Accepted/rejected counts for a single Claude Code tool type.

    - `write_tool: AnalyticsToolActionCounts`

      Accepted/rejected counts for a single Claude Code tool type.
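
The accepted and rejected counts in `tool_actions` can be turned into acceptance rates, per tool and overall. A minimal sketch, assuming the rate is defined as accepted divided by accepted plus rejected; the `acceptance_rate` helper and sample values are hypothetical.

```python
def acceptance_rate(accepted, rejected):
    """Hypothetical helper. Assumption: rate = accepted / (accepted + rejected)."""
    decided = accepted + rejected
    return accepted / decided if decided else None  # None when nothing was decided.


# Made-up values shaped like `AnalyticsToolActions`.
tool_actions = {
    "edit_tool": {"accepted_count": 45, "rejected_count": 5},
    "multi_edit_tool": {"accepted_count": 0, "rejected_count": 0},
    "notebook_edit_tool": {"accepted_count": 2, "rejected_count": 2},
    "write_tool": {"accepted_count": 13, "rejected_count": 13},
}

per_tool = {
    name: acceptance_rate(c["accepted_count"], c["rejected_count"])
    for name, c in tool_actions.items()
}

# Pool the raw counts so busy tools weigh more than rarely used ones.
overall = acceptance_rate(
    sum(c["accepted_count"] for c in tool_actions.values()),
    sum(c["rejected_count"] for c in tool_actions.values()),
)
print(overall)  # 0.75
```

Averaging the per-tool rates instead would give a tool with four proposals the same weight as one with fifty.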

### Analytics Claude Tag Metrics

- `AnalyticsClaudeTagMetrics object`

  Claude Tag activity metrics for a single linked user on a given day.

  - `active_day_count: number or null`

    1 on a day the user was active in Claude Tag in Slack, otherwise 0. In date-range mode the value is summed over the window, giving the number of active days; on grouped rows it is the sum of the members' active days. Null when Claude Tag data cannot be read for the request. Otherwise, 0 on a row filtered by project, and null on any other row when no covered day was measured.

  - `active_message_count: number or null`

    Number of the user's Slack messages that made them active: @-mentions, direct messages, group direct message asks, and thread posts Claude answered. Other messages are not counted. Null when Claude Tag data cannot be read for the request. Otherwise, 0 on a row filtered by project, and null on any other row when no covered day was measured.
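
Per-day `active_day_count` values can be rolled up on the client in a similar way. A minimal sketch, assuming null days are skipped and the total is null only when no day was measured; the `active_days` helper and sample values are hypothetical, and date-range mode remains the authoritative source.

```python
def active_days(daily_values):
    """Hypothetical helper: count active days from per-day 0, 1, or None values."""
    # Assumption: a null day is unmeasured and contributes nothing.
    measured = [v for v in daily_values if v is not None]
    if not measured:
        return None  # No measured day, so report null rather than 0.
    return sum(measured)


# Made-up per-day values for one linked user.
print(active_days([1, 0, None, 1]))  # 2
print(active_days([None, None]))  # None
```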

### Analytics Connector Activity

- `AnalyticsConnectorActivity object`

  Per-connector activity data for a given day.

  - `chat_metrics: AnalyticsConnectorChatMetrics`

    Claude.ai activity metrics for a single connector on a given day.

    - `distinct_conversation_connector_used_count: number or null`

      Number of distinct conversations in which the connector was used. Approximate (typical error <2%) in date-range mode. Null on aggregated rows where a distinct count cannot be computed.

  - `claude_code_metrics: AnalyticsConnectorClaudeCodeMetrics`

    Claude Code activity metrics for a single connector on a given day.

    - `distinct_session_connector_used_count: number or null`

      Number of distinct Claude Code sessions in which the connector was used. Approximate (typical error <2%) in date-range mode. Null on aggregated rows where a distinct count cannot be computed.

  - `connector_display_name: string or null`

    Human-readable display name for rows whose `connector_name` is an opaque connector id rather than a readable name, resolved at request time from the organization's connectors (including connectors that have since been removed). `connector_name` remains the row's stable key for sorting and pagination, and `filter[]=connector_name:{value}` also matches these rows by display name. Display names are not unique, and the same connector's claude.ai usage can appear under a separate row with a readable `connector_name`. Null when `connector_name` is already a readable name, when the id cannot be resolved to one of the organization's connectors, or when display-name resolution is not enabled for this organization.

  - `connector_name: string`

    Name of the connector. Some rows carry an opaque connector id here instead of a readable name; `connector_display_name` holds the resolved name for those rows.

  - `cowork_metrics: AnalyticsConnectorCoworkMetrics`

    Cowork activity metrics for a single connector on a given day.

    - `distinct_session_connector_used_count: number or null`

      Number of distinct Cowork sessions in which the connector was used. Approximate (typical error <2%) in date-range mode. Null on aggregated rows where a distinct count cannot be computed.

  - `distinct_user_count: number`

    Number of distinct users who used the connector on the requested day or, in date-range mode, over the requested window. The date-range value is recomputed as an exact distinct count over the window, never a sum of per-day values.

  - `individual_auth_distinct_user_count: number or null`

    Number of distinct users whose use of this connector on the requested day ran on their own individual credential, connected through their own consent flow. Companion bucket to `managed_auth_distinct_user_count`; see that field for the measurement, attribution, and null rules. Users whose requests used no stored credential count in neither bucket.

  - `managed_auth_distinct_user_count: number or null`

    Number of distinct users whose use of this connector on the requested day ran on Enterprise Managed Auth (an organization-managed credential provisioned through the organization's identity provider), read from the token record each request used.

    Null, never 0, in any of four cases: managed-auth reporting is not enabled for the organization; the value cannot be attributed to the row; no credentialed requests and no managed-token mint events were observed that day (a mint event is a managed credential being provisioned for a user's use of the connector); or the day predates 2026-07-01, the first day the backing data exists (the data is forward-only, with no backfill).

    When credentialed requests or mint events were observed and attributed, both managed-auth fields (this one and `individual_auth_distinct_user_count`) populate, reporting 0 for a bucket with no users. The two counts are independent, not a partition: a user whose requests that day used both kinds of credential counts in both.

    Mint events carry user attribution but not surface attribution. They count as observed auth activity on `user_id` and `rbac_group_id` cuts, attributed to the user the credential was provisioned for, but never on a cut that references `product` (group or filter).

    Date-range rollup mode (`starting_date`/`ending_date`) computes both fields exactly over the window (distinct users with at least one qualifying day) when the window starts on or after 2026-07-01; the null-versus-0 and mint-event rules then apply to the window instead of the day. A range starting earlier reports every managed-auth field as null, never a partial-window value.

  - `office_metrics: AnalyticsConnectorOfficeMetrics`

    Office Agent activity metrics for a single connector on a given day, broken out by Office product.

    - `excel: AnalyticsConnectorOfficeProductMetrics`

      Office Agent activity metrics for a single connector on a given day within one Office product.

      - `distinct_session_connector_used_count: number or null`

        Number of distinct Office Agent sessions in which the connector was used. Approximate (typical error <2%) in date-range mode. Null on aggregated rows where a distinct count cannot be computed.

    - `outlook: AnalyticsConnectorOfficeProductMetrics`

      Office Agent activity metrics for a single connector on a given day within one Office product.

    - `powerpoint: AnalyticsConnectorOfficeProductMetrics`

      Office Agent activity metrics for a single connector on a given day within one Office product.

    - `word: AnalyticsConnectorOfficeProductMetrics`

      Office Agent activity metrics for a single connector on a given day within one Office product.

  - `read_call_count: number or null`

    Number of connector tool calls on the requested day whose trusted read-only annotation marked them read-only. Call count, not distinct users. Every call recorded on a classified surface lands in exactly one of `read_call_count`, `write_call_count`, or `unclassified_call_count`, so the three sum to the day's calls on classified surfaces.

    Classification is forward-only per surface: claude.ai from 2026-06-01, Claude Code from 2026-05-30, Claude in Office from 2026-05-29, and Cowork from 2026-06-02 (calls from Cowork clients that predate annotation forwarding land in `unclassified_call_count`). Null, never 0, when the value cannot be stated: the read/write split is not enabled for this organization, or the day predates 2026-05-29.

    For a date-range total, sum the per-day values, but treat a window that extends before 2026-05-29 as null rather than summing only its covered days. Date-range rollup mode (`starting_date`/`ending_date`) applies both rules server-side.

  - `unclassified_call_count: number or null`

    Number of connector tool calls on the requested day with no trusted read-only annotation. The annotation is optional in the MCP spec and is discarded when connector access controls are active, so unclassified calls are common. Compare this field with the other two buckets to see how much of the day's activity on classified surfaces the read/write split actually covers. Call count, not distinct users. One of the three call-classification buckets; see `read_call_count` for the per-surface data-start dates, null conditions, and date-range guidance.

  - `write_call_count: number or null`

    Number of connector tool calls on the requested day whose trusted read-only annotation marked them not read-only. Call count, not distinct users. One of the three call-classification buckets; see `read_call_count` for the per-surface data-start dates, null conditions, and date-range guidance.

  - `chat_cowork_unified_metrics: optional AnalyticsConnectorChatCoworkUnifiedMetrics or null`

    Connector use recorded while members had Chat and Cowork unified (Cowork's features inside claude.ai chat) turned on, split into chat conversations and Cowork sessions. A count is null in date-range mode where it cannot be computed. Omitted from the response where Chat and Cowork unified is not available.

    - `chat: AnalyticsConnectorChatCoworkUnifiedChatMetrics`

      A connector's use in chat conversations recorded while members had
      Chat and Cowork unified turned on.

      - `distinct_conversation_connector_used_count: number or null`

        Same measure as `chat_metrics.distinct_conversation_connector_used_count`, for activity recorded while members had Chat and Cowork unified turned on. Approximate (typical error <2%) in date-range mode. Null on aggregated rows where a distinct count cannot be computed.

    - `sessions: AnalyticsConnectorChatCoworkUnifiedSessionsMetrics`

      A connector's use in Cowork sessions recorded while members had
      Chat and Cowork unified turned on.

      - `distinct_session_connector_used_count: number or null`

        Same measure as `cowork_metrics.distinct_session_connector_used_count`, for activity recorded while members had Chat and Cowork unified turned on. Approximate (typical error <2%) in date-range mode. Null on aggregated rows where a distinct count cannot be computed.

  - `product: optional string or null`

    Product that produced this row's activity: one of `chat`, `claude_code`, `cowork`, `office_agent`, or `chat_cowork_unified` (Chat and Cowork unified). These are the canonical Cost & Usage product names; an `office_agent` row's per-surface breakdown is in its `office_metrics`. On `/plugins` only `cowork`, `claude_code` and `chat_cowork_unified` occur (the only surfaces with plugin attribution); on `/artifacts` only `chat`, `claude_code`, `cowork` and `chat_cowork_unified` occur (the surfaces that create artifacts); `/apps/chat/projects` does not support the product dimension (a `product` entry in `group_by[]` or `filter[]` there is rejected). Present only when the request grouped by `product`.

  - `rbac_group_id: optional string or null`

    Tagged RBAC group identifier (`rbac_group_...`), matching the spend-limits API spelling. Present only when the request grouped by `rbac_group_id`.

  - `rbac_group_name: optional string or null`

    Resolved RBAC group display name, returned alongside `rbac_group_id` when name resolution is available. Null if the group has been deleted or its name could not be resolved; `rbac_group_id` remains the stable key.

  - `user_id: optional string or null`

    Tagged user identifier (e.g. `user_...`). Present only when the request grouped by `user_id`.
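
The date-range and null rules for the three call-classification buckets can be sketched client-side as follows. This is a minimal illustration, not the server's rollup logic: the helper names and sample counts are made up, and treating a window with any null day as null is an assumption.

```python
from datetime import date
from typing import Optional

# Earliest day on which any surface has classification data.
CLASSIFICATION_START = date(2026, 5, 29)
BUCKETS = ("read_call_count", "write_call_count", "unclassified_call_count")


def total_calls(window_start: date, rows: list[dict], field: str) -> Optional[int]:
    """Hypothetical helper: sum one bucket over per-day rows, or return None."""
    if window_start < CLASSIFICATION_START:
        return None  # Do not sum only the covered days of the window.
    values = [row[field] for row in rows]
    if None in values:
        return None  # Assumption: one null day makes the whole total null.
    return sum(values)


def split_coverage(row: dict) -> Optional[float]:
    """Hypothetical helper: fraction of calls classified as read or write."""
    counts = [row[bucket] for bucket in BUCKETS]
    if None in counts or sum(counts) == 0:
        return None
    read, write, _unclassified = counts
    return (read + write) / sum(counts)


# Made-up per-day rows for one connector.
rows = [
    {"read_call_count": 6, "write_call_count": 2, "unclassified_call_count": 2},
    {"read_call_count": 4, "write_call_count": 1, "unclassified_call_count": 5},
]
print(total_calls(date(2026, 6, 2), rows, "read_call_count"))   # 10
print(total_calls(date(2026, 5, 28), rows, "read_call_count"))  # None
print(split_coverage(rows[0]))                                  # 0.8
```

The window start is passed separately because a window can begin before the first day that returned a row.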

### Analytics Connector Chat Cowork Unified Chat Metrics

- `AnalyticsConnectorChatCoworkUnifiedChatMetrics object`

  A connector's use in chat conversations recorded while members had
  Chat and Cowork unified turned on.

  - `distinct_conversation_connector_used_count: number or null`

    Same measure as `chat_metrics.distinct_conversation_connector_used_count`, for activity recorded while members had Chat and Cowork unified turned on. Approximate (typical error <2%) in date-range mode. Null on aggregated rows where a distinct count cannot be computed.

### Analytics Connector Chat Cowork Unified Metrics

- `AnalyticsConnectorChatCoworkUnifiedMetrics object`

  A connector's use in Chat and Cowork unified on one day: `chat` holds its
  use in chat conversations and `sessions` its use in Cowork sessions.

  - `chat: AnalyticsConnectorChatCoworkUnifiedChatMetrics`

    A connector's use in chat conversations recorded while members had
    Chat and Cowork unified turned on.

    - `distinct_conversation_connector_used_count: number or null`

      Same measure as `chat_metrics.distinct_conversation_connector_used_count`, for activity recorded while members had Chat and Cowork unified turned on. Approximate (typical error <2%) in date-range mode. Null on aggregated rows where a distinct count cannot be computed.

  - `sessions: AnalyticsConnectorChatCoworkUnifiedSessionsMetrics`

    A connector's use in Cowork sessions recorded while members had
    Chat and Cowork unified turned on.

    - `distinct_session_connector_used_count: number or null`

      Same measure as `cowork_metrics.distinct_session_connector_used_count`, for activity recorded while members had Chat and Cowork unified turned on. Approximate (typical error <2%) in date-range mode. Null on aggregated rows where a distinct count cannot be computed.
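
This object can be absent from a row altogether, and each count inside it can be null, so a reader has three states to tell apart. A minimal sketch, assuming the row is already decoded from JSON; the helper name, display labels, and sample value are illustrative.

```python
from typing import Optional


def describe_unified(row: dict) -> dict[str, str]:
    """Hypothetical helper: render the unified counts without turning null into 0."""
    unified = row.get("chat_cowork_unified_metrics")
    if unified is None:
        # The key was omitted or its value was null.
        return {"chat": "unavailable", "sessions": "unavailable"}

    def render(count: Optional[int]) -> str:
        return "not computed" if count is None else str(count)

    # Conversations and sessions are different units, so they stay separate.
    return {
        "chat": render(unified["chat"]["distinct_conversation_connector_used_count"]),
        "sessions": render(unified["sessions"]["distinct_session_connector_used_count"]),
    }


# Made-up row: chat count present, session count null.
row = {
    "chat_cowork_unified_metrics": {
        "chat": {"distinct_conversation_connector_used_count": 12},
        "sessions": {"distinct_session_connector_used_count": None},
    }
}
print(describe_unified(row))  # {'chat': '12', 'sessions': 'not computed'}
```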

### Analytics Connector Chat Cowork Unified Sessions Metrics

- `AnalyticsConnectorChatCoworkUnifiedSessionsMetrics object`

  A connector's use in Cowork sessions recorded while members had
  Chat and Cowork unified turned on.

  - `distinct_session_connector_used_count: number or null`

    Same measure as `cowork_metrics.distinct_session_connector_used_count`, for activity recorded while members had Chat and Cowork unified turned on. Approximate (typical error <2%) in date-range mode. Null on aggregated rows where a distinct count cannot be computed.

### Analytics Connector Chat Metrics

- `AnalyticsConnectorChatMetrics object`

  Claude.ai activity metrics for a single connector on a given day.

  - `distinct_conversation_connector_used_count: number or null`

    Number of distinct conversations in which the connector was used. Approximate (typical error <2%) in date-range mode. Null on aggregated rows where a distinct count cannot be computed.

### Analytics Connector Claude Code Metrics

- `AnalyticsConnectorClaudeCodeMetrics object`

  Claude Code activity metrics for a single connector on a given day.

  - `distinct_session_connector_used_count: number or null`

    Number of distinct Claude Code sessions in which the connector was used. Approximate (typical error <2%) in date-range mode. Null on aggregated rows where a distinct count cannot be computed.

### Analytics Connector Cowork Metrics

- `AnalyticsConnectorCoworkMetrics object`

  Cowork activity metrics for a single connector on a given day.

  - `distinct_session_connector_used_count: number or null`

    Number of distinct Cowork sessions in which the connector was used. Approximate (typical error <2%) in date-range mode. Null on aggregated rows where a distinct count cannot be computed.

### Analytics Connector Group By

- `AnalyticsConnectorGroupBy = "product" or "rbac_group_id" or "user_id"`

  A dimension to group connector activity by.

  - `"product"`

  - `"rbac_group_id"`

  - `"user_id"`
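
These dimensions are sent as `group_by[]` entries and come back as flat keys on each row. A rough sketch of both directions, assuming that multiple dimensions are sent by repeating `group_by[]` and that dates use `YYYY-MM-DD`; the helper names and sample row are hypothetical.

```python
from urllib.parse import urlencode


def build_query(start: str, end: str, dimensions: list[str]) -> str:
    """Hypothetical helper: build a date-range query string with grouping."""
    params = [("starting_date", start), ("ending_date", end)]
    # Assumption: one repeated group_by[] parameter per dimension.
    params += [("group_by[]", dim) for dim in dimensions]
    # safe="[]" leaves the brackets unescaped so the output is easy to read.
    return urlencode(params, safe="[]")


def group_key(row: dict, dimensions: list[str]) -> tuple:
    """Hypothetical helper: the flat group keys that identify a row's cut."""
    return tuple(row.get(dim) for dim in dimensions)


dims = ["product", "user_id"]
query = build_query("2026-06-02", "2026-06-08", dims)
# The user ID below is made up.
key = group_key({"product": "cowork", "user_id": "user_example"}, dims)
print(query)
print(key)  # ('cowork', 'user_example')
```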

### Analytics Connector Office Metrics

- `AnalyticsConnectorOfficeMetrics object`

  Office Agent activity metrics for a single connector on a given day, broken out by Office product.

  - `excel: AnalyticsConnectorOfficeProductMetrics`

    Office Agent activity metrics for a single connector on a given day within one Office product.

    - `distinct_session_connector_used_count: number or null`

      Number of distinct Office Agent sessions in which the connector was used. Approximate (typical error <2%) in date-range mode. Null on aggregated rows where a distinct count cannot be computed.

  - `outlook: AnalyticsConnectorOfficeProductMetrics`

    Office Agent activity metrics for a single connector on a given day within one Office product.

  - `powerpoint: AnalyticsConnectorOfficeProductMetrics`

    Office Agent activity metrics for a single connector on a given day within one Office product.

  - `word: AnalyticsConnectorOfficeProductMetrics`

    Office Agent activity metrics for a single connector on a given day within one Office product.

### Analytics Connector Office Product Metrics

- `AnalyticsConnectorOfficeProductMetrics object`

  Office Agent activity metrics for a single connector on a given day within one Office product.

  - `distinct_session_connector_used_count: number or null`

    Number of distinct Office Agent sessions in which the connector was used. Approximate (typical error <2%) in date-range mode. Null on aggregated rows where a distinct count cannot be computed.

### Analytics Core Code Metrics

- `AnalyticsCoreCodeMetrics object`

  Core Claude Code activity metrics for a single user on a given day.

  - `artifacts_created_count: number`

    Number of artifacts created in Claude Code sessions: an artifact counts once, on the day a session first saves it. Counted from 2026-08-17; 0 on earlier days. Exact in date-range mode: a creation belongs to exactly one day, so the per-day counts never overlap and their sum over the window is the exact count of distinct creations in it.

  - `commit_count: number`

    Number of commits made via Claude Code

  - `distinct_session_count: number or null`

    Number of distinct Claude Code sessions. On aggregated rows and in date-range mode, this is the sum of the per-day distinct counts. A session almost never crosses a UTC day boundary, so in practice the sum equals the true distinct count.

  - `lines_of_code: AnalyticsLinesOfCode`

    Lines of code added and removed via Claude Code.

    - `added_count: number`

      Lines of code added

    - `removed_count: number`

      Lines of code removed

  - `pull_request_count: number`

    Number of pull requests created via Claude Code
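
Because artifact creations belong to one day and session counts are summed per day, per-day rows of this object can be rolled up by addition. A minimal sketch, assuming commit, pull request, and line counts are likewise additive and that one null session count makes the total null; the helper name and sample values are made up.

```python
# Assumption: commits and pull requests are per-day event counts that add up.
ADDITIVE = ("artifacts_created_count", "commit_count", "pull_request_count")


def roll_up(days: list[dict]) -> dict:
    """Hypothetical helper: combine per-day AnalyticsCoreCodeMetrics objects."""
    total = {field: sum(day[field] for day in days) for field in ADDITIVE}
    total["lines_of_code"] = {
        key: sum(day["lines_of_code"][key] for day in days)
        for key in ("added_count", "removed_count")
    }
    sessions = [day["distinct_session_count"] for day in days]
    # Assumption: propagate null instead of treating it as zero.
    total["distinct_session_count"] = None if None in sessions else sum(sessions)
    return total


# Made-up rows for one user on two days.
days = [
    {"artifacts_created_count": 1, "commit_count": 3, "pull_request_count": 1,
     "distinct_session_count": 2,
     "lines_of_code": {"added_count": 120, "removed_count": 30}},
    {"artifacts_created_count": 0, "commit_count": 2, "pull_request_count": 0,
     "distinct_session_count": 1,
     "lines_of_code": {"added_count": 40, "removed_count": 10}},
]
window = roll_up(days)
print(window["commit_count"], window["distinct_session_count"])  # 5 3
```

A window that starts before 2026-08-17 covers `artifacts_created_count` only from that date onward, since earlier days report 0.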

### Analytics Cowork Metrics

- `AnalyticsCoworkMetrics object`

  Cowork activity metrics for a single user on a given day.

  - `action_count: number`

    Number of tool actions completed in Cowork sessions

  - `artifacts_created_count: number`

    Number of artifacts created in Cowork sessions: an artifact counts once, on the day a session first saves it. Counted from 2026-08-17; 0 on earlier days. Exact in date-range mode: a creation belongs to exactly one day, so the per-day counts never overlap and their sum over the window is the exact count of distinct creations in it.

  - `connectors_used_count: number`

    Total number of connector invocations in Cowork sessions

  - `dispatch_turn_count: number`

    Number of Dispatch (background agent) turns completed

  - `distinct_connectors_used_count: number or null`

    Number of distinct connectors used in Cowork sessions. Approximate (typical error <2%) in date-range mode. Null on aggregated rows where a distinct count cannot be computed.

  - `distinct_plugins_used_count: number or null`

    Number of distinct plugins used in Cowork sessions. Null while Cowork plugin-use metrics are not enabled for this organization. Approximate (typical error <2%) in date-range mode. Null on aggregated rows where a distinct count cannot be computed.

  - `distinct_session_count: number or null`

    Number of distinct Cowork sessions. Approximate (typical error <2%) in date-range mode. Null on aggregated rows where a distinct count cannot be computed.

  - `distinct_skills_used_count: number or null`

    Number of distinct skills used in Cowork sessions. Approximate (typical error <2%) in date-range mode. Null on aggregated rows where a distinct count cannot be computed.

  - `edit_tool_count: number or null`

    Number of successful Edit tool calls in Cowork sessions. Null while the file-edit metrics are not enabled for this organization.

  - `file_edit_count: number or null`

    Number of successful file-edit tool calls (Edit, MultiEdit, Write, NotebookEdit) in Cowork sessions. Null, never 0, while the file-edit metrics are not enabled for this organization.

  - `message_count: number`

    Number of messages sent in Cowork sessions

  - `multi_edit_tool_count: number or null`

    Number of successful MultiEdit tool calls in Cowork sessions. Null while the file-edit metrics are not enabled for this organization.

  - `notebook_edit_tool_count: number or null`

    Number of successful NotebookEdit tool calls in Cowork sessions. Null while the file-edit metrics are not enabled for this organization.

  - `plugins_used_count: number or null`

    Total number of plugin invocations in Cowork sessions. Null while Cowork plugin-use metrics are not enabled for this organization.

  - `sessions_with_file_edits_count: number or null`

    Number of distinct Cowork sessions with at least one successful file-edit tool call. Null while the file-edit metrics are not enabled for this organization. Approximate (typical error <2%) in date-range mode. Null on aggregated rows where a distinct count cannot be computed.

  - `skills_used_count: number`

    Total number of skill invocations in Cowork sessions

  - `write_tool_count: number or null`

    Number of successful Write tool calls in Cowork sessions. Null while the file-edit metrics are not enabled for this organization.
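
For the file-edit fields, null means the metrics are not enabled, while 0 means no edits were made. One way to keep that distinction when breaking `file_edit_count` down by tool, assuming the four per-tool counts are non-null whenever the total is and add up to it; the helper name and sample values are illustrative.

```python
from typing import Optional

TOOL_FIELDS = {
    "Edit": "edit_tool_count",
    "MultiEdit": "multi_edit_tool_count",
    "Write": "write_tool_count",
    "NotebookEdit": "notebook_edit_tool_count",
}


def file_edit_shares(metrics: dict) -> Optional[dict[str, float]]:
    """Hypothetical helper: each tool's share of successful file-edit calls."""
    total = metrics["file_edit_count"]
    if total is None:
        return None  # File-edit metrics are not enabled for the organization.
    # Assumption: the per-tool counts are present and sum to the total.
    return {
        tool: metrics[field] / total if total else 0.0
        for tool, field in TOOL_FIELDS.items()
    }


# Made-up counts for one user on one day.
sample = {"file_edit_count": 8, "edit_tool_count": 6, "multi_edit_tool_count": 1,
          "write_tool_count": 1, "notebook_edit_tool_count": 0}
print(file_edit_shares(sample)["Edit"])             # 0.75
print(file_edit_shares({"file_edit_count": None}))  # None
```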

### Analytics Design Metrics

- `AnalyticsDesignMetrics object`

  Claude Design activity metrics for a single user on a given day.

  - `distinct_projects_created_count: number`

    Number of distinct Claude Design projects created. Exact in date-range mode: a creation belongs to exactly one day, so the per-day counts never overlap and their sum over the window is the exact count of distinct creations in it.

  - `distinct_projects_used_count: number or null`

    Number of distinct Claude Design projects the user worked in. Approximate (typical error <2%) in date-range mode. Null on aggregated rows where a distinct count cannot be computed.

  - `distinct_session_count: number or null`

    Number of distinct Claude Design sessions. Approximate (typical error <2%) in date-range mode. Null on aggregated rows where a distinct count cannot be computed.

  - `message_count: number`

    Number of messages sent in Claude Design sessions
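
A toy model shows why per-day creation counts can be summed while per-day usage counts cannot: a project is created on one day but can be used on many. The project IDs and helper names are made up, and the sets stand in for data the API reports only as counts.

```python
# Made-up project IDs, one set per day.
created_by_day = [{"p1", "p2"}, {"p3"}]     # Each ID appears on exactly one day.
used_by_day = [{"p1", "p2"}, {"p2", "p3"}]  # p2 is used on both days.


def summed(days: list[set[str]]) -> int:
    """Hypothetical helper: add up the per-day distinct counts."""
    return sum(len(day) for day in days)


def distinct(days: list[set[str]]) -> int:
    """Hypothetical helper: count distinct IDs across the whole window."""
    return len(set().union(*days))


print(summed(created_by_day), distinct(created_by_day))  # 3 3
print(summed(used_by_day), distinct(used_by_day))        # 4 3
```

Summing daily `distinct_projects_used_count` values would count `p2` twice, so the date-range value is the better choice for a window, even though it is approximate.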

### Analytics Lines Of Code

- `AnalyticsLinesOfCode object`

  Lines of code added and removed via Claude Code.

  - `added_count: number`

    Lines of code added

  - `removed_count: number`

    Lines of code removed

### Analytics Office Metrics

- `AnalyticsOfficeMetrics object`

  Office Agent activity metrics for a single user on a given day, broken out by Office product.

  - `excel: AnalyticsOfficeProductMetrics`

    Office Agent activity metrics for a single user on a given day within one Office product.

    - `connectors_used_count: number`

      Number of MCP connector invocations

    - `distinct_connectors_used_count: number or null`

      Number of distinct MCP connectors used. Approximate (typical error <2%) in date-range mode. Null on aggregated rows where a distinct count cannot be computed.

    - `distinct_session_count: number or null`

      Number of distinct Office Agent sessions. Approximate (typical error <2%) in date-range mode. Null on aggregated rows where a distinct count cannot be computed.

    - `distinct_skills_used_count: number or null`

      Number of distinct skills used. Approximate (typical error <2%) in date-range mode. Null on aggregated rows where a distinct count cannot be computed.

    - `message_count: number`

      Number of messages sent

    - `skills_used_count: number`

      Number of skill invocations

  - `outlook: AnalyticsOfficeProductMetrics`

    Office Agent activity metrics for a single user on a given day within one Office product.

  - `powerpoint: AnalyticsOfficeProductMetrics`

    Office Agent activity metrics for a single user on a given day within one Office product.

  - `word: AnalyticsOfficeProductMetrics`

    Office Agent activity metrics for a single user on a given day within one Office product.
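
All four products share the same shape, so totals across Office can be computed in one pass. A minimal sketch, assuming only the event counts are safe to add: the same connector or skill may be used in several products, so the `distinct_*` fields are left per product. The helper names and sample values are made up.

```python
PRODUCTS = ("excel", "outlook", "powerpoint", "word")
# Assumption: these event counts do not overlap between products.
EVENT_COUNTS = ("connectors_used_count", "message_count", "skills_used_count")


def office_totals(office: dict) -> dict[str, int]:
    """Hypothetical helper: add event counts across the four Office products."""
    return {
        field: sum(office[product][field] for product in PRODUCTS)
        for field in EVENT_COUNTS
    }


def counts(connectors: int, messages: int, skills: int) -> dict[str, int]:
    """Build a partial per-product object holding only the event counts."""
    return dict(zip(EVENT_COUNTS, (connectors, messages, skills)))


# Made-up values for one user on one day.
office = {"excel": counts(2, 10, 1), "outlook": counts(0, 4, 0),
          "powerpoint": counts(1, 3, 2), "word": counts(0, 0, 0)}
print(office_totals(office)["message_count"])  # 17
```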

### Analytics Office Product Metrics

- `AnalyticsOfficeProductMetrics object`

  Office Agent activity metrics for a single user on a given day within one Office product.

  - `connectors_used_count: number`

    Number of MCP connector invocations

  - `distinct_connectors_used_count: number or null`

    Number of distinct MCP connectors used. Approximate (typical error <2%) in date-range mode. Null on aggregated rows where a distinct count cannot be computed.

  - `distinct_session_count: number or null`

    Number of distinct Office Agent sessions. Approximate (typical error <2%) in date-range mode. Null on aggregated rows where a distinct count cannot be computed.

  - `distinct_skills_used_count: number or null`

    Number of distinct skills used. Approximate (typical error <2%) in date-range mode. Null on aggregated rows where a distinct count cannot be computed.

  - `message_count: number`

    Number of messages sent

  - `skills_used_count: number`

    Number of skill invocations

### Analytics Order

- `AnalyticsOrder = "asc" or "desc"`

  Sort direction: `asc` or `desc`. Applies to `order_by`, or to the endpoint's default sort field when `order_by` is omitted. Defaults to `desc` when `order_by` names a metric (a top-N ranking) and to `asc` for the endpoint's default sort field.

  - `"asc"`

  - `"desc"`
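
The default direction depends on what `order_by` names. A small sketch of that rule; the helper name is made up for illustration.

```python
from typing import Optional

# A subset of the metric fields that the skills endpoint accepts in `order_by`.
METRIC_FIELDS = {"invocation_count", "distinct_user_count"}


def effective_order(order: Optional[str], order_by: Optional[str]) -> str:
    """Hypothetical helper: resolve the sort direction for a request."""
    if order is not None:
        return order  # An explicit direction is used as given.
    if order_by in METRIC_FIELDS:
        return "desc"  # Top-N ranking: largest values first.
    return "asc"  # The endpoint's sort column, used when order_by is omitted, defaults to asc.


print(effective_order(None, "invocation_count"))   # desc
print(effective_order(None, None))                 # asc
print(effective_order("asc", "invocation_count"))  # asc
```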

### Analytics Plugin Activity

- `AnalyticsPluginActivity object`

  Per-plugin install and invocation activity for a given day.

  With `group_by[]=user_id` / `rbac_group_id` / `product`, each row is one
  (plugin, user), (plugin, group), or (plugin, product) cut: the flat
  `user_id` / `rbac_group_id` / `product` keys identify the cut and the counts
  are scoped to it. On this endpoint, `product` is only ever `cowork`,
  `claude_code`, or `chat_cowork_unified`.

  - `claude_code_metrics: AnalyticsPluginClaudeCodeMetrics`

    Claude Code activity metrics for a single plugin on a given day.

    - `distinct_session_plugin_used_count: number or null`

      Number of distinct Claude Code sessions in which the plugin was invoked. Null on aggregated rows where a distinct count cannot be computed.

  - `cowork_metrics: AnalyticsPluginCoworkMetrics`

    Cowork activity metrics for a single plugin on a given day.

    - `distinct_session_plugin_used_count: number or null`

      Number of distinct Cowork sessions in which the plugin was invoked. Null on aggregated rows where a distinct count cannot be computed.

  - `distinct_user_count: number`

    Number of distinct users with recorded install or invocation activity for the plugin on the requested day, including users who only installed it. In date-range mode, the value is recomputed as an exact distinct count over the requested window, never a sum of per-day values.

  - `install_count: number or null`

    Number of distinct users who installed the plugin on the requested day. In date-range mode, the value is recomputed as an exact distinct count over the requested window, never a sum of per-day values.

  - `invocation_count: number`

    Number of plugin invocations on the requested day

  - `organization_plugin_id: string or null`

    ID of the organization's own plugin that matches this row; the Plugins API uses the same ID. Null if there is no match or the ID is unknown. Usage reported for this ID may include other plugins with the same name. A future API version will move this ID to `plugin_id`.

  - `plugin_id: string or null`

    Currently the same as `qualified_plugin_name`. A future API version will return the plugin's ID (see `organization_plugin_id`) here instead.

  - `plugin_name: string`

    Name of the plugin

  - `qualified_plugin_name: string or null`

    Plugin name and marketplace name joined by `@` (e.g. `serena@claude-plugins-official`). Null if unknown.

  - `chat_cowork_unified_metrics: optional AnalyticsPluginChatCoworkUnifiedMetrics or null`

    Plugin use recorded while members had Chat and Cowork unified (Cowork's features inside claude.ai chat) turned on. A count is null in date-range mode where it cannot be computed. Omitted from the response where Chat and Cowork unified is not available.

    - `distinct_session_plugin_used_count: number or null`

      Same measure as `cowork_metrics.distinct_session_plugin_used_count`, for activity recorded while members had Chat and Cowork unified turned on. Null on aggregated rows where a distinct count cannot be computed.

  - `product: optional string or null`

    Product that produced this row's activity: one of `chat`, `claude_code`, `cowork`, `office_agent`, or `chat_cowork_unified` (Chat and Cowork unified). These are the canonical Cost & Usage product names; an `office_agent` row's per-surface breakdown is in its `office_metrics`. On `/plugins` only `cowork`, `claude_code` and `chat_cowork_unified` occur (the only surfaces with plugin attribution); on `/artifacts` only `chat`, `claude_code`, `cowork` and `chat_cowork_unified` occur (the surfaces that create artifacts); `/apps/chat/projects` does not support the product dimension (a `product` entry in `group_by[]` or `filter[]` there is rejected). Present only when the request grouped by `product`.

  - `rbac_group_id: optional string or null`

    Tagged RBAC group identifier (`rbac_group_...`), matching the spend-limits API spelling. Present only when the request grouped by `rbac_group_id`.

  - `rbac_group_name: optional string or null`

    Resolved RBAC group display name, returned alongside `rbac_group_id` when name resolution is available. Null if the group has been deleted or its name could not be resolved; `rbac_group_id` remains the stable key.

  - `user_id: optional string or null`

    Tagged user identifier (e.g. `user_...`). Present only when the request grouped by `user_id`.
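
Since the meaning of `plugin_id` is due to change, a client may prefer to key rows on `qualified_plugin_name`. A minimal sketch under that assumption; the helper names are hypothetical, and splitting on the last `@` is inferred from the example value rather than specified.

```python
from typing import Optional


def plugin_key(row: dict) -> str:
    """Hypothetical helper: a row key that does not depend on plugin_id."""
    # Falling back to the bare name can merge same-named plugins.
    return row["qualified_plugin_name"] or row["plugin_name"]


def split_qualified(name: str) -> tuple[str, Optional[str]]:
    """Hypothetical helper: split a key into (plugin, marketplace)."""
    # Assumption: the marketplace is whatever follows the last "@".
    plugin, separator, marketplace = name.rpartition("@")
    return (plugin, marketplace) if separator else (name, None)


known = {"plugin_name": "serena",
         "qualified_plugin_name": "serena@claude-plugins-official"}
unknown = {"plugin_name": "serena", "qualified_plugin_name": None}
print(split_qualified(plugin_key(known)))    # ('serena', 'claude-plugins-official')
print(split_qualified(plugin_key(unknown)))  # ('serena', None)
```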

### Analytics Plugin Chat Cowork Unified Metrics

- `AnalyticsPluginChatCoworkUnifiedMetrics object`

  A plugin's use in Cowork sessions recorded while members had Chat
  and Cowork unified turned on.

  - `distinct_session_plugin_used_count: number or null`

    Same measure as `cowork_metrics.distinct_session_plugin_used_count`, for activity recorded while members had Chat and Cowork unified turned on. Null on aggregated rows where a distinct count cannot be computed.

### Analytics Plugin Claude Code Metrics

- `AnalyticsPluginClaudeCodeMetrics object`

  Claude Code activity metrics for a single plugin on a given day.

  - `distinct_session_plugin_used_count: number or null`

    Number of distinct Claude Code sessions in which the plugin was invoked. Null on aggregated rows where a distinct count cannot be computed.

### Analytics Plugin Cowork Metrics

- `AnalyticsPluginCoworkMetrics object`

  Cowork activity metrics for a single plugin on a given day.

  - `distinct_session_plugin_used_count: number or null`

    Number of distinct Cowork sessions in which the plugin was invoked. Null on aggregated rows where a distinct count cannot be computed.

### Analytics Plugin Group By

- `AnalyticsPluginGroupBy = "product" or "rbac_group_id" or "user_id"`

  A dimension to group plugin activity by.

  - `"product"`

  - `"rbac_group_id"`

  - `"user_id"`

### Analytics Project Activity

- `AnalyticsProjectActivity object`

  Per-project activity data for a given day.

  - `created_at: string or null`

    Project creation timestamp in RFC 3339 format. Null if the project was deleted before attribution was recorded.

    format: date-time

  - `created_by: AnalyticsUser or null`

    User who created the project. Null if the project was deleted before attribution was recorded, or if the creator's account no longer exists.

    - `type: "user"`

      Object type. Always `user`.

      default: user

    - `id: string`

      Tagged user identifier (e.g. `user_...`)

    - `email_address: string`

      Email address of the user

  - `distinct_conversation_count: number or null`

    Number of distinct conversations in the project. Null on aggregated rows where a distinct count cannot be computed.

  - `distinct_user_count: number`

    Number of distinct users who used the project on the requested day. In date-range mode, the value is recomputed as an exact distinct count over the requested window, never a sum of per-day values.

  - `message_count: number`

    Number of messages sent in the project on the requested day

  - `project_id: string`

    Tagged project identifier (e.g. `claude_proj_...`)

  - `project_name: string`

    Name of the project

  - `rbac_group_id: optional string or null`

    Tagged RBAC group identifier (`rbac_group_...`), matching the spend-limits API spelling. Present only when the request grouped by `rbac_group_id`.

  - `rbac_group_name: optional string or null`

    Resolved RBAC group display name, returned alongside `rbac_group_id` when name resolution is available. Null if the group has been deleted or its name could not be resolved; `rbac_group_id` remains the stable key.

  - `user_id: optional string or null`

    Tagged user identifier (e.g. `user_...`). Present only when the request grouped by `user_id`.
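
The attribution fields on a project row can be null, and the group fields can be null or absent. One way to flatten them for reporting, assuming the row is already decoded from JSON; the helper name, output keys, and sample values are made up.

```python
from datetime import datetime


def summarize_project(row: dict) -> dict:
    """Hypothetical helper: flatten the nullable fields of a project row."""
    created_at = row["created_at"]
    creator = row["created_by"]
    return {
        "project_id": row["project_id"],
        # Rewriting "Z" keeps fromisoformat working before Python 3.11.
        "created_at": (
            datetime.fromisoformat(created_at.replace("Z", "+00:00"))
            if created_at else None
        ),
        "creator_email": creator["email_address"] if creator else None,
        # Show the group name when it resolved, otherwise the stable ID.
        "group_label": row.get("rbac_group_name") or row.get("rbac_group_id"),
    }


# Made-up row: the creator's account and the group name are both gone.
row = {"project_id": "claude_proj_example", "created_at": "2026-01-15T09:30:00Z",
       "created_by": None, "rbac_group_id": "rbac_group_example",
       "rbac_group_name": None}
summary = summarize_project(row)
print(summary["creator_email"], summary["group_label"])  # None rbac_group_example
```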

### Analytics Project Group By

- `AnalyticsProjectGroupBy = "rbac_group_id" or "user_id"`

  A dimension to group chat project activity by.

  - `"rbac_group_id"`

  - `"user_id"`
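
Unlike the connector and plugin enums, this one has no `product` value, and `/apps/chat/projects` rejects it. A client could catch that before sending a request, as in this sketch; the resource labels and helper name are hypothetical, while the allowed values come from the three enums.

```python
# The keys are hypothetical labels, not endpoint paths.
ALLOWED_GROUP_BY = {
    "connectors": {"product", "rbac_group_id", "user_id"},
    "plugins": {"product", "rbac_group_id", "user_id"},
    "projects": {"rbac_group_id", "user_id"},
}


def unsupported_dimensions(resource: str, dimensions: list[str]) -> list[str]:
    """Hypothetical helper: list requested dimensions the resource lacks."""
    return [dim for dim in dimensions if dim not in ALLOWED_GROUP_BY[resource]]


print(unsupported_dimensions("projects", ["product", "user_id"]))  # ['product']
print(unsupported_dimensions("plugins", ["product", "user_id"]))   # []
```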

### Analytics Science Metrics

- `AnalyticsScienceMetrics object`

  Claude Science activity metrics for a single user on a given day.

  - `delegation_count: number`

    Number of delegations (handoffs to a specialized agent) in Claude Science sessions

  - `distinct_session_count: number or null`

    Number of distinct Claude Science sessions. Approximate (typical error <2%) in date-range mode. Null on aggregated rows where a distinct count cannot be computed.

  - `message_count: number`

    Number of messages sent in Claude Science sessions

  - `remote_compute_job_count: number`

    Number of remote compute jobs launched from Claude Science sessions

  - `skills_used_count: number`

    Total number of skill invocations in Claude Science sessions

### Analytics Single Day Activity Summary
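
The three adoption-rate fields of this object share one formula: active users divided by `assigned_seat_count`, times 100. A minimal sketch, assuming DAU, WAU, and MAU correspond to the `*_active_user_count` fields; the helper name and sample values are made up.

```python
from typing import Optional

WINDOWS = ("daily", "weekly", "monthly")


def adoption_rates(summary: dict) -> dict[str, Optional[float]]:
    """Hypothetical helper: recompute the adoption rates from the raw counts."""
    seats = summary["assigned_seat_count"]
    if seats is None:
        # Seats are null for RBAC-scoped responses.
        return {window: None for window in WINDOWS}
    # Assumption: DAU/WAU/MAU map to these three count fields.
    return {
        window: summary[f"{window}_active_user_count"] / seats * 100
        for window in WINDOWS
    }


# Made-up summary entry.
entry = {"assigned_seat_count": 200, "daily_active_user_count": 50,
         "weekly_active_user_count": 100, "monthly_active_user_count": 150}
print(adoption_rates(entry))  # {'daily': 25.0, 'weekly': 50.0, 'monthly': 75.0}
```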

- `AnalyticsSingleDayActivitySummary object`

  Per-day entry in the `/summaries` response.

  - `assigned_seat_count: number or null`

    Number of seats currently assigned to members. Null when the response is scoped to an RBAC group, because seat assignment is org-wide and has no per-group analogue.

  - `cowork_daily_active_user_count: number`

    Number of users with Cowork activity on the requested day

  - `cowork_monthly_active_user_count: number`

    Number of users with Cowork activity in the 30-day rolling window

  - `cowork_weekly_active_user_count: number`

    Number of users with Cowork activity in the 7-day rolling window

  - `daily_active_user_count: number`

    Number of users with token consumption on the requested day

  - `daily_adoption_rate: number or null`

    Percentage of assigned seats with activity on the requested day (`DAU / assigned_seat_count * 100`, where DAU is daily active users). Null when the response is scoped to an RBAC group.

  - `ending_at: string`

    End of the aggregation period (exclusive), UTC midnight in RFC 3339 format (e.g. `2026-01-16T00:00:00Z`).

    format: date-time

  - `monthly_active_user_count: number`

    Number of users with token consumption in the 30-day rolling window

  - `monthly_adoption_rate: number or null`

    Percentage of assigned seats with activity in the 30-day rolling window (`MAU / assigned_seat_count * 100`, where MAU is monthly active users). Null when the response is scoped to an RBAC group.

  - `pending_invite_count: number or null`

    Number of pending invitations to join the organization. Null when the response is scoped to an RBAC group.

  - `starting_at: string`

    Start of the aggregation period (inclusive), UTC midnight in RFC 3339 format (e.g. `2026-01-15T00:00:00Z`).

    format: date-time

  - `weekly_active_user_count: number`

    Number of users with token consumption in the 7-day rolling window

  - `weekly_adoption_rate: number or null`

    Percentage of assigned seats with activity in the 7-day rolling window (`WAU / assigned_seat_count * 100`, where WAU is weekly active users). Null when the response is scoped to an RBAC group.

  - `chat_cowork_unified_daily_active_user_count: optional number or null`

    Number of users with activity in Chat and Cowork unified on the requested day. Omitted from the response where Chat and Cowork unified is not available.

  - `chat_cowork_unified_monthly_active_user_count: optional number or null`

    Number of users with activity in Chat and Cowork unified in the 28-day rolling window (30 days when the request filters by `rbac_group_id`). Omitted from the response where Chat and Cowork unified is not available.

  - `chat_cowork_unified_weekly_active_user_count: optional number or null`

    Number of users with activity in Chat and Cowork unified in the 7-day rolling window. Omitted from the response where Chat and Cowork unified is not available.

  - `chat_daily_active_user_count: optional number or null`

    Number of users with claude.ai (chat) activity on the requested day. Omitted from the response while the per-product breakdown is not enabled for this organization.

  - `chat_monthly_active_user_count: optional number or null`

    Number of users with claude.ai (chat) activity in the 30-day rolling window. Omitted from the response while the per-product breakdown is not enabled for this organization.

  - `chat_weekly_active_user_count: optional number or null`

    Number of users with claude.ai (chat) activity in the 7-day rolling window. Omitted from the response while the per-product breakdown is not enabled for this organization.

  - `claude_code_daily_active_user_count: optional number or null`

    Number of users with Claude Code activity on the requested day. Omitted from the response while the per-product breakdown is not enabled for this organization.

  - `claude_code_monthly_active_user_count: optional number or null`

    Number of users with Claude Code activity in the 30-day rolling window. Omitted from the response while the per-product breakdown is not enabled for this organization.

  - `claude_code_weekly_active_user_count: optional number or null`

    Number of users with Claude Code activity in the 7-day rolling window. Omitted from the response while the per-product breakdown is not enabled for this organization.

  - `claude_design_daily_active_user_count: optional number or null`

    Number of users with Claude Design activity on the requested day. Omitted from the response while the per-product breakdown is not enabled for this organization.

  - `claude_design_monthly_active_user_count: optional number or null`

    Number of users with Claude Design activity in the 30-day rolling window. Omitted from the response while the per-product breakdown is not enabled for this organization.

  - `claude_design_weekly_active_user_count: optional number or null`

    Number of users with Claude Design activity in the 7-day rolling window. Omitted from the response while the per-product breakdown is not enabled for this organization.

  - `claude_tag_daily_active_user_count: optional number or null`

    Number of Slack users active in Claude Tag on the requested day. Counts distinct Slack users, including users who have not linked a Claude account, so it can exceed `daily_active_user_count` and `assigned_seat_count`. Null when the day has no measured value, when Claude Tag data cannot be read for the request, or when the response is scoped to an RBAC group (an unlinked user belongs to no group). Omitted from the response on deployments that do not offer Claude Tag reporting.

  - `claude_tag_monthly_active_user_count: optional number or null`

    Number of Slack users active in Claude Tag in the 28-day rolling window. Counts distinct Slack users, including users who have not linked a Claude account, so it can exceed `daily_active_user_count` and `assigned_seat_count`. Null when the day has no measured value, when Claude Tag data cannot be read for the request, or when the response is scoped to an RBAC group (an unlinked user belongs to no group). Omitted from the response on deployments that do not offer Claude Tag reporting.

  - `claude_tag_weekly_active_user_count: optional number or null`

    Number of Slack users active in Claude Tag in the 7-day rolling window. Counts distinct Slack users, including users who have not linked a Claude account, so it can exceed `daily_active_user_count` and `assigned_seat_count`. Null on a day with no measured value, when Claude Tag data cannot be read for the request, and when the response is scoped to an RBAC group, because an unlinked user belongs to no group. Omitted from the response on deployments that do not offer Claude Tag reporting.

  - `office_agent_daily_active_user_count: optional number or null`

    Number of users with Claude in Office activity on the requested day. Omitted from the response while the per-product breakdown is not enabled for this organization.

  - `office_agent_monthly_active_user_count: optional number or null`

    Number of users with Claude in Office activity in the 30-day rolling window. Omitted from the response while the per-product breakdown is not enabled for this organization.

  - `office_agent_weekly_active_user_count: optional number or null`

    Number of users with Claude in Office activity in the 7-day rolling window. Omitted from the response while the per-product breakdown is not enabled for this organization.

  - `science_daily_active_user_count: optional number or null`

    Number of users with Claude Science activity on the requested day. Omitted from the response while the per-product breakdown is not enabled for this organization.

  - `science_entitled_user_count: optional number or null`

    Number of users with a Claude Science seat entitlement (per-seat RBAC) at the time of the daily snapshot. This is the top of the Claude Science funnel and is independent of the org-level Claude Science toggle. Null when the response is scoped to an RBAC group, because entitlement is org-wide and has no per-group analogue. Omitted from the response while the per-product breakdown is not enabled for this organization.

  - `science_monthly_active_user_count: optional number or null`

    Number of users with Claude Science activity in the 30-day rolling window. Omitted from the response while the per-product breakdown is not enabled for this organization.

  - `science_weekly_active_user_count: optional number or null`

    Number of users with Claude Science activity in the 7-day rolling window. Omitted from the response while the per-product breakdown is not enabled for this organization.
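
The per-product fields above have three states: omitted, null, or a number. The following is a minimal sketch of telling them apart in a decoded JSON object. The field names come from this reference; the helper functions, the sample values, and the adoption ratio are illustrative assumptions, not part of the API.

```python
from typing import Any, Optional


def describe_count(summary: dict[str, Any], field: str) -> str:
    """Hypothetical helper: separate omitted, null, and measured values."""
    if field not in summary:
        return "not reported"  # key omitted, e.g. breakdown not enabled
    value = summary[field]
    if value is None:
        return "no value"  # key present but null, e.g. scoped to an RBAC group
    return str(value)


def science_adoption(summary: dict[str, Any]) -> Optional[float]:
    """Hypothetical ratio: monthly active users per entitled user."""
    entitled = summary.get("science_entitled_user_count")
    active = summary.get("science_monthly_active_user_count")
    if not entitled or active is None:
        return None  # missing, null, or zero denominator
    return active / entitled


# Assumed sample values, not real data.
summary = {
    "science_entitled_user_count": 200,
    "science_monthly_active_user_count": 50,
    "claude_tag_daily_active_user_count": None,
}

print(describe_count(summary, "claude_tag_daily_active_user_count"))  # no value
print(describe_count(summary, "office_agent_daily_active_user_count"))  # not reported
print(science_adoption(summary))  # 0.25
```

Treat the ratio as a rough indicator: the entitlement count is a daily snapshot, while the active count covers a 30-day window.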

### Analytics Skill Activity

- `AnalyticsSkillActivity object`

  Per-skill activity data for a given day.

  - `attributed_list_price: string or null`

    List-price (rate-card) value of the member requests attributed to this skill, as a decimal string in the minor unit of `currency` (cents for USD). The value comes from Claude Code, Cowork, and Office Agent request-level attribution and covers the requests that involved the skill, not the skill's incremental cost. Unlike `estimated_overage_spend`, it reflects usage value regardless of how the usage was funded (seat-covered usage counts), but it is undiscounted and does not tie to billed spend or the organization's spend reporting.

    claude.ai chat usage carries no request-level attribution and contributes nothing: the field is null on `chat` product rows, and on ungrouped rows it covers only the Claude Code + Cowork + Office Agent share (null when no attributable usage exists). It is also null under the same conditions as `estimated_overage_spend`: when spend reporting is not enabled for this organization, and on `office_agent` product cuts dated before 2026-06-18 (the Office Agent attribution data-start). "0" means attributable usage existed but none was attributed to this skill.

    Additive across days: date-range rollup mode returns the window's sum. On `group_by[]` and `filter[]` shapes, this amount and `estimated_overage_spend` can total below the ungrouped value for the same skill over the same date or range, because spend attributed to a member–skill pair with no counted usage on that day is excluded from those cuts.

  - `chat_metrics: AnalyticsSkillChatMetrics`

    Claude.ai activity metrics for a single skill on a given day.

    - `distinct_conversation_skill_used_count: number or null`

      Number of distinct conversations in which the skill was used. A skill counts as used only when it is explicitly activated — the model (or the user, via the skill's slash command) invokes it, reading its instructions into context as part of that activation. Skills that are merely installed or listed as available, or whose content reaches the context without an activation (preloaded, hook-injected, or read as a plain file), are not counted. Approximate (typical error <2%) in date-range mode. Null on aggregated rows where a distinct count cannot be computed.

  - `claude_code_metrics: AnalyticsSkillClaudeCodeMetrics`

    Claude Code activity metrics for a single skill on a given day.

    - `distinct_session_skill_used_count: number or null`

      Number of distinct Claude Code sessions in which the skill was used. A skill counts as used only when it is explicitly activated — the model (or the user, via the skill's slash command) invokes it, reading its instructions into context as part of that activation. Skills that are merely installed or listed as available, or whose content reaches the context without an activation (preloaded, hook-injected, or read as a plain file), are not counted. Approximate (typical error <2%) in date-range mode. Null on aggregated rows where a distinct count cannot be computed.

  - `cowork_metrics: AnalyticsSkillCoworkMetrics`

    Cowork activity metrics for a single skill on a given day.

    - `distinct_session_skill_used_count: number or null`

      Number of distinct Cowork sessions in which the skill was used. A skill counts as used only when it is explicitly activated — the model (or the user, via the skill's slash command) invokes it, reading its instructions into context as part of that activation. Skills that are merely installed or listed as available, or whose content reaches the context without an activation (preloaded, hook-injected, or read as a plain file), are not counted. Approximate (typical error <2%) in date-range mode. Null on aggregated rows where a distinct count cannot be computed.

  - `currency: string or null`

    Currency for this row's monetary fields (`estimated_overage_spend` and `attributed_list_price`), as an uppercase ISO-4217 code. Always "USD" when either amount is populated; null whenever both amounts are null.

  - `distinct_user_count: number`

    Number of distinct users who used the skill on the requested day. In date-range mode, it is recomputed as an exact distinct count over the requested window, never a sum of per-day values. A skill counts as used only when it is explicitly activated: the model (or the user, via the skill's slash command) invokes it, reading its instructions into context as part of that activation. Skills that are merely installed or listed as available, or whose content reaches the context without an activation (preloaded, hook-injected, or read as a plain file), are not counted.

  - `enable_count: number or null`

    Number of distinct accounts that enabled this skill on the requested day (claude.ai only; the skill analog of plugin `install_count`). The count is org-wide. It is null when enable reporting is not enabled for this organization, or when the request scopes to `user_id` / `rbac_group_id` / `product` via `group_by[]` or `filter[]` (an org-wide count would be misleading on per-cut rows). It is a distinct count, not an event count: summing across days double-counts members who enable the skill on more than one day, so it is also null in date-range rollup mode (`starting_date`/`ending_date`).

  - `estimated_overage_spend: string or null`

    Estimated overage spend attributed to this skill, as a decimal string in the minor unit of `currency` (cents for USD; "1250" is $12.50, fractional cents possible). It allocates each member's daily post-discount, pre-credit metered overage spend across the skills the member used. The cost basis is the same as the organization's spend reporting and the Cost & Usage API, so per-skill figures are directly comparable. Spend with no skill attribution, including any member-day without skill invocations, is not represented, so skill rows sum to at most those totals.

    Overage only: usage covered by included seat allowances bills nothing and allocates $0 here; see `attributed_list_price` for the funding-independent usage-value companion. Claude Code, Cowork, and Office Agent spend use request-level skill attribution; claude.ai chat spend is approximated proportionally to skill-invoking messages. This is an estimate, not a billing number, and it is the cost of the requests/messages that involved the skill, not the skill's incremental cost (the same request would still have cost something without the skill active).

    "0" means no overage spend was attributed. Null when spend reporting is not enabled for this organization, and on `office_agent` product cuts dated before 2026-06-18 (the Office Agent attribution data-start). Additive across days: date-range rollup mode (`starting_date`/`ending_date`) returns the window's sum. With `group_by[]=user_id`, each row carries the user's own attributed spend. On `group_by[]` and `filter[]` shapes, this amount and `attributed_list_price` can total below the ungrouped value for the same skill over the same date or range, because spend attributed to a member–skill pair with no counted usage on that day is excluded from those cuts.

  - `invocation_count: number or null`

    Total number of times this skill was invoked on the requested day (the skill analog of plugin `invocation_count`). Unlike `distinct_user_count`, which counts users, this counts uses. A skill counts as used only when it is explicitly activated: the model (or the user, via the skill's slash command) invokes it, reading its instructions into context as part of that activation. Skills that are merely installed or listed as available, or whose content reaches the context without an activation (preloaded, hook-injected, or read as a plain file), are not counted. Null when invocation reporting is not enabled for this organization. Sum across a date range for total uses in the window; date-range rollup mode (`starting_date`/`ending_date`) returns this sum directly.

  - `office_metrics: AnalyticsSkillOfficeMetrics`

    Office Agent activity metrics for a single skill on a given day, broken out by Office product.

    - `excel: AnalyticsSkillOfficeProductMetrics`

      Office Agent activity metrics for a single skill on a given day within one Office product.

      - `distinct_session_skill_used_count: number or null`

        Number of distinct Office Agent sessions in which the skill was used. A skill counts as used only when it is explicitly activated — the model (or the user, via the skill's slash command) invokes it, reading its instructions into context as part of that activation. Skills that are merely installed or listed as available, or whose content reaches the context without an activation (preloaded, hook-injected, or read as a plain file), are not counted. Approximate (typical error <2%) in date-range mode. Null on aggregated rows where a distinct count cannot be computed.

    - `outlook: AnalyticsSkillOfficeProductMetrics`

      Office Agent activity metrics for a single skill on a given day within one Office product.

    - `powerpoint: AnalyticsSkillOfficeProductMetrics`

      Office Agent activity metrics for a single skill on a given day within one Office product.

    - `word: AnalyticsSkillOfficeProductMetrics`

      Office Agent activity metrics for a single skill on a given day within one Office product.

  - `plugin_id: string or null`

    ID of the plugin that the skill came from, as the Plugins API returns it. Null when the source plugin is not known and for Anthropic's plugins.

  - `share_status: "organization" or "private" or "public" or null`

    Skill share status (claude.ai only): one of `private`, `organization`, or `public`. Null for skills used only in Claude Code or Office (no per-skill share-status concept) and when share-status reporting is not yet available for the organization. Filterable via `filter[]=share_status:{value}`.

    - `"organization"`

    - `"private"`

    - `"public"`

  - `skill_display_name: string or null`

    Human-readable display name for rows whose `skill_name` is an opaque skill ID (user/organization skill types and plugin-delivered skills, whose user-defined names usage reports generally withhold). Names resolve for organization-shared skills and for skills delivered by the organization's own plugins (its plugin marketplaces and its library); plugin skill names are shown without their `plugin:` prefix. The literal `unknown` bucket row gets a fixed "Unknown skill" label.

    For a member's own skill (private or personal-plugin) it is null, except when the skill's owner used it from Claude Code or Cowork in the requested period: then it shows the name that client reported at the time. Apart from that, the names of members' own skills are not disclosed to analytics-key holders.

    Also null for Anthropic-provided plugin skills (not resolved), for an organization skill or plugin whose name can no longer be found (for example, one since deleted), when `skill_name` is already a display name, or when display-name resolution is not enabled for this organization.

  - `skill_name: string`

    Name of the skill

  - `chat_cowork_unified_metrics: optional AnalyticsSkillChatCoworkUnifiedMetrics or null`

    Skill use recorded while members had Chat and Cowork unified (Cowork's features inside claude.ai chat) turned on, split into chat conversations and Cowork sessions. A count is null in date-range mode where it cannot be computed. Omitted from the response where Chat and Cowork unified is not available.

    - `chat: AnalyticsSkillChatCoworkUnifiedChatMetrics`

      A skill's use in chat conversations recorded while members had
      Chat and Cowork unified turned on.

      - `distinct_conversation_skill_used_count: number or null`

        Same measure as `chat_metrics.distinct_conversation_skill_used_count`, for activity recorded while members had Chat and Cowork unified turned on. Approximate (typical error <2%) in date-range mode. Null on aggregated rows where a distinct count cannot be computed.

    - `sessions: AnalyticsSkillChatCoworkUnifiedSessionsMetrics`

      A skill's use in Cowork sessions recorded while members had Chat
      and Cowork unified turned on.

      - `distinct_session_skill_used_count: number or null`

        Same measure as `cowork_metrics.distinct_session_skill_used_count`, for activity recorded while members had Chat and Cowork unified turned on. Approximate (typical error <2%) in date-range mode. Null on aggregated rows where a distinct count cannot be computed.

  - `product: optional string or null`

    Product that produced this row's activity: one of `chat`, `claude_code`, `cowork`, `office_agent`, or `chat_cowork_unified` (Chat and Cowork unified). These are the canonical Cost & Usage product names; an `office_agent` row's per-surface breakdown is in its `office_metrics`. On `/plugins` only `cowork`, `claude_code` and `chat_cowork_unified` occur (the only surfaces with plugin attribution); on `/artifacts` only `chat`, `claude_code`, `cowork` and `chat_cowork_unified` occur (the surfaces that create artifacts); `/apps/chat/projects` does not support the product dimension (a `product` entry in `group_by[]` or `filter[]` there is rejected). Present only when the request grouped by `product`.

  - `rbac_group_id: optional string or null`

    Tagged RBAC group identifier (`rbac_group_...`), matching the spend-limits API spelling. Present only when the request grouped by `rbac_group_id`.

  - `rbac_group_name: optional string or null`

    Resolved RBAC group display name, alongside `rbac_group_id` when name resolution is available. Null if the group has been deleted or its name could not be resolved; `rbac_group_id` remains the stable key.

  - `user_id: optional string or null`

    Tagged user identifier (e.g. `user_...`). Present only when the request grouped by `user_id`.
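
The monetary fields are decimal strings in minor units, and only some fields can be added across days. Here is a minimal sketch of rolling up per-day rows for one skill, assuming USD rows that are already decoded from JSON. The helper names, the sample rows, and the choice to skip null days are assumptions made for illustration.

```python
from decimal import Decimal
from typing import Any, Optional


def sum_usd(rows: list[dict[str, Any]], field: str) -> Optional[Decimal]:
    """Hypothetical helper: add a cents-valued string field, return dollars."""
    # Assumption: null days are skipped; all-null input stays None, not zero.
    cents = [Decimal(r[field]) for r in rows if r[field] is not None]
    if not cents:
        return None
    return sum(cents, Decimal(0)) / 100  # 100 cents per dollar


def label(row: dict[str, Any]) -> str:
    """Prefer the resolved display name, fall back to skill_name."""
    return row["skill_display_name"] or row["skill_name"]


# Assumed sample rows for one skill on two days, not real data.
rows = [
    {"skill_name": "example-skill", "skill_display_name": "Quarterly report",
     "estimated_overage_spend": "1250", "attributed_list_price": "4000.5",
     "invocation_count": 30},
    {"skill_name": "example-skill", "skill_display_name": None,
     "estimated_overage_spend": "0", "attributed_list_price": None,
     "invocation_count": 12},
]

overage = sum_usd(rows, "estimated_overage_spend")
list_price = sum_usd(rows, "attributed_list_price")
invocations = sum(r["invocation_count"] or 0 for r in rows)

print(label(rows[0]), f"{overage:.2f}", list_price, invocations)
# Quarterly report 12.50 40.005 42
```

`Decimal` keeps fractional cents exact. `distinct_user_count` and `enable_count` are left out on purpose: they are distinct counts, so adding them across days would double-count members.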

### Analytics Skill Chat Cowork Unified Chat Metrics

- `AnalyticsSkillChatCoworkUnifiedChatMetrics object`

  A skill's use in chat conversations recorded while members had
  Chat and Cowork unified turned on.

  - `distinct_conversation_skill_used_count: number or null`

    Same measure as `chat_metrics.distinct_conversation_skill_used_count`, for activity recorded while members had Chat and Cowork unified turned on. Approximate (typical error <2%) in date-range mode. Null on aggregated rows where a distinct count cannot be computed.

### Analytics Skill Chat Cowork Unified Metrics

- `AnalyticsSkillChatCoworkUnifiedMetrics object`

  A skill's use in Chat and Cowork unified on one day: `chat` holds its use
  in chat conversations and `sessions` its use in Cowork sessions.

  - `chat: AnalyticsSkillChatCoworkUnifiedChatMetrics`

    A skill's use in chat conversations recorded while members had
    Chat and Cowork unified turned on.

    - `distinct_conversation_skill_used_count: number or null`

      Same measure as `chat_metrics.distinct_conversation_skill_used_count`, for activity recorded while members had Chat and Cowork unified turned on. Approximate (typical error <2%) in date-range mode. Null on aggregated rows where a distinct count cannot be computed.

  - `sessions: AnalyticsSkillChatCoworkUnifiedSessionsMetrics`

    A skill's use in Cowork sessions recorded while members had Chat
    and Cowork unified turned on.

    - `distinct_session_skill_used_count: number or null`

      Same measure as `cowork_metrics.distinct_session_skill_used_count`, for activity recorded while members had Chat and Cowork unified turned on. Approximate (typical error <2%) in date-range mode. Null on aggregated rows where a distinct count cannot be computed.
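
On a skill row this object appears as `chat_cowork_unified_metrics`, which may be omitted or null. A minimal sketch of reading both counts safely follows; the function name and sample values are hypothetical.

```python
from typing import Any, Optional


def unified_counts(row: dict[str, Any]) -> tuple[Optional[int], Optional[int]]:
    """Hypothetical helper: return (conversations, sessions) for a skill row."""
    unified = row.get("chat_cowork_unified_metrics")
    if unified is None:  # covers both an omitted key and a null value
        return None, None
    return (
        unified["chat"]["distinct_conversation_skill_used_count"],
        unified["sessions"]["distinct_session_skill_used_count"],
    )


# Assumed sample row, not real data. Either inner count may be null.
row = {
    "chat_cowork_unified_metrics": {
        "chat": {"distinct_conversation_skill_used_count": 7},
        "sessions": {"distinct_session_skill_used_count": None},
    }
}

print(unified_counts(row))  # (7, None)
print(unified_counts({}))  # (None, None)
```

The two counts are returned separately because one counts conversations and the other counts sessions.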

### Analytics Skill Chat Cowork Unified Sessions Metrics

- `AnalyticsSkillChatCoworkUnifiedSessionsMetrics object`

  A skill's use in Cowork sessions recorded while members had Chat
  and Cowork unified turned on.

  - `distinct_session_skill_used_count: number or null`

    Same measure as `cowork_metrics.distinct_session_skill_used_count`, for activity recorded while members had Chat and Cowork unified turned on. Approximate (typical error <2%) in date-range mode. Null on aggregated rows where a distinct count cannot be computed.

### Analytics Skill Chat Metrics

- `AnalyticsSkillChatMetrics object`

  Claude.ai activity metrics for a single skill on a given day.

  - `distinct_conversation_skill_used_count: number or null`

    Number of distinct conversations in which the skill was used. A skill counts as used only when it is explicitly activated — the model (or the user, via the skill's slash command) invokes it, reading its instructions into context as part of that activation. Skills that are merely installed or listed as available, or whose content reaches the context without an activation (preloaded, hook-injected, or read as a plain file), are not counted. Approximate (typical error <2%) in date-range mode. Null on aggregated rows where a distinct count cannot be computed.
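
A distinct count over a window is not, in general, the sum of per-day distinct counts. This toy sketch shows why, using made-up conversation IDs; it illustrates the arithmetic only and is not how the service computes the value.

```python
# Hypothetical conversation IDs in which a skill was used, keyed by day.
conversations_by_day = {
    "2026-07-01": {"c1", "c2"},
    "2026-07-02": {"c2", "c3"},  # c2 continues from the previous day
}

# Adding per-day distinct counts counts c2 twice.
summed = sum(len(ids) for ids in conversations_by_day.values())

# The union over the window counts each conversation once.
distinct = len(set().union(*conversations_by_day.values()))

print(summed, distinct)  # 4 3
```

For a window total, requesting date-range mode avoids this overcount, at the cost of the approximation noted for this field.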

### Analytics Skill Claude Code Metrics

- `AnalyticsSkillClaudeCodeMetrics object`

  Claude Code activity metrics for a single skill on a given day.

  - `distinct_session_skill_used_count: number or null`

    Number of distinct Claude Code sessions in which the skill was used. A skill counts as used only when it is explicitly activated — the model (or the user, via the skill's slash command) invokes it, reading its instructions into context as part of that activation. Skills that are merely installed or listed as available, or whose content reaches the context without an activation (preloaded, hook-injected, or read as a plain file), are not counted. Approximate (typical error <2%) in date-range mode. Null on aggregated rows where a distinct count cannot be computed.
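
The activation rule can be sketched as a filter followed by a distinct count. The event records and kind names below are invented for illustration; they are not an API surface or the service's implementation.

```python
# Hypothetical event kinds that represent an explicit activation.
ACTIVATIONS = {"model_invoked", "slash_command"}

# Hypothetical (session_id, kind) records for a single skill on one day.
events = [
    ("s1", "model_invoked"),
    ("s1", "model_invoked"),  # repeat use in the same session
    ("s2", "slash_command"),
    ("s3", "preloaded"),  # reached the context without an activation
    ("s4", "read_as_file"),  # read as a plain file
]


def distinct_sessions_used(records: list[tuple[str, str]]) -> int:
    """Count sessions with at least one explicit activation."""
    return len({session for session, kind in records if kind in ACTIVATIONS})


print(distinct_sessions_used(events))  # 2
```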

### Analytics Skill Cowork Metrics

- `AnalyticsSkillCoworkMetrics object`

  Cowork activity metrics for a single skill on a given day.

  - `distinct_session_skill_used_count: number or null`

    Number of distinct Cowork sessions in which the skill was used. A skill counts as used only when it is explicitly activated — the model (or the user, via the skill's slash command) invokes it, reading its instructions into context as part of that activation. Skills that are merely installed or listed as available, or whose content reaches the context without an activation (preloaded, hook-injected, or read as a plain file), are not counted. Approximate (typical error <2%) in date-range mode. Null on aggregated rows where a distinct count cannot be computed.

### Analytics Skill Group By

- `AnalyticsSkillGroupBy = "product" or "rbac_group_id" or "user_id"`

  A dimension to group skill activity by.

  - `"product"`

  - `"rbac_group_id"`

  - `"user_id"`
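
These values are passed through the `group_by[]` query parameter. A minimal sketch of building such a query string follows. The parameter names come from this reference; the helper name, the `YYYY-MM-DD` date format, and repeating the key once per value are assumptions to check against the endpoint documentation.

```python
from typing import Optional
from urllib.parse import urlencode

SKILL_GROUP_BY = {"product", "rbac_group_id", "user_id"}


def skill_query(starting_date: str, ending_date: str, group_by: list[str],
                share_status: Optional[str] = None) -> str:
    """Hypothetical helper: build a date-range query string for skill activity."""
    unknown = set(group_by) - SKILL_GROUP_BY
    if unknown:
        raise ValueError(f"unsupported group_by values: {sorted(unknown)}")

    # Assumption: dates are YYYY-MM-DD and array parameters repeat their key.
    params = [("starting_date", starting_date), ("ending_date", ending_date)]
    params += [("group_by[]", dimension) for dimension in group_by]
    if share_status is not None:
        params.append(("filter[]", f"share_status:{share_status}"))
    return urlencode(params)  # percent-encodes the brackets and the colon


query = skill_query("2026-07-01", "2026-07-07", ["product", "user_id"], "organization")
print(query)
```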

### Analytics Skill Office Metrics

- `AnalyticsSkillOfficeMetrics object`

  Office Agent activity metrics for a single skill on a given day, broken out by Office product.

  - `excel: AnalyticsSkillOfficeProductMetrics`

    Office Agent activity metrics for a single skill on a given day within one Office product.

    - `distinct_session_skill_used_count: number or null`

      Number of distinct Office Agent sessions in which the skill was used. A skill counts as used only when it is explicitly activated — the model (or the user, via the skill's slash command) invokes it, reading its instructions into context as part of that activation. Skills that are merely installed or listed as available, or whose content reaches the context without an activation (preloaded, hook-injected, or read as a plain file), are not counted. Approximate (typical error <2%) in date-range mode. Null on aggregated rows where a distinct count cannot be computed.

  - `outlook: AnalyticsSkillOfficeProductMetrics`

    Office Agent activity metrics for a single skill on a given day within one Office product.

  - `powerpoint: AnalyticsSkillOfficeProductMetrics`

    Office Agent activity metrics for a single skill on a given day within one Office product.

  - `word: AnalyticsSkillOfficeProductMetrics`

    Office Agent activity metrics for a single skill on a given day within one Office product.
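
All four Office products share the same shape, so they can be read in one loop. This is a minimal sketch that ranks products by session count; the helper name, the sample values, and the choice to drop null counts are assumptions.

```python
from typing import Any

OFFICE_PRODUCTS = ("excel", "outlook", "powerpoint", "word")
FIELD = "distinct_session_skill_used_count"


def rank_office_products(office_metrics: dict[str, Any]) -> list[tuple[str, int]]:
    """Hypothetical helper: products by session count, highest first."""
    counts = [(name, office_metrics[name][FIELD]) for name in OFFICE_PRODUCTS]
    # Assumption: a null count is dropped rather than treated as zero.
    known = [(name, count) for name, count in counts if count is not None]
    return sorted(known, key=lambda item: (-item[1], item[0]))


# Assumed sample values, not real data.
office_metrics = {
    "excel": {FIELD: 9},
    "outlook": {FIELD: None},
    "powerpoint": {FIELD: 4},
    "word": {FIELD: 12},
}

print(rank_office_products(office_metrics))
# [('word', 12), ('excel', 9), ('powerpoint', 4)]
```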

### Analytics Skill Office Product Metrics

- `AnalyticsSkillOfficeProductMetrics object`

  Office Agent activity metrics for a single skill on a given day within one Office product.

  - `distinct_session_skill_used_count: number or null`

    Number of distinct Office Agent sessions in which the skill was used. A skill counts as used only when it is explicitly activated — the model (or the user, via the skill's slash command) invokes it, reading its instructions into context as part of that activation. Skills that are merely installed or listed as available, or whose content reaches the context without an activation (preloaded, hook-injected, or read as a plain file), are not counted. Approximate (typical error <2%) in date-range mode. Null on aggregated rows where a distinct count cannot be computed.

### Analytics Tool Action Counts

- `AnalyticsToolActionCounts object`

  Accepted/rejected counts for a single Claude Code tool type.

  - `accepted_count: number`

    Number of tool proposals accepted

  - `rejected_count: number`

    Number of tool proposals rejected

### Analytics Tool Actions

- `AnalyticsToolActions object`

  Per-tool accepted/rejected counts for Claude Code file modification tools.

  - `edit_tool: AnalyticsToolActionCounts`

    Accepted/rejected counts for a single Claude Code tool type.

    - `accepted_count: number`

      Number of tool proposals accepted

    - `rejected_count: number`

      Number of tool proposals rejected

  - `multi_edit_tool: AnalyticsToolActionCounts`

    Accepted/rejected counts for a single Claude Code tool type.

  - `notebook_edit_tool: AnalyticsToolActionCounts`

    Accepted/rejected counts for a single Claude Code tool type.

  - `write_tool: AnalyticsToolActionCounts`

    Accepted/rejected counts for a single Claude Code tool type.
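
One way to use these counts is an acceptance rate, taken here as accepted divided by accepted plus rejected. The rate is not a field in the response; this minimal sketch derives it with a hypothetical helper and assumed sample values.

```python
from typing import Optional


def acceptance_rate(accepted: int, rejected: int) -> Optional[float]:
    """Hypothetical metric: share of proposals accepted, None if there were none."""
    total = accepted + rejected
    return accepted / total if total else None


# Assumed sample values, not real data.
tool_actions = {
    "edit_tool": {"accepted_count": 8, "rejected_count": 2},
    "multi_edit_tool": {"accepted_count": 0, "rejected_count": 0},
    "notebook_edit_tool": {"accepted_count": 1, "rejected_count": 1},
    "write_tool": {"accepted_count": 6, "rejected_count": 2},
}

per_tool = {
    tool: acceptance_rate(c["accepted_count"], c["rejected_count"])
    for tool, c in tool_actions.items()
}

# Pool the raw counts so that each proposal carries equal weight.
overall = acceptance_rate(
    sum(c["accepted_count"] for c in tool_actions.values()),
    sum(c["rejected_count"] for c in tool_actions.values()),
)

print(per_tool["edit_tool"], per_tool["multi_edit_tool"], overall)  # 0.8 None 0.75
```

Averaging the per-tool rates instead would give a rarely used tool as much weight as a heavily used one.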

### Analytics User

- `AnalyticsUser object`

  A user in the organization, identified by tagged id and email address.

  - `type: "user"`

    Object type. Always `user`.

    default: user

  - `id: string`

    Tagged user identifier (e.g. `user_...`)

  - `email_address: string`

    Email address of the user
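
A minimal sketch of mapping this object onto a local type is shown here. The class and parser are hypothetical client-side code, not SDK types, and the ID and address are placeholders.

```python
import json
from dataclasses import dataclass


@dataclass(frozen=True)
class User:
    """Hypothetical local mirror of the AnalyticsUser object."""
    id: str
    email_address: str
    type: str = "user"  # documented default


def parse_user(payload: str) -> User:
    """Read only the documented fields from a JSON object."""
    data = json.loads(payload)
    return User(
        id=data["id"],
        email_address=data["email_address"],
        type=data.get("type", "user"),
    )


# Placeholder values, not a real account.
user = parse_user('{"id": "user_example", "email_address": "jane@example.com"}')
print(user.type, user.id)  # user user_example
```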

### Analytics User Activity

- `AnalyticsUserActivity object`

  Per-user activity data for a given day.

  - `chat_metrics: AnalyticsChatMetrics`

    Claude.ai activity metrics for a single user on a given day.

    - `connectors_used_count: number`

      Number of MCP connector invocations.

    - `distinct_artifacts_created_count: number`

      Number of distinct artifacts created. Exact in date-range mode: a creation belongs to exactly one day, so the per-day counts never overlap and their sum over the window is the exact count of distinct creations in it.

    - `distinct_connectors_used_count: number or null`

      Number of distinct claude.ai connectors this user used. Excludes calls whose connector could not be identified and all calls from organizations with zero data retention. Approximate (typical error <2%) in date-range mode. Null on aggregated rows where a distinct count cannot be computed.

    - `distinct_conversation_count: number or null`

      Number of distinct conversations the user participated in. Approximate (typical error <2%) in date-range mode. Null on aggregated rows where a distinct count cannot be computed.

    - `distinct_files_uploaded_count: number or null`

      Number of distinct files linked to the user. This includes files they upload and images Claude's tools return while it works, but usually not files Claude delivers to them in Chat. An image or PDF uploaded to a chat while code execution and file creation is on often counts as two files. Long text pasted into Chat usually counts as one file. Approximate (typical error <2%) in date-range mode. Null on aggregated rows where a distinct count cannot be computed.

    - `distinct_projects_created_count: number`

      Number of distinct projects created. Exact in date-range mode: a creation belongs to exactly one day, so the per-day counts never overlap and their sum over the window is the exact count of distinct creations in it.

    - `distinct_projects_used_count: number or null`

      Number of distinct projects used. Approximate (typical error <2%) in date-range mode. Null on aggregated rows where a distinct count cannot be computed.

    - `distinct_shared_artifacts_viewed_count: number or null`

      Number of distinct shared artifacts the user viewed. Approximate (typical error <2%) in date-range mode. Null on aggregated rows where a distinct count cannot be computed.

    - `distinct_skills_used_count: number or null`

      Number of distinct skills used. Approximate (typical error <2%) in date-range mode. Null on aggregated rows where a distinct count cannot be computed.

    - `message_count: number`

      Number of messages sent

    - `shared_conversations_viewed_count: number`

      Number of times the user opened a shared conversation in a project

    - `thinking_message_count: number`

      Number of messages that used extended thinking

  - `claude_apps_tagged_request_count: number or null`

    Number of the user's requests to Claude models that ran under a tag, across all products. A request in a project counts if the project has a tag. Any other request counts if its chat or session has one. A recent day's count can still grow. Null if tags aren't available to the organization, the date range is over 31 days, rows are grouped, the request filters by `rbac_group_id` or `project_id`, or the counts can't be read.

  - `claude_code_metrics: AnalyticsClaudeCodeMetrics`

    Claude Code activity metrics for a single user on a given day.

    - `core_metrics: AnalyticsCoreCodeMetrics`

      Core Claude Code activity metrics for a single user on a given day.

      - `artifacts_created_count: number`

        Number of artifacts created in Claude Code sessions: an artifact counts once, on the day a session first saves it. Counted from 2026-08-17; 0 on earlier days. Exact in date-range mode: a creation belongs to exactly one day, so the per-day counts never overlap and their sum over the window is the exact count of distinct creations in it.

      - `commit_count: number`

        Number of commits made via Claude Code

      - `distinct_session_count: number or null`

        Number of distinct Claude Code sessions. On aggregated rows and in date-range mode, this is the sum of per-day distinct counts. A session essentially never crosses a UTC day boundary, so in practice the sum is the true distinct count.

      - `lines_of_code: AnalyticsLinesOfCode`

        Lines of code added and removed via Claude Code.

        - `added_count: number`

          Lines of code added

        - `removed_count: number`

          Lines of code removed

      - `pull_request_count: number`

        Number of pull requests created via Claude Code

    - `tool_actions: AnalyticsToolActions`

      Per-tool accepted/rejected counts for Claude Code file modification tools.

      - `edit_tool: AnalyticsToolActionCounts`

        Accepted/rejected counts for a single Claude Code tool type.

        - `accepted_count: number`

          Number of tool proposals accepted

        - `rejected_count: number`

          Number of tool proposals rejected

      - `multi_edit_tool: AnalyticsToolActionCounts`

        Accepted/rejected counts for a single Claude Code tool type.

      - `notebook_edit_tool: AnalyticsToolActionCounts`

        Accepted/rejected counts for a single Claude Code tool type.

      - `write_tool: AnalyticsToolActionCounts`

        Accepted/rejected counts for a single Claude Code tool type.

  - `connector_file_download_count: number or null`

    Number of completed connector file downloads by the user, into any product. File content that a connector accepts or returns inside a tool call does not count, which excludes the Google Drive, Gmail and Microsoft 365 connectors. A transfer on a day when the user had no other activity is not reported. Null if the organization has a customer-managed encryption key, on a row filtered by project, when no covered day was measured, and when the value cannot be read for the request. Counted from 2026-12-14; a date range that starts earlier covers only the days from that date onward.

  - `connector_file_upload_count: number or null`

    Number of completed connector file uploads by the user, from any product. File content that a connector accepts or returns inside a tool call does not count, which excludes the Google Drive, Gmail and Microsoft 365 connectors. A transfer on a day when the user had no other activity is not reported. Null if the organization has a customer-managed encryption key, on a row filtered by project, when no covered day was measured, and when the value cannot be read for the request. Counted from 2026-12-14; a date range that starts earlier covers only the days from that date onward.

  - `cowork_metrics: AnalyticsCoworkMetrics`

    Cowork activity metrics for a single user on a given day.

    - `action_count: number`

      Number of tool actions completed in Cowork sessions

    - `artifacts_created_count: number`

      Number of artifacts created in Cowork sessions: an artifact counts once, on the day a session first saves it. Counted from 2026-08-17; 0 on earlier days. Exact in date-range mode: a creation belongs to exactly one day, so the per-day counts never overlap and their sum over the window is the exact count of distinct creations in it.

    - `connectors_used_count: number`

      Total number of connector invocations in Cowork sessions

    - `dispatch_turn_count: number`

      Number of Dispatch (background agent) turns completed

    - `distinct_connectors_used_count: number or null`

      Number of distinct connectors used in Cowork sessions. Approximate (typical error <2%) in date-range mode. Null on aggregated rows where a distinct count cannot be computed.

    - `distinct_plugins_used_count: number or null`

      Number of distinct plugins used in Cowork sessions. Approximate (typical error <2%) in date-range mode. Null while Cowork plugin-use metrics are not enabled for this organization, and on aggregated rows where a distinct count cannot be computed.

    - `distinct_session_count: number or null`

      Number of distinct Cowork sessions. Approximate (typical error <2%) in date-range mode. Null on aggregated rows where a distinct count cannot be computed.

    - `distinct_skills_used_count: number or null`

      Number of distinct skills used in Cowork sessions. Approximate (typical error <2%) in date-range mode. Null on aggregated rows where a distinct count cannot be computed.

    - `edit_tool_count: number or null`

      Number of successful Edit tool calls in Cowork sessions. Null while the file-edit metrics are not enabled for this organization.

    - `file_edit_count: number or null`

      Number of successful file-edit tool calls (Edit, MultiEdit, Write, NotebookEdit) in Cowork sessions. Null, never 0, while the file-edit metrics are not enabled for this organization.

    - `message_count: number`

      Number of messages sent in Cowork sessions

    - `multi_edit_tool_count: number or null`

      Number of successful MultiEdit tool calls in Cowork sessions. Null while the file-edit metrics are not enabled for this organization.

    - `notebook_edit_tool_count: number or null`

      Number of successful NotebookEdit tool calls in Cowork sessions. Null while the file-edit metrics are not enabled for this organization.

    - `plugins_used_count: number or null`

      Total number of plugin invocations in Cowork sessions. Null while Cowork plugin-use metrics are not enabled for this organization.

    - `sessions_with_file_edits_count: number or null`

      Number of distinct Cowork sessions with at least one successful file-edit tool call. Approximate (typical error <2%) in date-range mode. Null while the file-edit metrics are not enabled for this organization, and on aggregated rows where a distinct count cannot be computed.

    - `skills_used_count: number`

      Total number of skill invocations in Cowork sessions

    - `write_tool_count: number or null`

      Number of successful Write tool calls in Cowork sessions. Null while the file-edit metrics are not enabled for this organization.

  - `design_metrics: AnalyticsDesignMetrics`

    Claude Design activity metrics for a single user on a given day.

    - `distinct_projects_created_count: number`

      Number of distinct Claude Design projects created. Exact in date-range mode: a creation belongs to exactly one day, so the per-day counts never overlap and their sum over the window is the exact count of distinct creations in it.

    - `distinct_projects_used_count: number or null`

      Number of distinct Claude Design projects the user worked in. Approximate (typical error <2%) in date-range mode. Null on aggregated rows where a distinct count cannot be computed.

    - `distinct_session_count: number or null`

      Number of distinct Claude Design sessions. Approximate (typical error <2%) in date-range mode. Null on aggregated rows where a distinct count cannot be computed.

    - `message_count: number`

      Number of messages sent in Claude Design sessions

  - `distinct_user_count: number or null`

    Number of distinct active users represented by this row. Only set for grouped rollups (`group_by[]`); null for per-user rows. In date-range mode, recomputed as an exact distinct count of the group's active members over the requested window, never a sum of per-day values.

  - `office_metrics: AnalyticsOfficeMetrics`

    Office Agent activity metrics for a single user on a given day, broken out by Office product.

    - `excel: AnalyticsOfficeProductMetrics`

      Office Agent activity metrics for a single user on a given day within one Office product.

      - `connectors_used_count: number`

        Number of MCP connector invocations

      - `distinct_connectors_used_count: number or null`

        Number of distinct MCP connectors used. Approximate (typical error <2%) in date-range mode. Null on aggregated rows where a distinct count cannot be computed.

      - `distinct_session_count: number or null`

        Number of distinct Office Agent sessions. Approximate (typical error <2%) in date-range mode. Null on aggregated rows where a distinct count cannot be computed.

      - `distinct_skills_used_count: number or null`

        Number of distinct skills used. Approximate (typical error <2%) in date-range mode. Null on aggregated rows where a distinct count cannot be computed.

      - `message_count: number`

        Number of messages sent

      - `skills_used_count: number`

        Number of skill invocations

    - `outlook: AnalyticsOfficeProductMetrics`

      Office Agent activity metrics for a single user on a given day within one Office product.

    - `powerpoint: AnalyticsOfficeProductMetrics`

      Office Agent activity metrics for a single user on a given day within one Office product.

    - `word: AnalyticsOfficeProductMetrics`

      Office Agent activity metrics for a single user on a given day within one Office product.

  - `science_metrics: AnalyticsScienceMetrics`

    Claude Science activity metrics for a single user on a given day.

    - `delegation_count: number`

      Number of delegations (handoffs to a specialized agent) in Claude Science sessions

    - `distinct_session_count: number or null`

      Number of distinct Claude Science sessions. Approximate (typical error <2%) in date-range mode. Null on aggregated rows where a distinct count cannot be computed.

    - `message_count: number`

      Number of messages sent in Claude Science sessions

    - `remote_compute_job_count: number`

      Number of remote compute jobs launched from Claude Science sessions

    - `skills_used_count: number`

      Total number of skill invocations in Claude Science sessions

  - `user: AnalyticsUser or null`

    The user this row describes. Null on rows aggregated across users.

    - `type: "user"`

      Object type. Always `user`.

      default: user

    - `id: string`

      Tagged user identifier (e.g. `user_...`)

    - `email_address: string`

      Email address of the user

  - `web_search_count: number`

    Number of web searches performed

  - `chat_cowork_unified_metrics: optional AnalyticsChatCoworkUnifiedMetrics or null`

    Activity recorded while the member had Chat and Cowork unified (Cowork's features inside claude.ai chat) turned on, split into `chat` (chat activity) and `sessions` (Cowork activity). Omitted from the response where Chat and Cowork unified is not available.

    - `chat: AnalyticsChatCoworkUnifiedChatMetrics`

      Chat activity recorded while members had Chat and Cowork unified turned
      on.

      - `connectors_used_count: number`

        Same measure as `chat_metrics.connectors_used_count`, for activity recorded while members had Chat and Cowork unified turned on.

      - `distinct_artifacts_created_count: number`

        Same measure as `chat_metrics.distinct_artifacts_created_count`, for activity recorded while members had Chat and Cowork unified turned on. Exact in date-range mode: a creation belongs to exactly one day, so the per-day counts never overlap and their sum over the window is the exact count of distinct creations in it.

      - `distinct_connectors_used_count: number or null`

        Same measure as `chat_metrics.distinct_connectors_used_count`, for activity recorded while members had Chat and Cowork unified turned on. Approximate (typical error <2%) in date-range mode. Null on aggregated rows where a distinct count cannot be computed.

      - `distinct_conversation_count: number or null`

        Number of distinct chat conversations the user participated in while they had Chat and Cowork unified turned on. A chat can be left out on a day when all its messages count in `sessions.message_count`. Approximate (typical error <2%) in date-range mode. Null on aggregated rows where a distinct count cannot be computed.

      - `distinct_files_uploaded_count: number or null`

        Number of distinct files linked to the user while they had Chat and Cowork unified turned on, such as files they upload and images Claude's tools return while it works. Unlike `chat_metrics.distinct_files_uploaded_count`, it often includes files Claude delivers to them in Chat. Long text pasted into Chat usually counts as one file. Approximate (typical error <2%) in date-range mode. Null on aggregated rows where a distinct count cannot be computed.

      - `distinct_projects_created_count: number`

        Same measure as `chat_metrics.distinct_projects_created_count`, for activity recorded while members had Chat and Cowork unified turned on. Exact in date-range mode: a creation belongs to exactly one day, so the per-day counts never overlap and their sum over the window is the exact count of distinct creations in it.

      - `distinct_projects_used_count: number or null`

        Same measure as `chat_metrics.distinct_projects_used_count`, for activity recorded while members had Chat and Cowork unified turned on. Approximate (typical error <2%) in date-range mode. Null on aggregated rows where a distinct count cannot be computed.

      - `distinct_shared_artifacts_viewed_count: number or null`

        Always null: shared-artifact views are not currently measured.

      - `distinct_skills_used_count: number or null`

        Same measure as `chat_metrics.distinct_skills_used_count`, for activity recorded while members had Chat and Cowork unified turned on. Approximate (typical error <2%) in date-range mode. Null on aggregated rows where a distinct count cannot be computed.

      - `message_count: number`

        Number of chat messages sent while members had Chat and Cowork unified
        turned on. A chat can start counting as a Cowork session, for example when
        Claude runs code or edits a file in it; later messages in that chat can then
        count in `sessions.message_count` instead of here. For this reason, the
        count is not directly comparable with `chat_metrics.message_count`.

      - `shared_conversations_viewed_count: number`

        Same measure as `chat_metrics.shared_conversations_viewed_count`, for activity recorded while members had Chat and Cowork unified turned on.

      - `thinking_message_count: number`

        Number of chat messages that used extended thinking while members had
        Chat and Cowork unified turned on. Excludes messages that count in
        `sessions.message_count`; `sessions` has no equivalent thinking count.

    - `sessions: AnalyticsChatCoworkUnifiedSessionsMetrics`

      Cowork session activity recorded while members had Chat and Cowork
      unified turned on.

      - `action_count: number`

        Same measure as `cowork_metrics.action_count`, for activity recorded while members had Chat and Cowork unified turned on.

      - `artifacts_created_count: number`

        Same measure as `cowork_metrics.artifacts_created_count`, for activity recorded while members had Chat and Cowork unified turned on. Exact in date-range mode: a creation belongs to exactly one day, so the per-day counts never overlap and their sum over the window is the exact count of distinct creations in it.

      - `connectors_used_count: number`

        Same measure as `cowork_metrics.connectors_used_count`, for activity recorded while members had Chat and Cowork unified turned on.

      - `dispatch_turn_count: number`

        Same measure as `cowork_metrics.dispatch_turn_count`, for activity recorded while members had Chat and Cowork unified turned on.

      - `distinct_connectors_used_count: number or null`

        Same measure as `cowork_metrics.distinct_connectors_used_count`, for activity recorded while members had Chat and Cowork unified turned on. Approximate (typical error <2%) in date-range mode. Null on aggregated rows where a distinct count cannot be computed.

      - `distinct_plugins_used_count: number or null`

        Same measure as `cowork_metrics.distinct_plugins_used_count`, for activity recorded while members had Chat and Cowork unified turned on. Approximate (typical error <2%) in date-range mode. Null on aggregated rows where a distinct count cannot be computed.

      - `distinct_session_count: number or null`

        Same measure as `cowork_metrics.distinct_session_count`, for activity recorded while members had Chat and Cowork unified turned on. Approximate (typical error <2%) in date-range mode. Null on aggregated rows where a distinct count cannot be computed.

      - `distinct_skills_used_count: number or null`

        Same measure as `cowork_metrics.distinct_skills_used_count`, for activity recorded while members had Chat and Cowork unified turned on. Approximate (typical error <2%) in date-range mode. Null on aggregated rows where a distinct count cannot be computed.

      - `edit_tool_count: number or null`

        Same measure as `cowork_metrics.edit_tool_count`, for activity recorded while members had Chat and Cowork unified turned on.

      - `file_edit_count: number or null`

        Same measure as `cowork_metrics.file_edit_count`, for activity recorded while members had Chat and Cowork unified turned on.

      - `message_count: number`

        Same measure as `cowork_metrics.message_count`, for activity recorded while members had Chat and Cowork unified turned on.

      - `multi_edit_tool_count: number or null`

        Same measure as `cowork_metrics.multi_edit_tool_count`, for activity recorded while members had Chat and Cowork unified turned on. Claude no longer has a multi-edit tool, so expect 0 when not null; each edit is now a separate Edit tool call, counted in `edit_tool_count` and `file_edit_count`.

      - `notebook_edit_tool_count: number or null`

        Same measure as `cowork_metrics.notebook_edit_tool_count`, for activity recorded while members had Chat and Cowork unified turned on.

      - `plugins_used_count: number or null`

        Same measure as `cowork_metrics.plugins_used_count`, for activity recorded while members had Chat and Cowork unified turned on.

      - `sessions_with_file_edits_count: number or null`

        Same measure as `cowork_metrics.sessions_with_file_edits_count`, for activity recorded while members had Chat and Cowork unified turned on. Approximate (typical error <2%) in date-range mode. Null on aggregated rows where a distinct count cannot be computed.

      - `skills_used_count: number`

        Same measure as `cowork_metrics.skills_used_count`, for activity recorded while members had Chat and Cowork unified turned on.

      - `write_tool_count: number or null`

        Same measure as `cowork_metrics.write_tool_count`, for activity recorded while members had Chat and Cowork unified turned on.

  - `claude_tag_metrics: optional AnalyticsClaudeTagMetrics or null`

    Claude Tag activity in Slack by a user who has linked a Claude account. Activity by Slack users who have not linked an account appears only in the `/summaries` Claude Tag counts, so these rows do not add up to those counts. Omitted from the response on deployments that do not offer Claude Tag reporting.

    - `active_day_count: number or null`

      1 on a day the user was active in Claude Tag in Slack, otherwise 0. In date-range mode, the daily values are summed over the window, giving the number of active days; on grouped rows, it is the sum of all members' active days. Null when Claude Tag data cannot be read for the request. Otherwise, 0 on a row filtered by project, and null on any other row when no covered day was measured.

    - `active_message_count: number or null`

      Number of the user's Slack messages that made them active: @-mentions, direct messages, group direct message asks, and thread posts Claude answered. Other messages are not counted. Null when Claude Tag data cannot be read for the request. Otherwise, 0 on a row filtered by project, and null on any other row when no covered day was measured.

  - `last_activity_date: optional string or null`

    Most recent UTC day (YYYY-MM-DD) within the requested window on which the user had any counted activity. In single-day mode, this equals the requested `date`. In date-range rollup mode, it is the latest active day from `starting_date` (inclusive) to `ending_date` (exclusive), never a day earlier than the window start. On filtered requests (`filter[]`), only days matching the filter count: with `filter[]=rbac_group_id:{id}`, it is the last day the user was active while a member of that group, consistent with the row's other metrics. On grouped (`group_by[]`) rows, it is the latest day any member of the group was active (the requested `date` in single-day mode). Omitted from the response while last-activity reporting is not enabled for this organization.

    format: date

  - `rbac_group_id: optional string or null`

    Tagged RBAC group identifier (`rbac_group_...`), matching the spend-limits API spelling. Present only when the request grouped by `rbac_group_id`.

  - `rbac_group_name: optional string or null`

    Resolved RBAC group display name, returned alongside `rbac_group_id` when name resolution is available. Null if the group has been deleted or its name could not be resolved; `rbac_group_id` remains the stable key.
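
Many of the fields above distinguish null (not enabled, not measured, or not computable) from 0, and only some are safe to add across days. A minimal sketch of both rules, assuming `jq` is installed and that rows arrive in a `data` array; the function names and the `n/a` placeholder are hypothetical.

```bash
# Hypothetical helper: one tab-separated line per row of a users response (stdin).
# jq's `//` falls back on null or false, so a real 0 is kept as 0.
summarize_cowork() {
  jq -r '.data[] | [
      (.user.email_address // "(aggregated)"),
      .cowork_metrics.message_count,
      (.cowork_metrics.file_edit_count // "n/a"),
      (.last_activity_date // "n/a")
    ] | @tsv'
}

# Hypothetical helper: total Cowork artifacts over several single-day responses,
# read from the given files (or stdin). A creation belongs to exactly one day,
# so the per-day counts can be added.
sum_cowork_artifacts() {
  jq -s '[.[].data[].cowork_metrics.artifacts_created_count] | add // 0' "$@"
}
```

The same addition would overcount fields such as `distinct_skills_used_count`, because one skill can be used on several days. For those fields, a date-range request is likely the better source.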

### Analytics User Group By

- `AnalyticsUserGroupBy = "rbac_group_id"`

  A dimension to group user activity by.
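
A minimal sketch of a request that uses this dimension on the users endpoint, assuming the same headers as the summaries example; the function name is hypothetical.

```bash
# Hypothetical helper: per-RBAC-group user activity for one UTC day (YYYY-MM-DD).
# Assumes the headers shown in the summaries example also apply here.
# -g disables curl's URL globbing so the brackets are never read as a range.
users_by_group() {
  curl -g -G https://api.anthropic.com/v1/organizations/analytics/users \
    -H 'anthropic-version: 2026-10-21' \
    -H "Authorization: Bearer $ANTHROPIC_API_KEY" \
    -d "date=$1" \
    -d 'group_by[]=rbac_group_id'
}
```

For example, `users_by_group 2026-09-01` requests grouped rows, where `user` is null and `distinct_user_count` is set. Key downstream joins on `rbac_group_id`, since `rbac_group_name` can be null.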

## Analytics › Summaries

### Get Activity Summaries

**GET** `/v1/organizations/analytics/summaries`

Get organization-wide activity summaries for a date range.

Returns one entry per day from `starting_date` (inclusive) to `ending_date`
(exclusive) in `data`, using the same `data` / `next_page` envelope as the
other analytics list endpoints. The series is currently returned in full, so
`next_page` is always null.

Data is typically available with a 1-day lag and may be revised by a few
percent over the following days. When `ending_date` is omitted, it defaults
to the most recent available day + 1, so the last entry covers the most
recent available day. The series can be scoped to an RBAC group via
`filter[]=rbac_group_id:{id}`. Available to organizations on a Claude
Enterprise plan. Requires an API key with the `read:analytics` scope.
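
Because `ending_date` is exclusive, the number of entries is the plain difference in days between the two dates. A small sketch for checking a range before sending it, assuming GNU `date` (the `-d` flag differs on BSD and macOS); the function name is hypothetical.

```bash
# Hypothetical helper: number of daily entries in [starting_date, ending_date).
# Assumes GNU date; UTC avoids daylight-saving offsets.
expected_entries() {
  start=$(date -u -d "$1" +%s)
  end=$(date -u -d "$2" +%s)
  echo $(( (end - start) / 86400 ))
}

expected_entries 2026-09-01 2026-09-08  # prints 7 (2026-09-01 through 2026-09-07)
```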

#### Query parameters

- `starting_date: string`

  UTC date in YYYY-MM-DD format. Start of the date range (inclusive). Data is typically available with a 1-day lag (varies by query; the error for a too-recent date names the latest available day) and may be revised by a few percent over the following days. No earlier than 2026-01-01.

  format: date

- `ending_date: optional string`

  UTC date in YYYY-MM-DD format. End of the date range (exclusive). Data is typically available with a 1-day lag, so this can be at most today. When omitted, it defaults to the most recent available day + 1 (typically today), so the last entry covers the most recent available day. Data may be revised by a few percent over the following days. The range may span at most 366 days.

  format: date

- `"filter[]": optional array of string`

  Filters as `dimension:value`. Only `rbac_group_id` is supported (e.g. `filter[]=rbac_group_id:{id}`); repeat the parameter to OR across groups. Scopes the whole day series to members of the matching group(s), re-aggregated from member-level activity. Org-wide seat/invite fields, and the adoption rates derived from them, are null on scoped rows. `rbac_group_id` accepts the tagged id (`rbac_group_...`, as emitted in responses and by the spend-limits API) or a bare group UUID, and matches users who belonged to the group at any point during each UTC day (time-of-usage attribution). At most 100 entries.

  maxItems: 100

- `limit: optional number`

  Number of results per page (1-1000, default 100). The day series (at most 366 entries) is currently returned in full in a single page, so `limit` does not yet shorten it.

  minimum: 1, maximum: 1000

- `page: optional string`

  Opaque cursor from a previous response's `next_page` field. `next_page` is currently always null, so there is never a cursor to send.
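
The parameters above can be combined into a bounded, group-scoped request. A minimal sketch that repeats `filter[]` once per group to OR across them; the function name and the group ids in the usage note are hypothetical.

```bash
# Hypothetical helper: summaries for [start, end) scoped to one or more groups.
# Usage: summaries_for_groups START END GROUP_ID...
summaries_for_groups() {
  start=$1
  end=$2
  shift 2
  # Replace each remaining argument with a `-d filter[]=...` pair.
  for group in "$@"; do
    shift
    set -- "$@" -d "filter[]=rbac_group_id:$group"
  done
  # -g disables curl's URL globbing so the brackets are never read as a range.
  curl -g -G https://api.anthropic.com/v1/organizations/analytics/summaries \
    -H 'anthropic-version: 2026-10-21' \
    -H "Authorization: Bearer $ANTHROPIC_API_KEY" \
    -d "starting_date=$start" \
    -d "ending_date=$end" \
    "$@"
}
```

For example, `summaries_for_groups 2026-09-01 2026-09-08 rbac_group_A rbac_group_B` requests one week for members of either group. `limit` and `page` are left out because the series is currently returned in a single page.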

#### Headers

- `"anthropic-version": optional string`

  The version of the Claude API you want to use.

  Read more about [versioning and our version history](https://platform.claude.com/docs/en/api/versioning?sdk=http).

#### Returns

- `data: array of AnalyticsSingleDayActivitySummary`

  One entry per day in the requested range, ascending by date.

  - `assigned_seat_count: number or null`

    Number of seats currently assigned to members. Null when the response is scoped to an RBAC group, because seat assignment is org-wide and has no per-group analogue.

  - `cowork_daily_active_user_count: number`

    Number of users with Cowork activity on the requested day

  - `cowork_monthly_active_user_count: number`

    Number of users with Cowork activity in the 30-day rolling window

  - `cowork_weekly_active_user_count: number`

    Number of users with Cowork activity in the 7-day rolling window

  - `daily_active_user_count: number`

    Number of users with token consumption on the requested day

  - `daily_adoption_rate: number or null`

    Percentage of assigned seats with activity on the requested day (`DAU / assigned_seat_count * 100`). Null when the response is scoped to an RBAC group.

  - `ending_at: string`

    End of the aggregation period (exclusive), UTC midnight in RFC 3339 format (e.g. `2026-01-16T00:00:00Z`).

    format: date-time

  - `monthly_active_user_count: number`

    Number of users with token consumption in the 30-day rolling window

  - `monthly_adoption_rate: number or null`

    Percentage of assigned seats with activity in the 30-day rolling window (`MAU / assigned_seat_count * 100`). Null when the response is scoped to an RBAC group.

  - `pending_invite_count: number or null`

    Number of pending invitations to join the organization. Null when the response is scoped to an RBAC group.

  - `starting_at: string`

    Start of the aggregation period (inclusive), UTC midnight in RFC 3339 format (e.g. `2026-01-15T00:00:00Z`).

    format: date-time

  - `weekly_active_user_count: number`

    Number of users with token consumption in the 7-day rolling window

  - `weekly_adoption_rate: number or null`

    Percentage of assigned seats with activity in the 7-day rolling window (`WAU / assigned_seat_count * 100`). Null when the response is scoped to an RBAC group.

  - `chat_cowork_unified_daily_active_user_count: optional number or null`

    Number of users with activity in Chat and Cowork unified on the requested day. Omitted from the response where Chat and Cowork unified is not available.

  - `chat_cowork_unified_monthly_active_user_count: optional number or null`

    Number of users with activity in Chat and Cowork unified in the 28-day rolling window (30 days when the request filters by `rbac_group_id`). Omitted from the response where Chat and Cowork unified is not available.

  - `chat_cowork_unified_weekly_active_user_count: optional number or null`

    Number of users with activity in Chat and Cowork unified in the 7-day rolling window. Omitted from the response where Chat and Cowork unified is not available.

  - `chat_daily_active_user_count: optional number or null`

    Number of users with claude.ai (chat) activity on the requested day. Omitted from the response while the per-product breakdown is not enabled for this organization.

  - `chat_monthly_active_user_count: optional number or null`

    Number of users with claude.ai (chat) activity in the 30-day rolling window. Omitted from the response while the per-product breakdown is not enabled for this organization.

  - `chat_weekly_active_user_count: optional number or null`

    Number of users with claude.ai (chat) activity in the 7-day rolling window. Omitted from the response while the per-product breakdown is not enabled for this organization.

  - `claude_code_daily_active_user_count: optional number or null`

    Number of users with Claude Code activity on the requested day. Omitted from the response while the per-product breakdown is not enabled for this organization.

  - `claude_code_monthly_active_user_count: optional number or null`

    Number of users with Claude Code activity in the 30-day rolling window. Omitted from the response while the per-product breakdown is not enabled for this organization.

  - `claude_code_weekly_active_user_count: optional number or null`

    Number of users with Claude Code activity in the 7-day rolling window. Omitted from the response while the per-product breakdown is not enabled for this organization.

  - `claude_design_daily_active_user_count: optional number or null`

    Number of users with Claude Design activity on the requested day. Omitted from the response while the per-product breakdown is not enabled for this organization.

  - `claude_design_monthly_active_user_count: optional number or null`

    Number of users with Claude Design activity in the 30-day rolling window. Omitted from the response while the per-product breakdown is not enabled for this organization.

  - `claude_design_weekly_active_user_count: optional number or null`

    Number of users with Claude Design activity in the 7-day rolling window. Omitted from the response while the per-product breakdown is not enabled for this organization.

  - `claude_tag_daily_active_user_count: optional number or null`

    Number of Slack users active in Claude Tag on the requested day. Counts distinct Slack users, including users who have not linked a Claude account, so it can exceed `daily_active_user_count` and `assigned_seat_count`. Null on a day with no measured value, when Claude Tag data cannot be read for the request, or when the response is scoped to an RBAC group (an unlinked user belongs to no group). Omitted from the response on deployments that do not offer Claude Tag reporting.

  - `claude_tag_monthly_active_user_count: optional number or null`

    Number of Slack users active in Claude Tag in the 28-day rolling window. Counts distinct Slack users, including users who have not linked a Claude account, so it can exceed `daily_active_user_count` and `assigned_seat_count`. Null on a day with no measured value, when Claude Tag data cannot be read for the request, or when the response is scoped to an RBAC group (an unlinked user belongs to no group). Omitted from the response on deployments that do not offer Claude Tag reporting.

  - `claude_tag_weekly_active_user_count: optional number or null`

    Number of Slack users active in Claude Tag in the 7-day rolling window. Counts distinct Slack users, including users who have not linked a Claude account, so it can exceed `daily_active_user_count` and `assigned_seat_count`. Null on a day with no measured value, when Claude Tag data cannot be read for the request, or when the response is scoped to an RBAC group (an unlinked user belongs to no group). Omitted from the response on deployments that do not offer Claude Tag reporting.

  - `office_agent_daily_active_user_count: optional number or null`

    Number of users with Claude in Office activity on the requested day. Omitted from the response while the per-product breakdown is not enabled for this organization.

  - `office_agent_monthly_active_user_count: optional number or null`

    Number of users with Claude in Office activity in the 30-day rolling window. Omitted from the response while the per-product breakdown is not enabled for this organization.

  - `office_agent_weekly_active_user_count: optional number or null`

    Number of users with Claude in Office activity in the 7-day rolling window. Omitted from the response while the per-product breakdown is not enabled for this organization.

  - `science_daily_active_user_count: optional number or null`

    Number of users with Claude Science activity on the requested day. Omitted from the response while the per-product breakdown is not enabled for this organization.

  - `science_entitled_user_count: optional number or null`

    Number of users with a Claude Science seat entitlement (per-seat RBAC) at the time of the daily snapshot. This is the top of the funnel and is independent of the org-level Claude Science toggle. Null when the response is scoped to an RBAC group, because entitlement is org-wide and has no per-group analogue. Omitted from the response while the per-product breakdown is not enabled for this organization.

  - `science_monthly_active_user_count: optional number or null`

    Number of users with Claude Science activity in the 30-day rolling window. Omitted from the response while the per-product breakdown is not enabled for this organization.

  - `science_weekly_active_user_count: optional number or null`

    Number of users with Claude Science activity in the 7-day rolling window. Omitted from the response while the per-product breakdown is not enabled for this organization.

- `next_page: string or null`

  Opaque cursor for the next page, or null if no more results. Currently always null: the day series is returned in full.
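
The daily, weekly, and monthly adoption rates share one formula: active users divided by `assigned_seat_count`, times 100. A minimal sketch for recomputing it; the function name, the sample numbers, the one-decimal rounding, and returning `null` for zero seats are assumptions, not documented API behavior.

```bash
# Hypothetical helper: adoption_rate ACTIVE_USERS ASSIGNED_SEAT_COUNT
# Assumptions: one-decimal rounding, and null when there are zero seats.
adoption_rate() {
  awk -v active="$1" -v seats="$2" 'BEGIN {
    if (seats == "null" || seats == 0) print "null"
    else printf "%.1f\n", active / seats * 100
  }'
}

adoption_rate 42 120   # prints 35.0
adoption_rate 42 null  # prints null (e.g. a response scoped to an RBAC group)
```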

#### Example

```bash
curl -G https://api.anthropic.com/v1/organizations/analytics/summaries \
    -H 'anthropic-version: 2026-10-21' \
    -H "Authorization: Bearer $ANTHROPIC_API_KEY" \
    -d 'starting_date=2026-09-01'
```

##### Response (200)

```json
{
  "data": [
    {
      "assigned_seat_count": 0,
      "cowork_daily_active_user_count": 0,
      "cowork_monthly_active_user_count": 0,
      "cowork_weekly_active_user_count": 0,
      "daily_active_user_count": 0,
      "daily_adoption_rate": 0,
      "ending_at": "2019-12-27T18:11:19.117Z",
      "monthly_active_user_count": 0,
      "monthly_adoption_rate": 0,
      "pending_invite_count": 0,
      "starting_at": "2019-12-27T18:11:19.117Z",
      "weekly_active_user_count": 0,
      "weekly_adoption_rate": 0,
      "chat_cowork_unified_daily_active_user_count": 0,
      "chat_cowork_unified_monthly_active_user_count": 0,
      "chat_cowork_unified_weekly_active_user_count": 0,
      "chat_daily_active_user_count": 0,
      "chat_monthly_active_user_count": 0,
      "chat_weekly_active_user_count": 0,
      "claude_code_daily_active_user_count": 0,
      "claude_code_monthly_active_user_count": 0,
      "claude_code_weekly_active_user_count": 0,
      "claude_design_daily_active_user_count": 0,
      "claude_design_monthly_active_user_count": 0,
      "claude_design_weekly_active_user_count": 0,
      "claude_tag_daily_active_user_count": 0,
      "claude_tag_monthly_active_user_count": 0,
      "claude_tag_weekly_active_user_count": 0,
      "office_agent_daily_active_user_count": 0,
      "office_agent_monthly_active_user_count": 0,
      "office_agent_weekly_active_user_count": 0,
      "science_daily_active_user_count": 0,
      "science_entitled_user_count": 0,
      "science_monthly_active_user_count": 0,
      "science_weekly_active_user_count": 0
    }
  ],
  "next_page": "next_page"
}
```
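
One way to flatten a response of this shape into a daily CSV, assuming `jq` is installed; the function name and column headers are hypothetical.

```bash
# Hypothetical helper: read a summaries response on stdin, write CSV.
# @csv renders null (including omitted optional fields) as an empty cell.
summaries_to_csv() {
  jq -r '["day", "dau", "daily_adoption_rate", "claude_code_dau"],
    (.data[] | [
      .starting_at[0:10],
      .daily_active_user_count,
      .daily_adoption_rate,
      .claude_code_daily_active_user_count
    ]) | @csv'
}
```

The day label comes from `starting_at` because `ending_at` is exclusive and points at the following midnight.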

## Analytics › Users

### List User Activity

**GET** `/v1/organizations/analytics/users`

Get per-user activity for a given day or date range, with cursor-based pagination.

Returns activity metrics for each user in the organization, sorted by email
address. Use `group_by[]` for per-RBAC-group aggregates, or `filter[]` to
scope results to specific members, groups, or a chat project. Available
to organizations on a Claude Enterprise plan. Requires an API key with
the `read:analytics` scope.
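
A minimal sketch of the pagination loop, assuming `jq` is installed and that this endpoint uses the `data` / `next_page` envelope, `page` cursor parameter, and headers described for the summaries endpoint; the function name is hypothetical.

```bash
# Hypothetical helper: print every user row for one UTC day, one JSON object per line.
# Assumes the cursor in `next_page` is sent back as the `page` parameter.
list_all_users() {
  day=$1
  page=
  while :; do
    # The cursor arguments are added only when $page is non-empty.
    body=$(curl -sS --fail -G https://api.anthropic.com/v1/organizations/analytics/users \
      -H 'anthropic-version: 2026-10-21' \
      -H "Authorization: Bearer $ANTHROPIC_API_KEY" \
      -d "date=$day" \
      ${page:+--data-urlencode "page=$page"}) || return 1
    printf '%s\n' "$body" | jq -c '.data[]'
    # A null next_page yields an empty string, which ends the loop.
    page=$(printf '%s\n' "$body" | jq -r '.next_page // empty')
    [ -n "$page" ] || break
  done
}
```

For example, `list_all_users 2026-09-01 > users.ndjson`. The cursor is opaque, so it is URL-encoded and passed back unchanged.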

#### Query parameters

- `date: optional string`

  UTC date in YYYY-MM-DD format. The day to get user activity for. Data is typically available with a 1-day lag (varies by query; the error for a too-recent date names the latest available day) and may be revised by a few percent over the following days. No earlier than 2026-01-01.

  format: date

- `ending_date: optional string`

  UTC date in YYYY-MM-DD format. End of the date range (exclusive); only valid with `starting_date`. Data is typically available with a 1-day lag (varies by query; the error for a too-recent date names the latest available day), so the latest allowed value is today. When omitted, it defaults to today; that default is resolved once, when the first page is served, and reused for the rest of the pagination sequence. At most 366 days after `starting_date`.

  format: date

- `"filter[]": optional array of string`

  Filters as `dimension:value`, e.g. `filter[]=rbac_group_id:{id}`. Repeat the parameter to add filters: values for the same dimension are combined with OR, and values for different dimensions are combined with AND. Supported dimensions on this endpoint: `project_id`, `rbac_group_id`, `user_id`. An unsupported dimension returns 400. At most 100 entries.

  Value forms: `project_id` takes a tagged project id (`claude_proj_...`); `rbac_group_id` takes the tagged id (`rbac_group_...`, as emitted in responses and by the spend-limits API) or a bare group UUID, and matches users who held the group at any point during each covered UTC day (time-of-usage attribution); `user_id` takes a tagged user id (`user_...`), as emitted in responses.

  A `project_id` filter limits each member's row to their claude.ai chat activity in that project and cannot be combined with `group_by[]` or an `rbac_group_id` filter. On project-filtered rows, every count in `chat_cowork_unified_metrics.sessions` is 0, because sessions are not measured per project. On any day a member sent a chat message in Chat and Cowork unified, all of that member's project activity for the day is counted in `chat_cowork_unified_metrics.chat` instead of `chat_metrics`.

  maxItems: 100

- `"group_by[]": optional array of AnalyticsUserGroupBy`

  Dimensions to break results out by (e.g. `group_by[]=rbac_group_id`). Supported on this endpoint: `rbac_group_id`. Rows are already per-member, so the one supported grouping aggregates them per RBAC group instead. Grouped rows carry the requested dimension values as additional fields and paginate like ungrouped responses via `next_page`; an unsupported dimension returns 400. `rbac_group_id` attributes a user to every group they held at any point during each covered UTC day, so grouped rows are not an exclusive partition and can sum above org-level totals. At most 100 entries.

  maxItems: 100

- `limit: optional number`

  Number of results per page (1-1000, default 100).

  minimum: 1, maximum: 1000

- `order: optional AnalyticsOrder`

  Sort direction: `asc` or `desc`. Applies to `order_by`, or to the endpoint's default sort field when `order_by` is omitted. Defaults to `asc` for the default sort field and to `desc` when `order_by` names a metric (a top-N ranking).

  - `"asc"`

  - `"desc"`

- `order_by: optional string`

  Sort field. Supported on this endpoint: `email_address`, `chat_cowork_unified_metrics.chat.message_count`, `chat_cowork_unified_metrics.sessions.action_count`, `chat_cowork_unified_metrics.sessions.artifacts_created_count`, `chat_cowork_unified_metrics.sessions.file_edit_count`, `chat_cowork_unified_metrics.sessions.message_count`, `chat_metrics.distinct_skills_used_count`, `chat_metrics.message_count`, `claude_code_metrics.core_metrics.artifacts_created_count`, `claude_code_metrics.core_metrics.commit_count`, `claude_code_metrics.core_metrics.distinct_session_count`, `claude_code_metrics.core_metrics.lines_of_code.added_count`, `claude_code_metrics.core_metrics.lines_of_code.removed_count`, `claude_code_metrics.core_metrics.pull_request_count`, `cowork_metrics.action_count`, `cowork_metrics.artifacts_created_count`, `cowork_metrics.distinct_connectors_used_count`, `cowork_metrics.distinct_plugins_used_count`, `cowork_metrics.distinct_session_count`, `cowork_metrics.file_edit_count`, `cowork_metrics.message_count`, `design_metrics.distinct_projects_used_count`, `design_metrics.distinct_session_count`, `design_metrics.message_count`, `last_activity_date`, `office_metrics.excel.distinct_session_count`, `office_metrics.excel.message_count`, `office_metrics.outlook.distinct_session_count`, `office_metrics.outlook.message_count`, `office_metrics.powerpoint.distinct_session_count`, `office_metrics.powerpoint.message_count`, `office_metrics.word.distinct_session_count`, `office_metrics.word.message_count`, `web_search_count`. An unsupported value returns 400. The default is `email_address`.

  If the request also has `group_by[]`, sending `email_address`, or sending `order` without `order_by`, returns 400. `last_activity_date` can be used only with `starting_date`. The `chat_cowork_unified_metrics` values can be used only where Chat and Cowork unified is available. With a `project_id` filter, the only metrics supported are `chat_metrics.message_count`, `chat_cowork_unified_metrics.chat.message_count`, and `last_activity_date`.

- `page: optional string`

  Opaque cursor from a previous response's `next_page` field.

- `starting_date: optional string`

  UTC date in YYYY-MM-DD format. Start of a date range (inclusive). Use either `date` or `starting_date`, not both. Data is typically available with a 1-day lag (varies by query; the error for a too-recent date names the latest available day) and may be revised by a few percent over the following days. No earlier than 2026-01-01.

  Enables rollup mode: one row per entity, aggregated over the whole range. Additive counters are summed across days. A distinct count is never summed where summing could double-count; its range value is instead recomputed exactly over the window, approximated (typical error under 2%), or null. Creation-event counts are summed per day, and that sum is exact because their per-day values cannot overlap. Each field's description says which treatment applies.

  format: date
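
Several of these parameters constrain one another. As a rough sketch, the combination rules above can be checked before a request is sent. `check_params` and its messages are hypothetical, the dates are illustrative, and the check covers only the cross-parameter rules, not value formats or date limits.

```bash
# Hypothetical client-side check. Each argument is one name=value parameter.
# Prints "ok", or prints the first violated rule and returns 1.
check_params() {
  local has_date='' has_start='' has_end='' grouped='' has_order=''
  local order_by='' project='' group_filter='' p
  for p in "$@"; do
    case $p in
      date=*) has_date=1 ;;
      starting_date=*) has_start=1 ;;
      ending_date=*) has_end=1 ;;
      order=*) has_order=1 ;;
      order_by=*) order_by=${p#order_by=} ;;
      'group_by[]='*) grouped=1 ;;
      'filter[]=project_id:'*) project=1 ;;
      'filter[]=rbac_group_id:'*) group_filter=1 ;;
    esac
  done

  if [ -n "$has_date" ] && [ -n "$has_start" ]; then
    echo 'use date or starting_date, not both'; return 1
  fi
  if [ -n "$has_end" ] && [ -z "$has_start" ]; then
    echo 'ending_date requires starting_date'; return 1
  fi
  if [ "$order_by" = last_activity_date ] && [ -z "$has_start" ]; then
    echo 'last_activity_date requires starting_date'; return 1
  fi
  if [ -n "$project" ] && [ -n "$grouped$group_filter" ]; then
    echo 'project_id cannot be combined with groups'; return 1
  fi
  if [ -n "$grouped" ]; then
    # Grouped requests reject email_address, and order without order_by.
    if [ "$order_by" = email_address ] ||
       { [ -n "$has_order" ] && [ -z "$order_by" ]; }; then
      echo 'grouped rows cannot sort by email_address'; return 1
    fi
  fi
  if [ -n "$project" ]; then
    # email_address is the default sort field; the rest are the only metrics
    # supported with a project_id filter.
    case $order_by in
      ''|email_address|last_activity_date) ;;
      chat_metrics.message_count) ;;
      chat_cowork_unified_metrics.chat.message_count) ;;
      *) echo 'sort metric not supported with project_id'; return 1 ;;
    esac
  fi
  echo ok
}

check_params starting_date=2026-03-01 order_by=last_activity_date  # prints: ok
```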

#### Headers

- `"anthropic-version": optional string`

  The version of the Claude API you want to use.

  Read more about [versioning and version history](https://platform.claude.com/docs/en/api/versioning?sdk=http).

#### Returns

- `data: array of AnalyticsUserActivity`

  - `chat_metrics: AnalyticsChatMetrics`

    Claude.ai activity metrics for a single user on a given day.

    - `connectors_used_count: number`

      Number of MCP connector invocations.

    - `distinct_artifacts_created_count: number`

      Number of distinct artifacts created. Exact in date-range mode: a creation belongs to exactly one day, so the per-day counts never overlap and their sum over the window is the exact count of distinct creations in it.

    - `distinct_connectors_used_count: number or null`

      Distinct claude.ai connectors this user used. Excludes calls whose connector could not be identified and all calls from organizations with zero data retention. Approximate (typical error <2%) in date-range mode. Null on aggregated rows where a distinct count cannot be computed.

    - `distinct_conversation_count: number or null`

      Number of distinct conversations the user participated in. Approximate (typical error <2%) in date-range mode. Null on aggregated rows where a distinct count cannot be computed.

    - `distinct_files_uploaded_count: number or null`

      Number of distinct files linked to the user. This includes files the user uploads and images that Claude's tools return while Claude works, but usually not files Claude delivers to the user in Chat. An image or PDF uploaded to a chat while code execution and file creation is on often counts as two files. Long text pasted into Chat usually counts as one file. Approximate (typical error <2%) in date-range mode. Null on aggregated rows where a distinct count cannot be computed.

    - `distinct_projects_created_count: number`

      Number of distinct projects created. Exact in date-range mode: a creation belongs to exactly one day, so the per-day counts never overlap and their sum over the window is the exact count of distinct creations in it.

    - `distinct_projects_used_count: number or null`

      Number of distinct projects used. Approximate (typical error <2%) in date-range mode. Null on aggregated rows where a distinct count cannot be computed.

    - `distinct_shared_artifacts_viewed_count: number or null`

      Number of distinct shared artifacts the user viewed. Approximate (typical error <2%) in date-range mode. Null on aggregated rows where a distinct count cannot be computed.

    - `distinct_skills_used_count: number or null`

      Number of distinct skills used. Approximate (typical error <2%) in date-range mode. Null on aggregated rows where a distinct count cannot be computed.

    - `message_count: number`

      Number of messages sent

    - `shared_conversations_viewed_count: number`

      Number of times the user opened a shared conversation in a project

    - `thinking_message_count: number`

      Number of messages that used extended thinking

  - `claude_apps_tagged_request_count: number or null`

    Number of the user's requests to Claude models that ran under a tag, across all products. A request in a project counts if the project has a tag. Any other request counts if its chat or session has one. A recent day's count can still grow. Null if tags aren't available to the organization, the date range is over 31 days, rows are grouped, the request filters by `rbac_group_id` or `project_id`, or the counts can't be read.

  - `claude_code_metrics: AnalyticsClaudeCodeMetrics`

    Claude Code activity metrics for a single user on a given day.

    - `core_metrics: AnalyticsCoreCodeMetrics`

      Core Claude Code activity metrics for a single user on a given day.

      - `artifacts_created_count: number`

        Number of artifacts created in Claude Code sessions: an artifact counts once, on the day a session first saves it. Counted from 2026-08-17; 0 on earlier days. Exact in date-range mode: a creation belongs to exactly one day, so the per-day counts never overlap and their sum over the window is the exact count of distinct creations in it.

      - `commit_count: number`

        Number of commits made via Claude Code

      - `distinct_session_count: number or null`

        Number of distinct Claude Code sessions. On aggregated rows and in date-range mode, this is the sum of the per-day distinct counts. A session almost never spans more than one UTC day, so in practice the sum is the true distinct count.

      - `lines_of_code: AnalyticsLinesOfCode`

        Lines of code added and removed via Claude Code.

        - `added_count: number`

          Lines of code added

        - `removed_count: number`

          Lines of code removed

      - `pull_request_count: number`

        Number of pull requests created via Claude Code

    - `tool_actions: AnalyticsToolActions`

      Per-tool accepted/rejected counts for Claude Code file modification tools.

      - `edit_tool: AnalyticsToolActionCounts`

        Accepted/rejected counts for a single Claude Code tool type.

        - `accepted_count: number`

          Number of tool proposals accepted

        - `rejected_count: number`

          Number of tool proposals rejected

      - `multi_edit_tool: AnalyticsToolActionCounts`

        Accepted/rejected counts for a single Claude Code tool type.

      - `notebook_edit_tool: AnalyticsToolActionCounts`

        Accepted/rejected counts for a single Claude Code tool type.

      - `write_tool: AnalyticsToolActionCounts`

        Accepted/rejected counts for a single Claude Code tool type.

  - `connector_file_download_count: number or null`

    Number of completed connector file downloads by the user, into any product. File content that a connector takes or returns inside a tool call does not count, which excludes the Google Drive, Gmail, and Microsoft 365 connectors. A transfer on a day when the user had no other activity is not reported. Null when the organization has a customer-managed encryption key, the row is filtered by project, no covered day was measured, or the value cannot be read for the request. Counted from 2026-12-14; a date range that starts earlier covers only the days since.

  - `connector_file_upload_count: number or null`

    Number of completed connector file uploads by the user, from any product. File content that a connector takes or returns inside a tool call does not count, which excludes the Google Drive, Gmail, and Microsoft 365 connectors. A transfer on a day when the user had no other activity is not reported. Null when the organization has a customer-managed encryption key, the row is filtered by project, no covered day was measured, or the value cannot be read for the request. Counted from 2026-12-14; a date range that starts earlier covers only the days since.

  - `cowork_metrics: AnalyticsCoworkMetrics`

    Cowork activity metrics for a single user on a given day.

    - `action_count: number`

      Number of tool actions completed in Cowork sessions

    - `artifacts_created_count: number`

      Number of artifacts created in Cowork sessions: an artifact counts once, on the day a session first saves it. Counted from 2026-08-17; 0 on earlier days. Exact in date-range mode: a creation belongs to exactly one day, so the per-day counts never overlap and their sum over the window is the exact count of distinct creations in it.

    - `connectors_used_count: number`

      Total number of connector invocations in Cowork sessions

    - `dispatch_turn_count: number`

      Number of Dispatch (background agent) turns completed

    - `distinct_connectors_used_count: number or null`

      Number of distinct connectors used in Cowork sessions. Approximate (typical error <2%) in date-range mode. Null on aggregated rows where a distinct count cannot be computed.

    - `distinct_plugins_used_count: number or null`

      Number of distinct plugins used in Cowork sessions. Null while Cowork plugin-use metrics are not enabled for this organization. Approximate (typical error <2%) in date-range mode. Null on aggregated rows where a distinct count cannot be computed.

    - `distinct_session_count: number or null`

      Number of distinct Cowork sessions. Approximate (typical error <2%) in date-range mode. Null on aggregated rows where a distinct count cannot be computed.

    - `distinct_skills_used_count: number or null`

      Number of distinct skills used in Cowork sessions. Approximate (typical error <2%) in date-range mode. Null on aggregated rows where a distinct count cannot be computed.

    - `edit_tool_count: number or null`

      Number of successful Edit tool calls in Cowork sessions. Null while the file-edit metrics are not enabled for this organization.

    - `file_edit_count: number or null`

      Number of successful file-edit tool calls (Edit, MultiEdit, Write, NotebookEdit) in Cowork sessions. Null, never 0, while the file-edit metrics are not enabled for this organization.

    - `message_count: number`

      Number of messages sent in Cowork sessions

    - `multi_edit_tool_count: number or null`

      Number of successful MultiEdit tool calls in Cowork sessions. Null while the file-edit metrics are not enabled for this organization.

    - `notebook_edit_tool_count: number or null`

      Number of successful NotebookEdit tool calls in Cowork sessions. Null while the file-edit metrics are not enabled for this organization.

    - `plugins_used_count: number or null`

      Total number of plugin invocations in Cowork sessions. Null while Cowork plugin-use metrics are not enabled for this organization.

    - `sessions_with_file_edits_count: number or null`

      Number of distinct Cowork sessions with at least one successful file-edit tool call. Null while the file-edit metrics are not enabled for this organization. Approximate (typical error <2%) in date-range mode. Null on aggregated rows where a distinct count cannot be computed.

    - `skills_used_count: number`

      Total number of skill invocations in Cowork sessions

    - `write_tool_count: number or null`

      Number of successful Write tool calls in Cowork sessions. Null while the file-edit metrics are not enabled for this organization.

  - `design_metrics: AnalyticsDesignMetrics`

    Claude Design activity metrics for a single user on a given day.

    - `distinct_projects_created_count: number`

      Number of distinct Claude Design projects created. Exact in date-range mode: a creation belongs to exactly one day, so the per-day counts never overlap and their sum over the window is the exact count of distinct creations in it.

    - `distinct_projects_used_count: number or null`

      Number of distinct Claude Design projects the user worked in. Approximate (typical error <2%) in date-range mode. Null on aggregated rows where a distinct count cannot be computed.

    - `distinct_session_count: number or null`

      Number of distinct Claude Design sessions. Approximate (typical error <2%) in date-range mode. Null on aggregated rows where a distinct count cannot be computed.

    - `message_count: number`

      Number of messages sent in Claude Design sessions

  - `distinct_user_count: number or null`

    Number of distinct active users represented by this row. Only set for grouped rollups (`group_by[]`); null for per-user rows. In date-range mode, recomputed as an exact distinct count of the group's active members over the requested window, never a sum of per-day values.

  - `office_metrics: AnalyticsOfficeMetrics`

    Office Agent activity metrics for a single user on a given day, broken out by Office product.

    - `excel: AnalyticsOfficeProductMetrics`

      Office Agent activity metrics for a single user on a given day within one Office product.

      - `connectors_used_count: number`

        Number of MCP connector invocations

      - `distinct_connectors_used_count: number or null`

        Number of distinct MCP connectors used. Approximate (typical error <2%) in date-range mode. Null on aggregated rows where a distinct count cannot be computed.

      - `distinct_session_count: number or null`

        Number of distinct Office Agent sessions. Approximate (typical error <2%) in date-range mode. Null on aggregated rows where a distinct count cannot be computed.

      - `distinct_skills_used_count: number or null`

        Number of distinct skills used. Approximate (typical error <2%) in date-range mode. Null on aggregated rows where a distinct count cannot be computed.

      - `message_count: number`

        Number of messages sent

      - `skills_used_count: number`

        Number of skill invocations

    - `outlook: AnalyticsOfficeProductMetrics`

      Office Agent activity metrics for a single user on a given day within one Office product.

    - `powerpoint: AnalyticsOfficeProductMetrics`

      Office Agent activity metrics for a single user on a given day within one Office product.

    - `word: AnalyticsOfficeProductMetrics`

      Office Agent activity metrics for a single user on a given day within one Office product.

  - `science_metrics: AnalyticsScienceMetrics`

    Claude Science activity metrics for a single user on a given day.

    - `delegation_count: number`

      Number of delegations (handoffs to a specialized agent) in Claude Science sessions

    - `distinct_session_count: number or null`

      Number of distinct Claude Science sessions. Approximate (typical error <2%) in date-range mode. Null on aggregated rows where a distinct count cannot be computed.

    - `message_count: number`

      Number of messages sent in Claude Science sessions

    - `remote_compute_job_count: number`

      Number of remote compute jobs launched from Claude Science sessions

    - `skills_used_count: number`

      Total number of skill invocations in Claude Science sessions

  - `user: AnalyticsUser or null`

    The user this row describes. Null on rows aggregated across users.

    - `type: "user"`

      Object type. Always `user`.

      default: user

    - `id: string`

      Tagged user identifier (e.g. `user_...`)

    - `email_address: string`

      Email address of the user

  - `web_search_count: number`

    Number of web searches performed

  - `chat_cowork_unified_metrics: optional AnalyticsChatCoworkUnifiedMetrics or null`

    Activity recorded while the member had Chat and Cowork unified (Cowork's features inside claude.ai chat) turned on, split into `chat` (chat activity) and `sessions` (Cowork activity). Omitted from the response where Chat and Cowork unified is not available.

    - `chat: AnalyticsChatCoworkUnifiedChatMetrics`

      Chat activity recorded while members had Chat and Cowork unified turned
      on.

      - `connectors_used_count: number`

        Same measure as `chat_metrics.connectors_used_count`, for activity recorded while members had Chat and Cowork unified turned on.

      - `distinct_artifacts_created_count: number`

        Same measure as `chat_metrics.distinct_artifacts_created_count`, for activity recorded while members had Chat and Cowork unified turned on. Exact in date-range mode: a creation belongs to exactly one day, so the per-day counts never overlap and their sum over the window is the exact count of distinct creations in it.

      - `distinct_connectors_used_count: number or null`

        Same measure as `chat_metrics.distinct_connectors_used_count`, for activity recorded while members had Chat and Cowork unified turned on. Approximate (typical error <2%) in date-range mode. Null on aggregated rows where a distinct count cannot be computed.

      - `distinct_conversation_count: number or null`

        Number of distinct chat conversations the user participated in while they had Chat and Cowork unified turned on. A chat can be left out on a day when all its messages count in `sessions.message_count`. Approximate (typical error <2%) in date-range mode. Null on aggregated rows where a distinct count cannot be computed.

      - `distinct_files_uploaded_count: number or null`

        Number of distinct files linked to the user while they had Chat and Cowork unified turned on, such as files the user uploads and images that Claude's tools return while Claude works. Unlike `chat_metrics.distinct_files_uploaded_count`, it often includes files Claude delivers to the user in Chat. Long text pasted into Chat usually counts as one file. Approximate (typical error <2%) in date-range mode. Null on aggregated rows where a distinct count cannot be computed.

      - `distinct_projects_created_count: number`

        Same measure as `chat_metrics.distinct_projects_created_count`, for activity recorded while members had Chat and Cowork unified turned on. Exact in date-range mode: a creation belongs to exactly one day, so the per-day counts never overlap and their sum over the window is the exact count of distinct creations in it.

      - `distinct_projects_used_count: number or null`

        Same measure as `chat_metrics.distinct_projects_used_count`, for activity recorded while members had Chat and Cowork unified turned on. Approximate (typical error <2%) in date-range mode. Null on aggregated rows where a distinct count cannot be computed.

      - `distinct_shared_artifacts_viewed_count: number or null`

        Always null: shared-artifact views are not currently measured.

      - `distinct_skills_used_count: number or null`

        Same measure as `chat_metrics.distinct_skills_used_count`, for activity recorded while members had Chat and Cowork unified turned on. Approximate (typical error <2%) in date-range mode. Null on aggregated rows where a distinct count cannot be computed.

      - `message_count: number`

        Number of chat messages sent while members had Chat and Cowork unified
        turned on. A chat can start counting as a Cowork session, for example when
        Claude runs code or edits a file in it. Later messages in that chat can then
        count in `sessions.message_count` instead of here, so do not compare this
        count directly with `chat_metrics.message_count`.

      - `shared_conversations_viewed_count: number`

        Same measure as `chat_metrics.shared_conversations_viewed_count`, for activity recorded while members had Chat and Cowork unified turned on.

      - `thinking_message_count: number`

        Number of chat messages that used extended thinking while members had
        Chat and Cowork unified turned on. It leaves out messages that count in
        `sessions.message_count`, and `sessions` has no thinking count.

    - `sessions: AnalyticsChatCoworkUnifiedSessionsMetrics`

      Cowork session activity recorded while members had Chat and Cowork
      unified turned on.

      - `action_count: number`

        Same measure as `cowork_metrics.action_count`, for activity recorded while members had Chat and Cowork unified turned on.

      - `artifacts_created_count: number`

        Same measure as `cowork_metrics.artifacts_created_count`, for activity recorded while members had Chat and Cowork unified turned on. Exact in date-range mode: a creation belongs to exactly one day, so the per-day counts never overlap and their sum over the window is the exact count of distinct creations in it.

      - `connectors_used_count: number`

        Same measure as `cowork_metrics.connectors_used_count`, for activity recorded while members had Chat and Cowork unified turned on.

      - `dispatch_turn_count: number`

        Same measure as `cowork_metrics.dispatch_turn_count`, for activity recorded while members had Chat and Cowork unified turned on.

      - `distinct_connectors_used_count: number or null`

        Same measure as `cowork_metrics.distinct_connectors_used_count`, for activity recorded while members had Chat and Cowork unified turned on. Approximate (typical error <2%) in date-range mode. Null on aggregated rows where a distinct count cannot be computed.

      - `distinct_plugins_used_count: number or null`

        Same measure as `cowork_metrics.distinct_plugins_used_count`, for activity recorded while members had Chat and Cowork unified turned on. Approximate (typical error <2%) in date-range mode. Null on aggregated rows where a distinct count cannot be computed.

      - `distinct_session_count: number or null`

        Same measure as `cowork_metrics.distinct_session_count`, for activity recorded while members had Chat and Cowork unified turned on. Approximate (typical error <2%) in date-range mode. Null on aggregated rows where a distinct count cannot be computed.

      - `distinct_skills_used_count: number or null`

        Same measure as `cowork_metrics.distinct_skills_used_count`, for activity recorded while members had Chat and Cowork unified turned on. Approximate (typical error <2%) in date-range mode. Null on aggregated rows where a distinct count cannot be computed.

      - `edit_tool_count: number or null`

        Same measure as `cowork_metrics.edit_tool_count`, for activity recorded while members had Chat and Cowork unified turned on.

      - `file_edit_count: number or null`

        Same measure as `cowork_metrics.file_edit_count`, for activity recorded while members had Chat and Cowork unified turned on.

      - `message_count: number`

        Same measure as `cowork_metrics.message_count`, for activity recorded while members had Chat and Cowork unified turned on.

      - `multi_edit_tool_count: number or null`

        Same measure as `cowork_metrics.multi_edit_tool_count`, for activity recorded while members had Chat and Cowork unified turned on. Claude no longer has a multi-edit tool, so expect 0 when not null; each edit is now a separate Edit tool call, counted in `edit_tool_count` and `file_edit_count`.

      - `notebook_edit_tool_count: number or null`

        Same measure as `cowork_metrics.notebook_edit_tool_count`, for activity recorded while members had Chat and Cowork unified turned on.

      - `plugins_used_count: number or null`

        Same measure as `cowork_metrics.plugins_used_count`, for activity recorded while members had Chat and Cowork unified turned on.

      - `sessions_with_file_edits_count: number or null`

        Same measure as `cowork_metrics.sessions_with_file_edits_count`, for activity recorded while members had Chat and Cowork unified turned on. Approximate (typical error <2%) in date-range mode. Null on aggregated rows where a distinct count cannot be computed.

      - `skills_used_count: number`

        Same measure as `cowork_metrics.skills_used_count`, for activity recorded while members had Chat and Cowork unified turned on.

      - `write_tool_count: number or null`

        Same measure as `cowork_metrics.write_tool_count`, for activity recorded while members had Chat and Cowork unified turned on.

  - `claude_tag_metrics: optional AnalyticsClaudeTagMetrics or null`

    Claude Tag activity in Slack by a user who has linked a Claude account. Activity by Slack users who have not linked an account appears only in the `/summaries` Claude Tag counts, so these rows do not add up to those counts. Omitted from the response on deployments that do not offer Claude Tag reporting.

    - `active_day_count: number or null`

      1 on a day the user was active in Claude Tag in Slack, otherwise 0. Summed over the window in date-range mode, so it is the number of active days; on grouped rows, the total of each member's active days. Null when Claude Tag data cannot be read for the request. Otherwise, 0 on a row filtered by project, and null on any other row when no covered day was measured.

    - `active_message_count: number or null`

      Number of the user's Slack messages that made them active: @-mentions, direct messages, group direct message asks, and thread posts Claude answered. Other messages are not counted. Null when Claude Tag data cannot be read for the request. Otherwise, 0 on a row filtered by project, and null on any other row when no covered day was measured.

  - `last_activity_date: optional string or null`

    Most recent UTC day (YYYY-MM-DD) within the requested window on which the user had any counted activity. In single-day mode it equals the requested `date`. In date-range rollup mode it is the latest active day from `starting_date` (inclusive) to `ending_date` (exclusive), and never earlier than the window start. On filtered requests (`filter[]`), only days matching the filter count: with `filter[]=rbac_group_id:{id}` it is the last day the user was active while a member of that group, consistent with the row's other metrics. On grouped (`group_by[]`) rows, it is the latest day any member of the group was active (the requested `date` in single-day mode). Omitted from the response while last-activity reporting is not enabled for this organization.

    format: date

  - `rbac_group_id: optional string or null`

    Tagged RBAC group identifier (`rbac_group_...`), matching the spend-limits API spelling. Present only when the request grouped by `rbac_group_id`.

  - `rbac_group_name: optional string or null`

    Resolved RBAC group display name, alongside `rbac_group_id` when name resolution is available. Null if the group has been deleted or its name could not be resolved; `rbac_group_id` remains the stable key.

- `next_page: string or null`

  Opaque cursor for the next page, or null if no more results
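
To read every row, pass each response's `next_page` back as `page` until it is null. A minimal sketch follows; `fetch_all_users` is a hypothetical name. It assumes the original query parameters are resent with each page and that the cursor contains no double quotes.

```bash
# Hypothetical helper: prints each page's JSON body for one UTC date ($1).
fetch_all_users() {
  local page='' body
  while :; do
    # Assumption: date and limit are resent on every page.
    # The page parameter is added only once a cursor is known.
    body=$(curl -sSf -G https://api.anthropic.com/v1/organizations/analytics/users \
        -H 'anthropic-version: 2026-10-21' \
        -H "Authorization: Bearer $ANTHROPIC_API_KEY" \
        --data-urlencode "date=$1" \
        --data-urlencode 'limit=1000' \
        ${page:+--data-urlencode "page=$page"}) || return 1
    printf '%s\n' "$body"

    # Assumption: the cursor has no double quotes. A null next_page does not
    # match the pattern, which leaves page empty and ends the loop.
    page=$(printf '%s\n' "$body" |
        sed -n 's/.*"next_page": *"\([^"]*\)".*/\1/p')
    [ -n "$page" ] || break
  done
}
```

The `sed` extraction keeps the sketch free of extra tools; a JSON parser such as `jq` is the more robust choice in practice.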

#### Example

```bash
curl https://api.anthropic.com/v1/organizations/analytics/users \
    -H 'anthropic-version: 2026-10-21' \
    -H "Authorization: Bearer $ANTHROPIC_API_KEY"
```
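
A date range combined with `order_by` and `limit` gives a top-N ranking. One possible sketch, with the hypothetical function name `top_committers`, ranks members by Claude Code commits over a window:

```bash
# Hypothetical helper. $1: start date (inclusive), $2: end date (exclusive),
# $3: number of rows. order is omitted because it defaults to desc for a metric.
top_committers() {
  curl -sS -G https://api.anthropic.com/v1/organizations/analytics/users \
      -H 'anthropic-version: 2026-10-21' \
      -H "Authorization: Bearer $ANTHROPIC_API_KEY" \
      --data-urlencode "starting_date=$1" \
      --data-urlencode "ending_date=$2" \
      --data-urlencode 'order_by=claude_code_metrics.core_metrics.commit_count' \
      --data-urlencode "limit=$3"
}
```

Because `ending_date` is exclusive, `top_committers 2026-03-01 2026-04-01 10` covers March 1 through March 31.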

##### Response (200)

```json
{
  "data": [
    {
      "chat_metrics": {
        "connectors_used_count": 0,
        "distinct_artifacts_created_count": 0,
        "distinct_connectors_used_count": 0,
        "distinct_conversation_count": 0,
        "distinct_files_uploaded_count": 0,
        "distinct_projects_created_count": 0,
        "distinct_projects_used_count": 0,
        "distinct_shared_artifacts_viewed_count": 0,
        "distinct_skills_used_count": 0,
        "message_count": 0,
        "shared_conversations_viewed_count": 0,
        "thinking_message_count": 0
      },
      "claude_apps_tagged_request_count": 0,
      "claude_code_metrics": {
        "core_metrics": {
          "artifacts_created_count": 0,
          "commit_count": 0,
          "distinct_session_count": 0,
          "lines_of_code": {
            "added_count": 0,
            "removed_count": 0
          },
          "pull_request_count": 0
        },
        "tool_actions": {
          "edit_tool": {
            "accepted_count": 0,
            "rejected_count": 0
          },
          "multi_edit_tool": {
            "accepted_count": 0,
            "rejected_count": 0
          },
          "notebook_edit_tool": {
            "accepted_count": 0,
            "rejected_count": 0
          },
          "write_tool": {
            "accepted_count": 0,
            "rejected_count": 0
          }
        }
      },
      "connector_file_download_count": 0,
      "connector_file_upload_count": 0,
      "cowork_metrics": {
        "action_count": 0,
        "artifacts_created_count": 0,
        "connectors_used_count": 0,
        "dispatch_turn_count": 0,
        "distinct_connectors_used_count": 0,
        "distinct_plugins_used_count": 0,
        "distinct_session_count": 0,
        "distinct_skills_used_count": 0,
        "edit_tool_count": 0,
        "file_edit_count": 0,
        "message_count": 0,
        "multi_edit_tool_count": 0,
        "notebook_edit_tool_count": 0,
        "plugins_used_count": 0,
        "sessions_with_file_edits_count": 0,
        "skills_used_count": 0,
        "write_tool_count": 0
      },
      "design_metrics": {
        "distinct_projects_created_count": 0,
        "distinct_projects_used_count": 0,
        "distinct_session_count": 0,
        "message_count": 0
      },
      "distinct_user_count": 0,
      "office_metrics": {
        "excel": {
          "connectors_used_count": 0,
          "distinct_connectors_used_count": 0,
          "distinct_session_count": 0,
          "distinct_skills_used_count": 0,
          "message_count": 0,
          "skills_used_count": 0
        },
        "outlook": {
          "connectors_used_count": 0,
          "distinct_connectors_used_count": 0,
          "distinct_session_count": 0,
          "distinct_skills_used_count": 0,
          "message_count": 0,
          "skills_used_count": 0
        },
        "powerpoint": {
          "connectors_used_count": 0,
          "distinct_connectors_used_count": 0,
          "distinct_session_count": 0,
          "distinct_skills_used_count": 0,
          "message_count": 0,
          "skills_used_count": 0
        },
        "word": {
          "connectors_used_count": 0,
          "distinct_connectors_used_count": 0,
          "distinct_session_count": 0,
          "distinct_skills_used_count": 0,
          "message_count": 0,
          "skills_used_count": 0
        }
      },
      "science_metrics": {
        "delegation_count": 0,
        "distinct_session_count": 0,
        "message_count": 0,
        "remote_compute_job_count": 0,
        "skills_used_count": 0
      },
      "user": {
        "id": "id",
        "email_address": "email_address",
        "type": "user"
      },
      "web_search_count": 0,
      "chat_cowork_unified_metrics": {
        "chat": {
          "connectors_used_count": 0,
          "distinct_artifacts_created_count": 0,
          "distinct_connectors_used_count": 0,
          "distinct_conversation_count": 0,
          "distinct_files_uploaded_count": 0,
          "distinct_projects_created_count": 0,
          "distinct_projects_used_count": 0,
          "distinct_shared_artifacts_viewed_count": 0,
          "distinct_skills_used_count": 0,
          "message_count": 0,
          "shared_conversations_viewed_count": 0,
          "thinking_message_count": 0
        },
        "sessions": {
          "action_count": 0,
          "artifacts_created_count": 0,
          "connectors_used_count": 0,
          "dispatch_turn_count": 0,
          "distinct_connectors_used_count": 0,
          "distinct_plugins_used_count": 0,
          "distinct_session_count": 0,
          "distinct_skills_used_count": 0,
          "edit_tool_count": 0,
          "file_edit_count": 0,
          "message_count": 0,
          "multi_edit_tool_count": 0,
          "notebook_edit_tool_count": 0,
          "plugins_used_count": 0,
          "sessions_with_file_edits_count": 0,
          "skills_used_count": 0,
          "write_tool_count": 0
        }
      },
      "claude_tag_metrics": {
        "active_day_count": 0,
        "active_message_count": 0
      },
      "last_activity_date": "2019-12-27",
      "rbac_group_id": "rbac_group_id",
      "rbac_group_name": "rbac_group_name"
    }
  ],
  "next_page": "next_page"
}
```

## Analytics › Apps › Chat › Projects

### Get Chat Project Usage

**GET** `/v1/organizations/analytics/apps/chat/projects`

Get per-project activity for a given day, with cursor-based pagination.

Returns activity metrics for each project in the organization, sorted by
project ID. Use `group_by[]` to break projects out per member or per RBAC
group, and `filter[]` to scope results; the parameter descriptions list the
supported dimensions. Available to organizations on a Claude Enterprise
plan. Requires an API key with the `read:analytics` scope.
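
A minimal sketch of a per-member breakdown for one day, assuming `ANTHROPIC_API_KEY` holds a key with the `read:analytics` scope. The function name and sample date are hypothetical.

```bash
# Hypothetical wrapper: one day of project activity, broken out per member.
# Usage: project_usage_by_member 2026-03-02
project_usage_by_member() {
  # -G sends the data as a query string; -g turns off curl's URL globbing.
  curl -sS -g -G https://api.anthropic.com/v1/organizations/analytics/apps/chat/projects \
    -H 'anthropic-version: 2026-10-21' \
    -H "Authorization: Bearer $ANTHROPIC_API_KEY" \
    --data-urlencode "date=$1" \
    --data-urlencode 'group_by[]=user_id'
}
```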

#### Query parameters

- `date: optional string`

  The UTC day to get project activity for, in YYYY-MM-DD format, no earlier than 2026-01-01. Data is typically available with a 1-day lag (the lag varies by query; the error for a too-recent date names the latest available day) and may be revised by a few percent over the following days.

  format: date

- `ending_date: optional string`

  UTC date in YYYY-MM-DD format. End of the date range (exclusive); only valid with `starting_date`, and at most 366 days after it. Data is typically available with a 1-day lag (the lag varies by query; the error for a too-recent date names the latest available day), so this can be at most today. Today is also the default when omitted; that default is resolved once, when the first page is served, and reused for the rest of the pagination sequence.

  format: date

- `"filter[]": optional array of string`

  Filters as `dimension:value`, e.g. `filter[]=rbac_group_id:{id}`. Repeat the parameter to combine filters: values for the same dimension are ORed, and different dimensions are ANDed. Supported dimensions on this endpoint: `project_id`, `rbac_group_id`, `user_id`. An unsupported dimension returns 400. At most 100 entries.

  `project_id` takes a tagged project id (`claude_proj_...`). `rbac_group_id` takes the tagged id (`rbac_group_...`, as emitted in responses and by the spend-limits API) or a bare group UUID, and matches users who held the group at any point during each covered UTC day (time-of-usage attribution). `user_id` takes a tagged user id (`user_...`), as emitted in responses.

  maxItems: 100

- `"group_by[]": optional array of AnalyticsProjectGroupBy`

  Dimensions to break results out by (e.g. `group_by[]=user_id`). Supported on this endpoint: `rbac_group_id`, `user_id`. An unsupported dimension returns 400. At most 100 entries. Grouped rows carry the requested dimension values as additional fields and paginate like ungrouped responses via `next_page`. `rbac_group_id` attributes a user to every group they held at any point during each covered UTC day, so grouped rows can overlap and their sum can exceed org-level totals.

  maxItems: 100

  - `"rbac_group_id"`

  - `"user_id"`

- `limit: optional number`

  Number of results per page (1-1000, default 100).

  minimum: 1, maximum: 1000

- `order: optional AnalyticsOrder`

  Sort direction: `asc` or `desc`. Applies to `order_by`, or to the endpoint's default sort field when `order_by` is omitted. Defaults to `asc` for the endpoint's default sort field and to `desc` when `order_by` names a metric (a top-N ranking).

  - `"asc"`

  - `"desc"`

- `order_by: optional string`

  Sort field. Supported on this endpoint: `project_id` (the default). An unsupported value returns 400. Sending `order_by`, or `order` without `order_by`, returns 400 if the request also has `group_by[]` or a filter on `rbac_group_id` or `user_id`.

- `page: optional string`

  Opaque cursor from a previous response's `next_page` field.

- `starting_date: optional string`

  UTC date in YYYY-MM-DD format. Start of a date range (inclusive), no earlier than 2026-01-01. Use either `date` or `starting_date`, not both.

  Enables rollup mode: one row per entity, aggregated over the whole range. Additive counters are summed across days. A distinct count is never summed where summing could double-count; its range value is instead recomputed exactly over the window, approximated (typical error under 2%), or null. Creation-event counts, whose per-day values cannot overlap, are per-day sums that are themselves exact. Each field's description says which rule applies.

  Data is typically available with a 1-day lag (the lag varies by query; the error for a too-recent date names the latest available day) and may be revised by a few percent over the following days.

  format: date
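
The range and filter parameters above can be combined roughly as follows. This is a minimal sketch: the `project_rollup` function, the dates, and the `PROJECT_A`, `PROJECT_B`, and `USER_ID` variables are hypothetical stand-ins for real tagged ids.

```bash
# Hypothetical wrapper: rollup over [START, END) with any number of filters.
# Usage: project_rollup START END [dimension:value ...]
project_rollup() {
  start=$1; end=$2; shift 2
  # Turn each remaining argument into a repeated filter[] parameter.
  for f in "$@"; do
    set -- "$@" --data-urlencode "filter[]=$f"
    shift
  done
  curl -sS -g -G https://api.anthropic.com/v1/organizations/analytics/apps/chat/projects \
    -H 'anthropic-version: 2026-10-21' \
    -H "Authorization: Bearer $ANTHROPIC_API_KEY" \
    --data-urlencode "starting_date=$start" \
    --data-urlencode "ending_date=$end" \
    "$@"
}

# (project A OR project B) AND one user, for all of March 2026:
# project_rollup 2026-03-01 2026-04-01 \
#   "project_id:$PROJECT_A" "project_id:$PROJECT_B" "user_id:$USER_ID"
```

The sketch sends neither `order` nor `order_by`, because either one returns 400 alongside a `user_id` filter.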

#### Headers

- `"anthropic-version": optional string`

  The version of the Claude API you want to use.

  Read more about [versioning and the version history](https://platform.claude.com/docs/en/api/versioning?sdk=http).

#### Returns

- `data: array of AnalyticsProjectActivity`

  - `created_at: string or null`

    Project creation timestamp in RFC 3339 format. Null if the project was deleted before attribution was recorded.

    format: date-time

  - `created_by: AnalyticsUser or null`

    User who created the project. Null if the project was deleted before attribution was recorded, or if the creator's account no longer exists.

    - `type: "user"`

      Object type. Always `user`.

      default: user

    - `id: string`

      Tagged user identifier (e.g. `user_...`).

    - `email_address: string`

      Email address of the user.

  - `distinct_conversation_count: number or null`

    Number of distinct conversations in the project. Null on aggregated rows where a distinct count cannot be computed.

  - `distinct_user_count: number`

    Number of distinct users who used the project on the requested day or, in date-range mode, over the requested window. The range value is recomputed as an exact distinct count over the window, never a sum of per-day values.

  - `message_count: number`

    Number of messages sent in the project on the requested day.

  - `project_id: string`

    Tagged project identifier (e.g. `claude_proj_...`).

  - `project_name: string`

    Name of the project.

  - `rbac_group_id: optional string or null`

    Tagged RBAC group identifier (`rbac_group_...`), matching the spend-limits API spelling. Present only when the request grouped by `rbac_group_id`.

  - `rbac_group_name: optional string or null`

    Resolved RBAC group display name, alongside `rbac_group_id` when name resolution is available. Null if the group has been deleted or its name could not be resolved; `rbac_group_id` remains the stable key.

  - `user_id: optional string or null`

    Tagged user identifier (e.g. `user_...`). Present only when the request grouped by `user_id`.

- `next_page: string or null`

  Opaque cursor for the next page, or null if there are no more results.
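
A small sketch of why `distinct_user_count` is recomputed over the window instead of summed per day. The activity log and user names are hypothetical.

```bash
# Hypothetical activity log: one "day user" pair per line.
activity='2026-03-01 alice
2026-03-01 bob
2026-03-02 alice'

# Summing per-day distinct users counts alice once for each day she was active.
per_day_sum=$(printf '%s\n' "$activity" | sort -u | awk 'END { print NR }')

# A distinct count over the whole window counts alice once.
window_distinct=$(printf '%s\n' "$activity" | awk '{ print $2 }' | sort -u | awk 'END { print NR }')

echo "per-day sum: $per_day_sum, window distinct: $window_distinct"
# prints per-day sum: 3, window distinct: 2
```

For a multi-day user count, request the range with `starting_date` rather than adding up single-day responses.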

#### Example

```bash
curl https://api.anthropic.com/v1/organizations/analytics/apps/chat/projects \
    -H 'anthropic-version: 2026-10-21' \
    -H "Authorization: Bearer $ANTHROPIC_API_KEY"
```

##### Response (200)

```json
{
  "data": [
    {
      "created_at": "2019-12-27T18:11:19.117Z",
      "created_by": {
        "id": "id",
        "email_address": "email_address",
        "type": "user"
      },
      "distinct_conversation_count": 0,
      "distinct_user_count": 0,
      "message_count": 0,
      "project_id": "project_id",
      "project_name": "project_name",
      "rbac_group_id": "rbac_group_id",
      "rbac_group_name": "rbac_group_name",
      "user_id": "user_id"
    }
  ],
  "next_page": "next_page"
}
```
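
One way to follow `next_page` until it is null is sketched here. The function name is hypothetical. The sketch sends the same query parameters on each request and reads the opaque cursor with a JSON parser (`jq`).

```bash
# Hypothetical helper: print every page of project activity for one day.
# Usage: fetch_all_projects 2026-03-02
fetch_all_projects() {
  day=$1
  cursor=
  while :; do
    # Send the same query parameters on each request, plus the cursor.
    set -- --data-urlencode "date=$day" --data-urlencode 'limit=1000'
    if [ -n "$cursor" ]; then
      set -- "$@" --data-urlencode "page=$cursor"
    fi
    body=$(curl -fsS -G https://api.anthropic.com/v1/organizations/analytics/apps/chat/projects \
      -H 'anthropic-version: 2026-10-21' \
      -H "Authorization: Bearer $ANTHROPIC_API_KEY" \
      "$@") || return 1
    printf '%s\n' "$body"
    # A null value yields an empty cursor.
    cursor=$(printf '%s\n' "$body" | jq -r '.next_page // empty')
    [ -n "$cursor" ] || break
  done
}
```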

## Analytics › Connectors

### Get Connector Usage

**GET** `/v1/organizations/analytics/connectors`

Get per-connector usage for a given day, with cursor-based pagination.

Returns connector usage metrics for the organization, sorted by connector
name. Connector names are normalized across sources; for example,
"Atlassian MCP server" and "mcp-atlassian" both appear as "atlassian". Use
`group_by[]` to break usage out per member, per RBAC group, or per product
surface, and `filter[]` to scope results; the parameter descriptions list
the supported dimensions. Available to organizations on a Claude Enterprise
plan. Requires an API key with the `read:analytics` scope.
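
A minimal sketch that scopes results to one normalized connector name and splits them per product surface. The function name and sample date are hypothetical.

```bash
# Hypothetical wrapper: one connector's usage for a day, broken out per product.
# Usage: connector_by_product 2026-06-15 atlassian
connector_by_product() {
  # --data-urlencode escapes the value, so names with spaces are safe to pass.
  curl -sS -g -G https://api.anthropic.com/v1/organizations/analytics/connectors \
    -H 'anthropic-version: 2026-10-21' \
    -H "Authorization: Bearer $ANTHROPIC_API_KEY" \
    --data-urlencode "date=$1" \
    --data-urlencode "filter[]=connector_name:$2" \
    --data-urlencode 'group_by[]=product'
}
```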

#### Query parameters

- `date: optional string`

  The UTC day to get connector usage for, in YYYY-MM-DD format, no earlier than 2026-01-01. Data is typically available with a 1-day lag (the lag varies by query; the error for a too-recent date names the latest available day) and may be revised by a few percent over the following days.

  format: date

- `ending_date: optional string`

  UTC date in YYYY-MM-DD format. End of the date range (exclusive); only valid with `starting_date`, and at most 366 days after it. Data is typically available with a 1-day lag (the lag varies by query; the error for a too-recent date names the latest available day), so this can be at most today. Today is also the default when omitted; that default is resolved once, when the first page is served, and reused for the rest of the pagination sequence.

  format: date

- `"filter[]": optional array of string`

  Filters as `dimension:value`, e.g. `filter[]=rbac_group_id:{id}`. Repeat the parameter to combine filters: values for the same dimension are ORed, and different dimensions are ANDed. Supported dimensions on this endpoint: `connector_name`, `product`, `rbac_group_id`, `user_id`. An unsupported dimension returns 400. At most 100 entries.

  `connector_name` matches case-insensitively. A display name such as 'GitHub MCP' also matches its normalized stored form ('github'), and rows whose `connector_name` is an opaque connector id also match on the connector's display name (`connector_display_name`). `product` is one of `chat_cowork_unified`, `chat`, `claude_code`, `cowork`, or `office_agent`; `chat_cowork_unified` is accepted only where Chat and Cowork unified is available. `rbac_group_id` takes the tagged id (`rbac_group_...`, as emitted in responses and by the spend-limits API) or a bare group UUID, and matches users who held the group at any point during each covered UTC day (time-of-usage attribution). `user_id` takes a tagged user id (`user_...`), as emitted in responses.

  maxItems: 100

- `"group_by[]": optional array of AnalyticsConnectorGroupBy`

  Dimensions to break results out by (e.g. `group_by[]=user_id`). Supported on this endpoint: `product`, `rbac_group_id`, `user_id`. An unsupported dimension returns 400. At most 100 entries. Grouped rows carry the requested dimension values as additional fields and paginate like ungrouped responses via `next_page`. `rbac_group_id` attributes a user to every group they held at any point during each covered UTC day, so grouped rows can overlap and their sum can exceed org-level totals.

  maxItems: 100

  - `"product"`

  - `"rbac_group_id"`

  - `"user_id"`

- `limit: optional number`

  Number of results per page (1-1000, default 100).

  minimum: 1, maximum: 1000

- `order: optional AnalyticsOrder`

  Sort direction: `asc` or `desc`. Applies to `order_by`, or to the endpoint's default sort field when `order_by` is omitted. Defaults to `asc` for the endpoint's default sort field and to `desc` when `order_by` names a metric (a top-N ranking).

  - `"asc"`

  - `"desc"`

- `order_by: optional string`

  Sort field. Supported on this endpoint: `connector_name`, `distinct_user_count`, `read_call_count`, `unclassified_call_count`, `write_call_count`. An unsupported value returns 400. The default is `connector_name`. Sending it, or `order` without `order_by`, returns 400 if the request also has `group_by[]` or a filter on `product`, `rbac_group_id`, or `user_id`. `read_call_count`, `write_call_count`, and `unclassified_call_count` return 400 when the requested dates include a day before 2026-05-29.

- `page: optional string`

  Opaque cursor from a previous response's `next_page` field.

- `starting_date: optional string`

  UTC date in YYYY-MM-DD format. Start of a date range (inclusive), no earlier than 2026-01-01. Use either `date` or `starting_date`, not both.

  Enables rollup mode: one row per entity, aggregated over the whole range. Additive counters are summed across days. A distinct count is never summed where summing could double-count; its range value is instead recomputed exactly over the window, approximated (typical error under 2%), or null. Creation-event counts, whose per-day values cannot overlap, are per-day sums that are themselves exact. Each field's description says which rule applies.

  Data is typically available with a 1-day lag (the lag varies by query; the error for a too-recent date names the latest available day) and may be revised by a few percent over the following days.

  format: date
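
The `order_by` rules above allow a top-N ranking over a date range. A minimal sketch follows; the function name, the default of 10 rows, the local date check, and the sample dates are hypothetical choices.

```bash
# Hypothetical wrapper: the N connectors with the most write calls in [START, END).
# Usage: top_write_connectors 2026-06-01 2026-07-01 [N]
top_write_connectors() {
  start=$1; end=$2; n=${3:-10}
  # Call-count sorts return 400 for days before 2026-05-29, so fail early.
  if [ "$(printf '%s' "$start" | tr -d '-')" -lt 20260529 ]; then
    echo 'starting_date must be 2026-05-29 or later for this sort' >&2
    return 2
  fi
  # No order parameter: a metric sort defaults to desc.
  curl -sS -G https://api.anthropic.com/v1/organizations/analytics/connectors \
    -H 'anthropic-version: 2026-10-21' \
    -H "Authorization: Bearer $ANTHROPIC_API_KEY" \
    --data-urlencode "starting_date=$start" \
    --data-urlencode "ending_date=$end" \
    --data-urlencode 'order_by=write_call_count' \
    --data-urlencode "limit=$n"
}
```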

#### Headers

- `"anthropic-version": optional string`

  The version of the Claude API you want to use.

  Read more about [versioning and the version history](https://platform.claude.com/docs/en/api/versioning?sdk=http).

#### Returns

- `data: array of AnalyticsConnectorActivity`

  - `chat_metrics: AnalyticsConnectorChatMetrics`

    Claude.ai activity metrics for a single connector on a given day.

    - `distinct_conversation_connector_used_count: number or null`

      Number of distinct conversations in which the connector was used. Approximate (typical error <2%) in date-range mode. Null on aggregated rows where a distinct count cannot be computed.

  - `claude_code_metrics: AnalyticsConnectorClaudeCodeMetrics`

    Claude Code activity metrics for a single connector on a given day.

    - `distinct_session_connector_used_count: number or null`

      Number of distinct Claude Code sessions in which the connector was used. Approximate (typical error <2%) in date-range mode. Null on aggregated rows where a distinct count cannot be computed.

  - `connector_display_name: string or null`

    Human-readable display name for rows whose `connector_name` is an opaque connector id rather than a readable name, resolved at request time from the organization's connectors (including connectors that have since been removed). `connector_name` remains the row's stable key for sorting and pagination, and `filter[]=connector_name:{value}` also matches these rows by display name. Display names are not unique, and the same connector's claude.ai usage can appear under a separate row with a readable `connector_name`. Null when `connector_name` is already a readable name, when the id cannot be resolved to one of the organization's connectors, or when display-name resolution is not enabled for this organization.

  - `connector_name: string`

    Name of the connector. Some rows carry an opaque connector id here instead of a readable name; `connector_display_name` holds the resolved name for those rows.

  - `cowork_metrics: AnalyticsConnectorCoworkMetrics`

    Cowork activity metrics for a single connector on a given day.

    - `distinct_session_connector_used_count: number or null`

      Number of distinct Cowork sessions in which the connector was used. Approximate (typical error <2%) in date-range mode. Null on aggregated rows where a distinct count cannot be computed.

  - `distinct_user_count: number`

    Number of distinct users who used the connector on the requested day or, in date-range mode, over the requested window. The range value is recomputed as an exact distinct count over the window, never a sum of per-day values.

  - `individual_auth_distinct_user_count: number or null`

    Number of distinct users whose use of this connector on the requested day ran on their own individual credential, connected through their own consent flow. Companion bucket to `managed_auth_distinct_user_count`, which carries the measurement, attribution, and null rules. Users whose requests used no stored credential count in neither bucket.

  - `managed_auth_distinct_user_count: number or null`

    Number of distinct users whose use of this connector on the requested day ran on Enterprise Managed Auth (an organization-managed credential provisioned through the organization's identity provider), read from the token record each request used.

    Null, never 0, when any of the following holds: managed-auth reporting is not enabled for the organization; the value cannot be attributed to the row; neither credentialed requests nor managed-token mint events (a managed credential being provisioned for a user's use of the connector) were observed that day; or the day predates 2026-07-01, the first day with backing data (the data is forward-only, with no backfill).

    When credentialed requests or mint events were observed and attributed, both managed-auth fields populate, reporting 0 for a bucket with no users. The two counts are independent, not a partition: a user whose requests that day used both kinds of credential counts in both. Mint events carry user attribution but not surface attribution. They count as observed auth activity on `user_id` and `rbac_group_id` cuts, attributed to the user the credential was provisioned for, but never on a cut that references `product` (group or filter).

    When the whole window starts on or after 2026-07-01, date-range rollup mode (`starting_date`/`ending_date`) computes both fields exactly over the window as distinct users with at least one qualifying day, and the null-versus-0 and mint-event rules apply to the window instead of the day. A range starting earlier reports every managed-auth field as null, never a partial-window value.

  - `office_metrics: AnalyticsConnectorOfficeMetrics`

    Office Agent activity metrics for a single connector on a given day, broken out by Office product.

    - `excel: AnalyticsConnectorOfficeProductMetrics`

      Office Agent activity metrics for a single connector on a given day within one Office product.

      - `distinct_session_connector_used_count: number or null`

        Number of distinct Office Agent sessions in which the connector was used. Approximate (typical error <2%) in date-range mode. Null on aggregated rows where a distinct count cannot be computed.

    - `outlook: AnalyticsConnectorOfficeProductMetrics`

      Office Agent activity metrics for a single connector on a given day within one Office product.

    - `powerpoint: AnalyticsConnectorOfficeProductMetrics`

      Office Agent activity metrics for a single connector on a given day within one Office product.

    - `word: AnalyticsConnectorOfficeProductMetrics`

      Office Agent activity metrics for a single connector on a given day within one Office product.

  - `read_call_count: number or null`

    Number of connector tool calls on the requested day whose trusted read-only annotation marked them read-only. Call count, not distinct users. Every call recorded on a classified surface lands in exactly one of `read_call_count`, `write_call_count`, or `unclassified_call_count`, so the three sum to the day's classified calls.

    Classification is forward-only per surface: claude.ai from 2026-06-01, Claude Code from 2026-05-30, Claude in Office from 2026-05-29, and Cowork from 2026-06-02 (calls from Cowork clients predating annotation forwarding land in `unclassified_call_count`). Null, never 0, when the value cannot be stated: the read/write split is not enabled for this organization, or the day predates 2026-05-29.

    For a date-range total, sum the per-day values, but treat a window that extends before 2026-05-29 as null rather than summing only its covered days. Date-range rollup mode (`starting_date`/`ending_date`) applies both rules server-side.

  - `unclassified_call_count: number or null`

    Number of connector tool calls on the requested day with no trusted read-only annotation. Unclassified calls are common, because the annotation is optional in the MCP spec and is discarded when connector access controls are active. This field shows how much of the day's classified activity the read/write split actually covers. Call count, not distinct users. One of the three call-classification buckets; see `read_call_count` for the per-surface data-start dates, null conditions, and date-range guidance.

  - `write_call_count: number or null`

    Number of connector tool calls on the requested day whose trusted read-only annotation marked them not read-only. Call count, not distinct users. One of the three call-classification buckets; see `read_call_count` for the per-surface data-start dates, null conditions, and date-range guidance.

  - `chat_cowork_unified_metrics: optional AnalyticsConnectorChatCoworkUnifiedMetrics or null`

    Connector use recorded while members had Chat and Cowork unified (Cowork's features inside claude.ai chat) turned on, split into chat conversations and Cowork sessions. A count is null in date-range mode where it cannot be computed. Omitted from the response where Chat and Cowork unified is not available.

    - `chat: AnalyticsConnectorChatCoworkUnifiedChatMetrics`

      A connector's use in chat conversations recorded while members had
      Chat and Cowork unified turned on.

      - `distinct_conversation_connector_used_count: number or null`

        Same measure as `chat_metrics.distinct_conversation_connector_used_count`, for activity recorded while members had Chat and Cowork unified turned on. Approximate (typical error <2%) in date-range mode. Null on aggregated rows where a distinct count cannot be computed.

    - `sessions: AnalyticsConnectorChatCoworkUnifiedSessionsMetrics`

      A connector's use in Cowork sessions recorded while members had
      Chat and Cowork unified turned on.

      - `distinct_session_connector_used_count: number or null`

        Same measure as `cowork_metrics.distinct_session_connector_used_count`, for activity recorded while members had Chat and Cowork unified turned on. Approximate (typical error <2%) in date-range mode. Null on aggregated rows where a distinct count cannot be computed.

  - `product: optional string or null`

    Product that produced this row's activity: one of `chat`, `claude_code`, `cowork`, `office_agent`, or `chat_cowork_unified` (Chat and Cowork unified). These are the canonical Cost & Usage product names; an `office_agent` row's per-surface breakdown is in its `office_metrics`. Present only when the request grouped by `product`.

    On `/plugins`, only `cowork`, `claude_code`, and `chat_cowork_unified` occur (the only surfaces with plugin attribution). On `/artifacts`, only `chat`, `claude_code`, `cowork`, and `chat_cowork_unified` occur (the surfaces that create artifacts). `/apps/chat/projects` does not support the product dimension (a `product` entry in `group_by[]` or `filter[]` there is rejected).

  - `rbac_group_id: optional string or null`

    Tagged RBAC group identifier (`rbac_group_...`), matching the spend-limits API spelling. Present only when the request grouped by `rbac_group_id`.

  - `rbac_group_name: optional string or null`

    Resolved RBAC group display name, alongside `rbac_group_id` when name resolution is available. Null if the group has been deleted or its name could not be resolved; `rbac_group_id` remains the stable key.

  - `user_id: optional string or null`

    Tagged user identifier (e.g. `user_...`). Present only when the request grouped by `user_id`.

- `next_page: string or null`

  Opaque cursor for the next page, or null if there are no more results.
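
Because the three call buckets partition a row's classified calls, the share covered by the read/write split can be derived from them. The `split_coverage` helper, its `n/a` output, and the sample counts in this sketch are hypothetical.

```bash
# Hypothetical helper: percentage of calls covered by the read/write split.
# Usage: split_coverage READ WRITE UNCLASSIFIED
split_coverage() {
  # Null means "cannot be stated", so propagate it instead of treating it as 0.
  case "$1 $2 $3" in *null*) echo null; return ;; esac
  awk -v r="$1" -v w="$2" -v u="$3" 'BEGIN {
    total = r + w + u
    if (total == 0) print "n/a"
    else printf "%.1f%%\n", 100 * (r + w) / total
  }'
}

split_coverage 60 15 25        # prints 75.0%
split_coverage null null null  # prints null
```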

#### Example

```bash
curl https://api.anthropic.com/v1/organizations/analytics/connectors \
    -H 'anthropic-version: 2026-10-21' \
    -H "Authorization: Bearer $ANTHROPIC_API_KEY"
```

##### Response (200)

```json
{
  "data": [
    {
      "chat_metrics": {
        "distinct_conversation_connector_used_count": 0
      },
      "claude_code_metrics": {
        "distinct_session_connector_used_count": 0
      },
      "connector_display_name": "connector_display_name",
      "connector_name": "connector_name",
      "cowork_metrics": {
        "distinct_session_connector_used_count": 0
      },
      "distinct_user_count": 0,
      "individual_auth_distinct_user_count": 0,
      "managed_auth_distinct_user_count": 0,
      "office_metrics": {
        "excel": {
          "distinct_session_connector_used_count": 0
        },
        "outlook": {
          "distinct_session_connector_used_count": 0
        },
        "powerpoint": {
          "distinct_session_connector_used_count": 0
        },
        "word": {
          "distinct_session_connector_used_count": 0
        }
      },
      "read_call_count": 0,
      "unclassified_call_count": 0,
      "write_call_count": 0,
      "chat_cowork_unified_metrics": {
        "chat": {
          "distinct_conversation_connector_used_count": 0
        },
        "sessions": {
          "distinct_session_connector_used_count": 0
        }
      },
      "product": "product",
      "rbac_group_id": "rbac_group_id",
      "rbac_group_name": "rbac_group_name",
      "user_id": "user_id"
    }
  ],
  "next_page": "next_page"
}
```
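
`individual_auth_distinct_user_count` and `managed_auth_distinct_user_count` can overlap, so adding them gives only an upper bound on users counted in either bucket. A minimal sketch of both bounds, with a hypothetical helper name and sample values:

```bash
# Hypothetical helper: print "LOW HIGH" bounds on users in either auth bucket.
# Usage: credentialed_user_bounds INDIVIDUAL MANAGED
credentialed_user_bounds() {
  # Null means the value is unavailable, not zero.
  case "$1 $2" in *null*) echo null; return ;; esac
  # Full overlap gives the larger count; no overlap gives the sum.
  if [ "$1" -gt "$2" ]; then low=$1; else low=$2; fi
  echo "$low $(( $1 + $2 ))"
}

credentialed_user_bounds 8 5  # prints 8 13
```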

## Analytics › Plugins

### Get Plugin Usage

**GET** `/v1/organizations/analytics/plugins`

Get per-plugin install and invocation usage for a given day, with pagination.

Returns plugin usage metrics for the organization across Claude Code,
Cowork, and Chat and Cowork unified (Cowork's features inside claude.ai
chat), sorted by plugin name. The `plugin_name` value `third-party` is an
aggregate bucket, not a plugin: it collects plugin activity from any
surface for which the reporting client did not provide a plugin name. An
organization's own plugins can therefore contribute both to their own named
rows and to this bucket.

The `plugin_name` value `anthropic-skills` is usually not a plugin that
members installed. It collects use of skills that the Claude desktop app
adds to some of the Cowork and Claude Code sessions it runs, such as
Anthropic's built-in skills and skills enabled on a member's account.
Skills used in chat or in cloud sessions almost never add to this row, so
its counts can fall even when skill use does not, for example when work
moves to chat or cloud sessions after Chat and Cowork unified is turned on.

Skill use recorded without any plugin does not appear in any `/plugins` row.
The `third-party` row does not collect it, because that row is for plugins
whose name was not provided. Outside those desktop sessions, such skill use
can include skills enabled on a member's account. Use `/skills` to track
skill use.
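
When reporting on installed plugins, it may help to label these two special rows before ranking. The helper and its labels in this sketch are hypothetical.

```bash
# Hypothetical helper: label a row by its plugin_name value.
# Usage: plugin_row_kind PLUGIN_NAME
plugin_row_kind() {
  case $1 in
    third-party)      echo aggregate ;;       # plugin name not provided by the client
    anthropic-skills) echo desktop-skills ;;  # usually not a member-installed plugin
    *)                echo named-plugin ;;
  esac
}

plugin_row_kind third-party  # prints aggregate
```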

Use `group_by[]` to break usage out per member, per RBAC group, or per
product surface, and `filter[]` to scope results; the parameter
descriptions list the supported dimensions. `starting_date` and
`ending_date` select date-range rollup mode, as on `/skills`. Requires an
API key with the `read:analytics` scope.
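
A minimal sketch of a rollup request split per product surface. The function name and sample date are hypothetical; `ending_date` is left out so that it falls back to its default of today.

```bash
# Hypothetical wrapper: plugin usage since START, broken out per product.
# Usage: plugin_usage_since 2026-06-01
plugin_usage_since() {
  # Omitting ending_date uses the default: today, exclusive.
  curl -sS -g -G https://api.anthropic.com/v1/organizations/analytics/plugins \
    -H 'anthropic-version: 2026-10-21' \
    -H "Authorization: Bearer $ANTHROPIC_API_KEY" \
    --data-urlencode "starting_date=$1" \
    --data-urlencode 'group_by[]=product'
}
```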

#### Query parameters

- `date: optional string`

  The UTC day to get plugin usage for, in YYYY-MM-DD format, no earlier than 2026-01-01. Data is typically available with a 1-day lag (the lag varies by query; the error for a too-recent date names the latest available day) and may be revised by a few percent over the following days.

  format: date

- `ending_date: optional string`

  UTC date in YYYY-MM-DD format. End of the date range (exclusive); only valid with `starting_date`, and at most 366 days after it. Data is typically available with a 1-day lag (the lag varies by query; the error for a too-recent date names the latest available day), so this can be at most today. Today is also the default when omitted; that default is resolved once, when the first page is served, and reused for the rest of the pagination sequence.

  format: date

- `"filter[]": optional array of string`

  Filters as `dimension:value`, e.g. `filter[]=rbac_group_id:{id}`. Repeat the parameter to combine filters: values for the same dimension are ORed, and different dimensions are ANDed. Supported dimensions on this endpoint: `plugin_name`, `product`, `rbac_group_id`, `user_id`. Value forms: `plugin_name` matches case-insensitively; `product` is `chat_cowork_unified`, `claude_code`, or `cowork` (the only surfaces with plugin attribution); `rbac_group_id` takes the tagged ID (`rbac_group_...`, as emitted in responses and by the spend-limits API) or a bare group UUID, and matches users who held the group at any point during each covered UTC day (time-of-usage attribution); `user_id` takes a tagged user ID (`user_...`), as emitted in responses. An unsupported dimension returns 400. At most 100 entries. `chat_cowork_unified` is accepted as a `product` value only where Chat and Cowork unified is available.

  maxItems: 100

- `"group_by[]": optional array of AnalyticsPluginGroupBy`

  Dimensions to break results out by (e.g. `group_by[]=user_id`). Supported on this endpoint: `product`, `rbac_group_id`, `user_id`. On this endpoint `product` takes the values `chat_cowork_unified`, `claude_code`, or `cowork` only (the surfaces with plugin attribution). Grouped rows carry the requested dimension values as additional fields and paginate like ungrouped responses via `next_page`; an unsupported dimension returns 400. `rbac_group_id` attributes a user to every group they held at any point during each covered UTC day, so grouped rows are not an exclusive partition and can sum above org-level totals. At most 100 entries.

  maxItems: 100

  - `"product"`

  - `"rbac_group_id"`

  - `"user_id"`

- `limit: optional number`

  Number of results per page (1-1000, default 100).

  minimum: 1, maximum: 1000

- `order: optional AnalyticsOrder`

  Sort direction: `asc` or `desc`. Defaults to `asc` for the endpoint's sort column and to `desc` when `order_by` names a metric (a top-N ranking). Applies to `order_by`, or to the endpoint's default sort field when `order_by` is omitted.

  - `"asc"`

  - `"desc"`

- `order_by: optional string`

  Sort field. Supported on this endpoint: `plugin_name`, `distinct_user_count`, `install_count`, `invocation_count`. An unsupported value returns 400. The default is `plugin_name`. Sending `order_by=plugin_name`, or `order` without `order_by`, returns 400 if the request also has `group_by[]` or a filter on `product`, `rbac_group_id`, or `user_id`.

- `page: optional string`

  Opaque cursor from a previous response's `next_page` field.

- `starting_date: optional string`

  UTC date in YYYY-MM-DD format. Start of a date range (inclusive). Enables rollup mode, which returns one row per entity aggregated over the whole range. Addable counters are summed across days. A distinct count is never summed where summing could double-count; depending on the field, its range value is recomputed exactly over the window, approximated (typical error under 2%), null, or (for the creation-event counts, whose per-day values cannot overlap) a per-day sum that is itself exact. Each field's own description says which applies. Use either `date` or `starting_date`, not both. Data is typically available with a 1-day lag (varies by query; the error for a too-recent date names the latest available day) and may be revised by a few percent over the following days. No earlier than 2026-01-01.

  format: date
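
The `order_by` and `limit` parameters together give a top-N ranking. A minimal sketch, where the function name `top_plugins` and the client-side check are assumptions; it sends no `group_by[]` or `filter[]`, so the 400 condition described for sorting does not arise.

```bash
# Hypothetical helper: the top N plugins for one day, ranked by a metric.
top_plugins() {
  local metric="$1" n="$2" day="$3"

  # Reject anything that is not one of the listed metric sort fields.
  case "$metric" in
    distinct_user_count|install_count|invocation_count) ;;
    *) echo "unsupported metric: $metric" >&2; return 1 ;;
  esac

  # `order` is omitted: it defaults to `desc` when `order_by` names a metric.
  curl -sS -G 'https://api.anthropic.com/v1/organizations/analytics/plugins' \
      -H 'anthropic-version: 2026-10-21' \
      -H "Authorization: Bearer $ANTHROPIC_API_KEY" \
      --data-urlencode "date=$day" \
      --data-urlencode "order_by=$metric" \
      --data-urlencode "limit=$n"
}

# Usage (illustrative date): top_plugins invocation_count 10 2026-03-01
```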

#### Headers

- `"anthropic-version": optional string`

  The version of the Claude API you want to use.

  Read more about [versioning and our version history](https://platform.claude.com/docs/en/api/versioning?sdk=http).

#### Returns

- `data: array of AnalyticsPluginActivity`

  - `claude_code_metrics: AnalyticsPluginClaudeCodeMetrics`

    Claude Code activity metrics for a single plugin on a given day.

    - `distinct_session_plugin_used_count: number or null`

      Number of distinct Claude Code sessions in which the plugin was invoked. Null on aggregated rows where a distinct count cannot be computed.

  - `cowork_metrics: AnalyticsPluginCoworkMetrics`

    Cowork activity metrics for a single plugin on a given day.

    - `distinct_session_plugin_used_count: number or null`

      Number of distinct Cowork sessions in which the plugin was invoked. Null on aggregated rows where a distinct count cannot be computed.

  - `distinct_user_count: number`

    Number of distinct users with recorded install or invocation activity for the plugin on the requested day (install-only users count), or, in date-range mode, over the requested window — recomputed as an exact distinct count over the window, never a sum of per-day values.

  - `install_count: number or null`

    Number of distinct users who installed the plugin on the requested day, or, in date-range mode, over the requested window — recomputed as an exact distinct count over the window, never a sum of per-day values.

  - `invocation_count: number`

    Number of plugin invocations on the requested day.

  - `organization_plugin_id: string or null`

    ID of the organization's own plugin that matches this row, or null if there's no match or the ID is unknown. The Plugins API uses the same ID. Usage reported for this ID may include other plugins with the same name. A future API version will move this ID to `plugin_id`.

  - `plugin_id: string or null`

    Same as `qualified_plugin_name`. A future API version will return the plugin's ID here instead.

  - `plugin_name: string`

    Name of the plugin.

  - `qualified_plugin_name: string or null`

    Plugin and marketplace name (e.g. `serena@claude-plugins-official`). Null if it isn't known.

  - `chat_cowork_unified_metrics: optional AnalyticsPluginChatCoworkUnifiedMetrics or null`

    Plugin use recorded while members had Chat and Cowork unified (Cowork's features inside claude.ai chat) turned on. A count is null in date-range mode where it cannot be computed. Omitted from the response where Chat and Cowork unified is not available.

    - `distinct_session_plugin_used_count: number or null`

      Same measure as `cowork_metrics.distinct_session_plugin_used_count`, for activity recorded while members had Chat and Cowork unified turned on. Null on aggregated rows where a distinct count cannot be computed.

  - `product: optional string or null`

    Product that produced this row's activity: one of `chat`, `claude_code`, `cowork`, `office_agent`, or `chat_cowork_unified` (Chat and Cowork unified). These are the canonical Cost & Usage product names; an `office_agent` row's per-surface breakdown is in its `office_metrics`. On `/plugins` only `cowork`, `claude_code` and `chat_cowork_unified` occur (the only surfaces with plugin attribution); on `/artifacts` only `chat`, `claude_code`, `cowork` and `chat_cowork_unified` occur (the surfaces that create artifacts); `/apps/chat/projects` does not support the product dimension (a `product` entry in `group_by[]` or `filter[]` there is rejected). Present only when the request grouped by `product`.

  - `rbac_group_id: optional string or null`

    Tagged RBAC group identifier (`rbac_group_...`), matching the spend-limits API spelling. Present only when the request grouped by `rbac_group_id`.

  - `rbac_group_name: optional string or null`

    Resolved RBAC group display name, alongside `rbac_group_id` when name resolution is available. Null if the group has been deleted or its name could not be resolved; `rbac_group_id` remains the stable key.

  - `user_id: optional string or null`

    Tagged user identifier (e.g. `user_...`). Present only when the request grouped by `user_id`.

- `next_page: string or null`

  Opaque cursor for the next page, or null if there are no more results.
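
To show why `distinct_user_count` and `install_count` are recomputed over the window rather than summed, here is a small sketch on made-up data. The activity log and both function names are illustrative assumptions, not API output.

```bash
# Made-up activity log (assumption): one "day user" pair per line.
events='2026-03-01 user_a
2026-03-01 user_a
2026-03-01 user_b
2026-03-02 user_a
2026-03-02 user_c'

# Sum of per-day distinct users, i.e. the number of distinct (day, user) pairs.
sum_of_daily_distinct() {
  awk '!seen[$1 FS $2]++ { n++ } END { print n + 0 }'
}

# Distinct users over the whole window.
window_distinct() {
  awk '!seen[$2]++ { n++ } END { print n + 0 }'
}

printf '%s\n' "$events" | sum_of_daily_distinct  # prints 4
printf '%s\n' "$events" | window_distinct        # prints 3
```

`user_a` is active on both days, so adding single-day responses counts that user twice; a range request avoids this.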

#### Example

```bash
curl https://api.anthropic.com/v1/organizations/analytics/plugins \
    -H 'anthropic-version: 2026-10-21' \
    -H "Authorization: Bearer $ANTHROPIC_API_KEY"
```

##### Response (200)

```json
{
  "data": [
    {
      "claude_code_metrics": {
        "distinct_session_plugin_used_count": 0
      },
      "cowork_metrics": {
        "distinct_session_plugin_used_count": 0
      },
      "distinct_user_count": 0,
      "install_count": 0,
      "invocation_count": 0,
      "organization_plugin_id": "organization_plugin_id",
      "plugin_id": "plugin_id",
      "plugin_name": "plugin_name",
      "qualified_plugin_name": "qualified_plugin_name",
      "chat_cowork_unified_metrics": {
        "distinct_session_plugin_used_count": 0
      },
      "product": "product",
      "rbac_group_id": "rbac_group_id",
      "rbac_group_name": "rbac_group_name",
      "user_id": "user_id"
    }
  ],
  "next_page": "next_page"
}
```
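
A minimal sketch of following `next_page` until it is null. The function name `fetch_all_plugins` is hypothetical, and it assumes the cursor contains no escaped quotes and that the original query parameters are resent with each page.

```bash
# Hypothetical helper: print every page of plugin usage for one UTC day.
fetch_all_plugins() {
  local day="$1" cursor='' body

  while :; do
    # Send `page` only after the first response has supplied a cursor.
    if [ -n "$cursor" ]; then
      set -- --data-urlencode "page=$cursor"
    else
      set --
    fi

    # -f makes curl exit non-zero on HTTP errors such as 400.
    body=$(curl -sS -f -G 'https://api.anthropic.com/v1/organizations/analytics/plugins' \
        -H 'anthropic-version: 2026-10-21' \
        -H "Authorization: Bearer $ANTHROPIC_API_KEY" \
        --data-urlencode "date=$day" \
        --data-urlencode 'limit=1000' \
        "$@") || return 1
    printf '%s\n' "$body"

    # Assumption: no escaped quotes in the cursor. A null cursor yields "".
    cursor=$(printf '%s\n' "$body" |
        sed -n 's/.*"next_page"[[:space:]]*:[[:space:]]*"\([^"]*\)".*/\1/p')
    [ -n "$cursor" ] || break
  done
}

# Usage (illustrative date): fetch_all_plugins 2026-03-01
```

Where `jq` is installed, `jq -r '.next_page // empty'` is a sturdier way to read the cursor than `sed`.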

## Analytics › Skills

### Get Skill Usage

**GET** `/v1/organizations/analytics/skills`

Get per-skill usage for a given day, with cursor-based pagination.

Returns skill usage metrics for the organization, sorted by skill name.
Use `group_by[]` to break usage out per member, per RBAC group, or per
product surface, and `filter[]` to scope results; the parameter
descriptions list the supported dimensions. Available to organizations
on a Claude Enterprise plan. Requires an API key with the
`read:analytics` scope.
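
A minimal sketch of a single-day request broken out by RBAC group; the function name `skill_usage_by_group` and the date are hypothetical.

```bash
# Hypothetical helper: one day of skill usage, split by RBAC group.
skill_usage_by_group() {
  local day="$1"

  curl -sS -g -G 'https://api.anthropic.com/v1/organizations/analytics/skills' \
      -H 'anthropic-version: 2026-10-21' \
      -H "Authorization: Bearer $ANTHROPIC_API_KEY" \
      --data-urlencode "date=$day" \
      --data-urlencode 'group_by[]=rbac_group_id'
}

# Usage (illustrative date): skill_usage_by_group 2026-03-01
```

A member who held two groups that day is attributed to both, so these rows should not be added up to obtain an organization total.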

#### Query parameters

- `date: optional string`

  UTC date in YYYY-MM-DD format. The day to get skill usage for. Data is typically available with a 1-day lag (varies by query; the error for a too-recent date names the latest available day) and may be revised by a few percent over the following days. No earlier than 2026-01-01.

  format: date

- `ending_date: optional string`

  UTC date in YYYY-MM-DD format. End of the date range (exclusive); only valid with `starting_date`. Data is typically available with a 1-day lag (varies by query; the error for a too-recent date names the latest available day), so this can be at most today. When omitted, it defaults to today, resolved once when the first page is served and reused for the rest of the pagination sequence. At most 366 days after `starting_date`.

  format: date

- `"filter[]": optional array of string`

  Filters as `dimension:value`, e.g. `filter[]=rbac_group_id:{id}`. Repeat the parameter to combine filters: values for the same dimension are ORed, and different dimensions are ANDed. Supported dimensions on this endpoint: `product`, `rbac_group_id`, `share_status`, `skill_name`, `user_id`. Value forms: `product` is one of `chat_cowork_unified`, `chat`, `claude_code`, `cowork`, or `office_agent`; `rbac_group_id` takes the tagged ID (`rbac_group_...`, as emitted in responses and by the spend-limits API) or a bare group UUID, and matches users who held the group at any point during each covered UTC day (time-of-usage attribution); `share_status` is one of `organization`, `private`, or `public`; `skill_name` matches case-insensitively; `user_id` takes a tagged user ID (`user_...`), as emitted in responses. An unsupported dimension returns 400. At most 100 entries. `chat_cowork_unified` is accepted as a `product` value only where Chat and Cowork unified is available.

  maxItems: 100

- `"group_by[]": optional array of AnalyticsSkillGroupBy`

  Dimensions to break results out by (e.g. `group_by[]=user_id`). Supported on this endpoint: `product`, `rbac_group_id`, `user_id`. Grouped rows carry the requested dimension values as additional fields and paginate like ungrouped responses via `next_page`; an unsupported dimension returns 400. `rbac_group_id` attributes a user to every group they held at any point during each covered UTC day, so grouped rows are not an exclusive partition and can sum above org-level totals. At most 100 entries.

  maxItems: 100

  - `"product"`

  - `"rbac_group_id"`

  - `"user_id"`

- `limit: optional number`

  Number of results per page (1-1000, default 100).

  minimum: 1, maximum: 1000

- `order: optional AnalyticsOrder`

  Sort direction: `asc` or `desc`. Defaults to `asc` for the endpoint's sort column and to `desc` when `order_by` names a metric (a top-N ranking). Applies to `order_by`, or to the endpoint's default sort field when `order_by` is omitted.

  - `"asc"`

  - `"desc"`

- `order_by: optional string`

  Sort field. Supported on this endpoint: `skill_name`, `attributed_list_price`, `distinct_user_count`, `estimated_overage_spend`, `invocation_count`. An unsupported value returns 400. The default is `skill_name`. Sending `order_by=skill_name`, or `order` without `order_by`, returns 400 if the request also has `group_by[]` or a filter on `product`, `rbac_group_id`, or `user_id`.

- `page: optional string`

  Opaque cursor from a previous response's `next_page` field.

- `starting_date: optional string`

  UTC date in YYYY-MM-DD format. Start of a date range (inclusive). Enables rollup mode, which returns one row per entity aggregated over the whole range. Addable counters are summed across days. A distinct count is never summed where summing could double-count; depending on the field, its range value is recomputed exactly over the window, approximated (typical error under 2%), null, or (for the creation-event counts, whose per-day values cannot overlap) a per-day sum that is itself exact. Each field's own description says which applies. Use either `date` or `starting_date`, not both. Data is typically available with a 1-day lag (varies by query; the error for a too-recent date names the latest available day) and may be revised by a few percent over the following days. No earlier than 2026-01-01.

  format: date
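
The OR/AND behavior of repeated `filter[]` entries can be sketched as a range request that accepts up to 100 filters. The function name `skill_usage_filtered` and the skill name `my-skill` are hypothetical.

```bash
# Hypothetical helper: skill usage over [start, end) with dimension:value filters.
skill_usage_filtered() {
  local start="$1" end="$2" f
  shift 2

  # Replace each remaining argument with a `--data-urlencode filter[]=...` pair.
  for f in "$@"; do
    set -- "$@" --data-urlencode "filter[]=$f"
    shift
  done

  curl -sS -g -G 'https://api.anthropic.com/v1/organizations/analytics/skills' \
      -H 'anthropic-version: 2026-10-21' \
      -H "Authorization: Bearer $ANTHROPIC_API_KEY" \
      --data-urlencode "starting_date=$start" \
      --data-urlencode "ending_date=$end" \
      "$@"
}

# Usage (illustrative dates and skill name):
#   skill_usage_filtered 2026-03-01 2026-04-01 \
#       product:claude_code product:cowork skill_name:my-skill
```

The usage line reads as (`product` is `claude_code` OR `cowork`) AND (`skill_name` is `my-skill`).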

#### Headers

- `"anthropic-version": optional string`

  The version of the Claude API you want to use.

  Read more about [versioning and our version history](https://platform.claude.com/docs/en/api/versioning?sdk=http).

#### Returns

- `data: array of AnalyticsSkillActivity`

  - `attributed_list_price: string or null`

    List-price (rate-card) value of the member requests attributed to this skill, as a decimal string in the minor unit of `currency` (cents for USD), from Claude Code, Cowork, and Office Agent request-level attribution. This is the value of requests that involved the skill, not the skill's incremental cost. Unlike `estimated_overage_spend`, it reflects usage value regardless of how the usage was funded (seat-covered usage counts), but it is undiscounted and does not tie to billed spend or the organization's spend reporting.

    claude.ai chat usage carries no request-level attribution and contributes nothing: the field is null on `chat` product rows, and on ungrouped rows it covers the Claude Code + Cowork + Office Agent share only (null when no attributable usage exists). It is also null under the same conditions as `estimated_overage_spend`: when spend reporting is not enabled for this organization, and on `office_agent` product cuts dated before 2026-06-18 (the Office Agent attribution data-start). "0" means attributable usage existed but none was attributed to this skill.

    Addable across days: date-range rollup mode returns the window's sum. On `group_by[]` and `filter[]` shapes, this field and `estimated_overage_spend` can both total below the ungrouped value for the same skill over the same date or range, because spend attributed to a member–skill pair with no counted usage on that day is excluded from those cuts.

  - `chat_metrics: AnalyticsSkillChatMetrics`

    Claude.ai activity metrics for a single skill on a given day.

    - `distinct_conversation_skill_used_count: number or null`

      Number of distinct conversations in which the skill was used. A skill counts as used only when it is explicitly activated — the model (or the user, via the skill's slash command) invokes it, reading its instructions into context as part of that activation. Skills that are merely installed or listed as available, or whose content reaches the context without an activation (preloaded, hook-injected, or read as a plain file), are not counted. Approximate (typical error <2%) in date-range mode. Null on aggregated rows where a distinct count cannot be computed.

  - `claude_code_metrics: AnalyticsSkillClaudeCodeMetrics`

    Claude Code activity metrics for a single skill on a given day.

    - `distinct_session_skill_used_count: number or null`

      Number of distinct Claude Code sessions in which the skill was used. A skill counts as used only when it is explicitly activated — the model (or the user, via the skill's slash command) invokes it, reading its instructions into context as part of that activation. Skills that are merely installed or listed as available, or whose content reaches the context without an activation (preloaded, hook-injected, or read as a plain file), are not counted. Approximate (typical error <2%) in date-range mode. Null on aggregated rows where a distinct count cannot be computed.

  - `cowork_metrics: AnalyticsSkillCoworkMetrics`

    Cowork activity metrics for a single skill on a given day.

    - `distinct_session_skill_used_count: number or null`

      Number of distinct Cowork sessions in which the skill was used. A skill counts as used only when it is explicitly activated — the model (or the user, via the skill's slash command) invokes it, reading its instructions into context as part of that activation. Skills that are merely installed or listed as available, or whose content reaches the context without an activation (preloaded, hook-injected, or read as a plain file), are not counted. Approximate (typical error <2%) in date-range mode. Null on aggregated rows where a distinct count cannot be computed.

  - `currency: string or null`

    Currency for this row's monetary fields (`estimated_overage_spend` and `attributed_list_price`), as an uppercase ISO-4217 code. Always "USD" when either amount is populated; null whenever both amounts are null.

  - `distinct_user_count: number`

    Number of distinct users who used the skill on the requested day, or, in date-range mode, over the requested window — recomputed as an exact distinct count over the window, never a sum of per-day values. A skill counts as used only when it is explicitly activated — the model (or the user, via the skill's slash command) invokes it, reading its instructions into context as part of that activation. Skills that are merely installed or listed as available, or whose content reaches the context without an activation (preloaded, hook-injected, or read as a plain file), are not counted.

  - `enable_count: number or null`

    Distinct accounts that enabled this skill on the requested day (claude.ai only — the skill analog of plugin `install_count`). The count is org-wide: null when enable reporting is not enabled for this organization, or when the request scopes to `user_id` / `rbac_group_id` / `product` via `group_by[]` or `filter[]` (an org-wide count would be misleading on per-cut rows). A distinct count, not an event count: summing across days double-counts members who enable the skill on more than one day, so it is also null in date-range rollup mode (`starting_date`/`ending_date`).

  - `estimated_overage_spend: string or null`

    Estimated overage spend attributed to this skill, as a decimal string in the minor unit of `currency` (cents for USD; "1250" is $12.50, fractional cents possible). It allocates each member's daily post-discount, pre-credit metered overage spend across the skills the member used. The cost basis is the same as the organization's spend reporting and the Cost & Usage API, so per-skill figures are directly comparable. Spend with no skill attribution, including any member-day without skill invocations, is not represented, so skill rows sum to at most those totals.

    Overage only: usage covered by included seat allowances bills nothing and allocates $0 here; see `attributed_list_price` for the funding-independent usage-value companion. Claude Code, Cowork, and Office Agent spend use request-level skill attribution; claude.ai chat spend is approximated proportionally to skill-invoking messages. This is an estimate, not a billing number, and it is the cost of the requests/messages that involved the skill, not the skill's incremental cost (the same request would still have cost something without the skill active).

    "0" means no overage spend was attributed. Null when spend reporting is not enabled for this organization, or on `office_agent` product cuts dated before 2026-06-18 (the Office Agent attribution data-start). Addable across days: date-range rollup mode (`starting_date`/`ending_date`) returns the window's sum. With `group_by[]=user_id`, each row carries the user's own attributed spend. On `group_by[]` and `filter[]` shapes, this field and `attributed_list_price` can both total below the ungrouped value for the same skill over the same date or range, because spend attributed to a member–skill pair with no counted usage on that day is excluded from those cuts.

  - `invocation_count: number or null`

    Total number of times this skill was invoked on the requested day (the skill analog of plugin `invocation_count`). Unlike `distinct_user_count`, which counts users, this counts uses. A skill counts as used only when it is explicitly activated: the model (or the user, via the skill's slash command) invokes it, reading its instructions into context as part of that activation. Skills that are merely installed or listed as available, or whose content reaches the context without an activation (preloaded, hook-injected, or read as a plain file), are not counted. Null when invocation reporting is not enabled for this organization. Sum across a date range for total uses in the window; date-range rollup mode (`starting_date`/`ending_date`) returns this sum directly.

  - `office_metrics: AnalyticsSkillOfficeMetrics`

    Office Agent activity metrics for a single skill on a given day, broken out by Office product.

    - `excel: AnalyticsSkillOfficeProductMetrics`

      Office Agent activity metrics for a single skill on a given day within one Office product.

      - `distinct_session_skill_used_count: number or null`

        Number of distinct Office Agent sessions in which the skill was used. A skill counts as used only when it is explicitly activated — the model (or the user, via the skill's slash command) invokes it, reading its instructions into context as part of that activation. Skills that are merely installed or listed as available, or whose content reaches the context without an activation (preloaded, hook-injected, or read as a plain file), are not counted. Approximate (typical error <2%) in date-range mode. Null on aggregated rows where a distinct count cannot be computed.

    - `outlook: AnalyticsSkillOfficeProductMetrics`

      Office Agent activity metrics for a single skill on a given day within one Office product.

    - `powerpoint: AnalyticsSkillOfficeProductMetrics`

      Office Agent activity metrics for a single skill on a given day within one Office product.

    - `word: AnalyticsSkillOfficeProductMetrics`

      Office Agent activity metrics for a single skill on a given day within one Office product.

  - `plugin_id: string or null`

    ID of the plugin that the skill came from, as the Plugins API returns it. Null if that isn't known, and for Anthropic's plugins.

  - `share_status: "organization" or "private" or "public" or null`

    Skill share status (claude.ai only): one of `private`, `organization`, or `public`. Null for skills used only in Claude Code or Office (no per-skill share-status concept) and when share-status reporting is not yet available for the organization. Filterable via `filter[]=share_status:{value}`.

    - `"organization"`

    - `"private"`

    - `"public"`

  - `skill_display_name: string or null`

    Human-readable display name for rows whose `skill_name` is an opaque skill ID (user/organization skill types and plugin-delivered skills, whose user-defined names usage reports generally withhold). Names resolve for organization-shared skills and for skills delivered by the organization's own plugins (its plugin marketplaces and its library); plugin skill names are shown without their 'plugin:' prefix. The literal 'unknown' bucket row gets a fixed 'Unknown skill' label.

    For a member's own skill (private or personal-plugin), it is null, except when the skill's owner used it from Claude Code or Cowork in the requested period: then it shows the name that client reported at the time. Apart from that, the names of members' own skills are not disclosed to analytics-key holders.

    Also null for Anthropic-provided plugin skills (not resolved), for an organization skill or plugin whose name can no longer be found (for example, one since deleted), when `skill_name` is already a display name, or when display-name resolution is not enabled for this organization.

  - `skill_name: string`

    Name of the skill.

  - `chat_cowork_unified_metrics: optional AnalyticsSkillChatCoworkUnifiedMetrics or null`

    Skill use recorded while members had Chat and Cowork unified (Cowork's features inside claude.ai chat) turned on, split into chat conversations and Cowork sessions. A count is null in date-range mode where it cannot be computed. Omitted from the response where Chat and Cowork unified is not available.

    - `chat: AnalyticsSkillChatCoworkUnifiedChatMetrics`

      A skill's use in chat conversations recorded while members had
      Chat and Cowork unified turned on.

      - `distinct_conversation_skill_used_count: number or null`

        Same measure as `chat_metrics.distinct_conversation_skill_used_count`, for activity recorded while members had Chat and Cowork unified turned on. Approximate (typical error <2%) in date-range mode. Null on aggregated rows where a distinct count cannot be computed.

    - `sessions: AnalyticsSkillChatCoworkUnifiedSessionsMetrics`

      A skill's use in Cowork sessions recorded while members had Chat
      and Cowork unified turned on.

      - `distinct_session_skill_used_count: number or null`

        Same measure as `cowork_metrics.distinct_session_skill_used_count`, for activity recorded while members had Chat and Cowork unified turned on. Approximate (typical error <2%) in date-range mode. Null on aggregated rows where a distinct count cannot be computed.

  - `product: optional string or null`

    Product that produced this row's activity: one of `chat`, `claude_code`, `cowork`, `office_agent`, or `chat_cowork_unified` (Chat and Cowork unified). These are the canonical Cost & Usage product names; an `office_agent` row's per-surface breakdown is in its `office_metrics`. On `/plugins` only `cowork`, `claude_code` and `chat_cowork_unified` occur (the only surfaces with plugin attribution); on `/artifacts` only `chat`, `claude_code`, `cowork` and `chat_cowork_unified` occur (the surfaces that create artifacts); `/apps/chat/projects` does not support the product dimension (a `product` entry in `group_by[]` or `filter[]` there is rejected). Present only when the request grouped by `product`.

  - `rbac_group_id: optional string or null`

    Tagged RBAC group identifier (`rbac_group_...`), matching the spend-limits API spelling. Present only when the request grouped by `rbac_group_id`.

  - `rbac_group_name: optional string or null`

    Resolved RBAC group display name, alongside `rbac_group_id` when name resolution is available. Null if the group has been deleted or its name could not be resolved; `rbac_group_id` remains the stable key.

  - `user_id: optional string or null`

    Tagged user identifier (e.g. `user_...`). Present only when the request grouped by `user_id`.

- `next_page: string or null`

  Opaque cursor for the next page, or null if there are no more results.
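
The monetary fields (`estimated_overage_spend` and `attributed_list_price`) arrive as decimal strings in minor units, and null does not mean the same thing as "0". A minimal display sketch, assuming `currency` is "USD"; the function name `format_usd` and the `n/a` label are hypothetical.

```bash
# Hypothetical helper: render a minor-unit (cents) string as US dollars.
format_usd() {
  case "$1" in
    # Null means no amount is available, which differs from "0".
    null) echo 'n/a' ;;
    # Assumption: USD, so 100 minor units per major unit; rounds to 2 places.
    *) LC_ALL=C awk -v cents="$1" 'BEGIN { printf "$%.2f\n", cents / 100 }' ;;
  esac
}

format_usd 1250     # prints $12.50
format_usd 1250.75  # prints $12.51
format_usd 0        # prints $0.00
format_usd null     # prints n/a
```

This uses floating point and rounds away fractional cents, so it suits display only; add amounts in minor units first and format the total last.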

#### Example

```bash
curl https://api.anthropic.com/v1/organizations/analytics/skills \
    -H 'anthropic-version: 2026-10-21' \
    -H "Authorization: Bearer $ANTHROPIC_API_KEY"
```

##### Response (200)

```json
{
  "data": [
    {
      "attributed_list_price": "attributed_list_price",
      "chat_metrics": {
        "distinct_conversation_skill_used_count": 0
      },
      "claude_code_metrics": {
        "distinct_session_skill_used_count": 0
      },
      "cowork_metrics": {
        "distinct_session_skill_used_count": 0
      },
      "currency": "currency",
      "distinct_user_count": 0,
      "enable_count": 0,
      "estimated_overage_spend": "estimated_overage_spend",
      "invocation_count": 0,
      "office_metrics": {
        "excel": {
          "distinct_session_skill_used_count": 0
        },
        "outlook": {
          "distinct_session_skill_used_count": 0
        },
        "powerpoint": {
          "distinct_session_skill_used_count": 0
        },
        "word": {
          "distinct_session_skill_used_count": 0
        }
      },
      "plugin_id": "plugin_id",
      "share_status": "organization",
      "skill_display_name": "skill_display_name",
      "skill_name": "skill_name",
      "chat_cowork_unified_metrics": {
        "chat": {
          "distinct_conversation_skill_used_count": 0
        },
        "sessions": {
          "distinct_session_skill_used_count": 0
        }
      },
      "product": "product",
      "rbac_group_id": "rbac_group_id",
      "rbac_group_name": "rbac_group_name",
      "user_id": "user_id"
    }
  ],
  "next_page": "next_page"
}
```
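
Because `skill_display_name` is often null, a report needs a fallback when labeling rows. A minimal sketch that prefers the display name and otherwise uses `skill_name`; the function name `skill_label` and the value `my-skill` are hypothetical.

```bash
# Hypothetical helper: skill_label SKILL_NAME SKILL_DISPLAY_NAME
skill_label() {
  local name="$1" display="$2"

  # Treat an empty string or the literal "null" as "no display name".
  if [ -n "$display" ] && [ "$display" != null ]; then
    printf '%s\n' "$display"
  else
    printf '%s\n' "$name"
  fi
}

skill_label unknown 'Unknown skill'  # prints Unknown skill
skill_label my-skill null            # prints my-skill (illustrative name)
```

With `jq`, a similar fallback over a whole response is `jq -r '.data[] | .skill_display_name // .skill_name'`.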

## Analytics › Artifacts

### Get Artifact Activity

**GET** `/v1/organizations/analytics/artifacts`

Get artifact-creation activity for a given day, broken out by MIME type.

Returns the full (`artifact_type`, `is_shared`) cube for the organization;
`next_page` is null except for grouped queries, which paginate. The cube
can be broken out per product, per member, or per RBAC group via
`group_by[]`, and scoped via `filter[]`. Requires an API key with the
`read:analytics` scope.
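
A minimal sketch of fetching the ungrouped cube; the function name `artifact_cube` and the date are hypothetical. `date` is required on this endpoint, so the sketch refuses to run without it.

```bash
# Hypothetical helper: the full (artifact_type, is_shared) cube for one UTC day.
artifact_cube() {
  if [ "$#" -ne 1 ]; then
    echo 'usage: artifact_cube YYYY-MM-DD' >&2
    return 1
  fi

  # No group_by[], so the response is a single page with next_page set to null.
  curl -sS -G 'https://api.anthropic.com/v1/organizations/analytics/artifacts' \
      -H 'anthropic-version: 2026-10-21' \
      -H "Authorization: Bearer $ANTHROPIC_API_KEY" \
      --data-urlencode "date=$1"
}

# Usage (illustrative date): artifact_cube 2026-09-01
```

With 8 artifact types and 2 sharing states, the ungrouped response should hold at most 16 rows.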

#### Query parameters

- `date: string`

  UTC date in YYYY-MM-DD format. The day to get artifact activity for. Data is typically available with a 1-day lag (varies by query; the error for a too-recent date names the latest available day) and may be revised by a few percent over the following days. No earlier than 2026-01-01.

  format: date

- `"filter[]": optional array of string`

  Filters as `dimension:value`, e.g. `filter[]=rbac_group_id:{id}`. Repeat the parameter to combine filters: values for the same dimension are ORed, and different dimensions are ANDed. Supported dimensions on this endpoint: `artifact_type`, `is_shared`, `product`, `rbac_group_id`, `user_id`. Value forms: `artifact_type` is a canonical artifact MIME type (e.g. `text/markdown`) or `other`; `is_shared` is `true` or `false`; `product` is `chat_cowork_unified`, `chat`, `claude_code`, or `cowork` (the surfaces that create artifacts); `rbac_group_id` takes the tagged ID (`rbac_group_...`, as emitted in responses and by the spend-limits API) or a bare group UUID, and matches users who held the group at any point during each covered UTC day (time-of-usage attribution); `user_id` takes a tagged user ID (`user_...`), as emitted in responses. An unsupported dimension returns 400. At most 100 entries. `chat_cowork_unified` is accepted as a `product` value only where Chat and Cowork unified is available.

  maxItems: 100

- `"group_by[]": optional array of AnalyticsArtifactGroupBy`

  Dimensions to break results out by: `product`, `user_id` and/or `rbac_group_id`. The ungrouped artifact-type cube is finite and returned in full; grouped queries multiply the cube and paginate via `next_page`. `product` takes the values `chat_cowork_unified`, `chat`, `claude_code`, or `cowork` (the surfaces that create artifacts). `rbac_group_id` attributes a user to every group they held at any point during the requested UTC day, so grouped rows are not an exclusive partition. At most 100 entries.

  maxItems: 100

  - `"product"`

  - `"rbac_group_id"`

  - `"user_id"`

- `limit: optional number`

  Maximum rows to return (1-1000, default 100). The ungrouped artifact-type cube is finite and returned in full; `limit` is the page size only when `group_by[]` multiplies the cube.

  minimum: 1, maximum: 1000

- `page: optional string`

  Opaque cursor from a previous response's `next_page` field. Only valid with `group_by[]` — the ungrouped cube is never paginated.
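
Grouping is what makes `limit` and `page` meaningful on this endpoint. A minimal sketch of fetching one page of shared-artifact activity per member; the function name `shared_artifacts_by_user` and the page size are assumptions.

```bash
# Hypothetical helper: shared_artifacts_by_user DATE [CURSOR]
shared_artifacts_by_user() {
  local day="$1" cursor="${2:-}"

  # `page` is valid here only because the request has group_by[].
  if [ -n "$cursor" ]; then
    set -- --data-urlencode "page=$cursor"
  else
    set --
  fi

  # Assumption: 500 is an arbitrary page size within the 1-1000 range.
  curl -sS -g -G 'https://api.anthropic.com/v1/organizations/analytics/artifacts' \
      -H 'anthropic-version: 2026-10-21' \
      -H "Authorization: Bearer $ANTHROPIC_API_KEY" \
      --data-urlencode "date=$day" \
      --data-urlencode 'group_by[]=user_id' \
      --data-urlencode 'filter[]=is_shared:true' \
      --data-urlencode 'limit=500' \
      "$@"
}

# Usage (illustrative date): shared_artifacts_by_user 2026-09-01
```

Pass the previous response's `next_page` value as the second argument to get the following page.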

#### Headers

- `"anthropic-version": optional string`

  The version of the Claude API you want to use.

  Read more about [versioning and our version history](https://platform.claude.com/docs/en/api/versioning?sdk=http).

#### Returns

- `data: array of AnalyticsArtifactActivity`

  - `artifact_type: string`

    Canonical artifact MIME type (e.g. `text/markdown`, `application/vnd.ant.react`, `image/svg+xml`), or `other`. Claude Code and Cowork artifacts report as `text/html`.

  - `artifacts_created_count: number`

    Number of artifacts created in this bucket on the requested day.

  - `distinct_user_count: number`

    Number of distinct users who created artifacts in this bucket on the requested day.

  - `is_shared: boolean`

    Whether the artifacts in this bucket have ever been shared (a Claude Code / Cowork artifact is shared once anyone beyond its creator may open it: named members, the whole organization, or anyone with the link).

  - `published_artifacts_created_count: number`

    Number of the artifacts counted in `artifacts_created_count` that have been published (for Claude Code / Cowork artifacts: open to anyone with the link); never exceeds `artifacts_created_count`.

  - `product: optional string or null`

    Product that produced this row's activity: one of `chat`, `claude_code`, `cowork`, `office_agent`, or `chat_cowork_unified` (Chat and Cowork unified). These are the canonical Cost & Usage product names; an `office_agent` row's per-surface breakdown is in its `office_metrics`. Present only when the request grouped by `product`.

    On `/plugins`, only `cowork`, `claude_code`, and `chat_cowork_unified` occur (the only surfaces with plugin attribution). On `/artifacts`, only `chat`, `claude_code`, `cowork`, and `chat_cowork_unified` occur (the surfaces that create artifacts). `/apps/chat/projects` does not support the product dimension (a `product` entry in `group_by[]` or `filter[]` there is rejected).

  - `rbac_group_id: optional string or null`

    Tagged RBAC group identifier (`rbac_group_...`), matching the spend-limits API spelling. Present only when the request grouped by `rbac_group_id`.

  - `rbac_group_name: optional string or null`

    Resolved RBAC group display name, returned alongside `rbac_group_id` when name resolution is available. Null if the group has been deleted or its name could not be resolved; `rbac_group_id` remains the stable key.

  - `user_id: optional string or null`

    Tagged user identifier (e.g. `user_...`). Present only when the request grouped by `user_id`.

- `next_page: string or null`

  Cursor for the next page of a grouped query; always null for the ungrouped artifact-type cube, which is returned in full.
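
One way to collect every row of a grouped query is to feed `next_page` back as `page` until no cursor remains. This sketch assumes `jq` is installed, that `next_page` is null on the last page, and that the other parameters are resent unchanged with each cursor; `artifacts_all_rows` is a hypothetical name.

```bash
# Hypothetical helper: print every row of a grouped query, one JSON object per line.
# Assumptions: jq is installed, ANTHROPIC_API_KEY is set, next_page is null on
# the last page, and the other parameters are repeated on each request.
artifacts_all_rows() {
  local day="$1" dimension="$2" page='' body
  while :; do
    # The page parameter is sent only once a cursor has been received.
    body=$(curl -sS --fail -G https://api.anthropic.com/v1/organizations/analytics/artifacts \
        -H 'anthropic-version: 2026-10-21' \
        -H "Authorization: Bearer $ANTHROPIC_API_KEY" \
        -d "date=$day" \
        -d 'limit=1000' \
        --data-urlencode "group_by[]=$dimension" \
        ${page:+--data-urlencode "page=$page"}) || return 1

    printf '%s\n' "$body" | jq -c '.data[]'

    # "// empty" prints nothing for a null cursor, which ends the loop.
    page=$(printf '%s\n' "$body" | jq -r '.next_page // empty')
    [ -n "$page" ] || break
  done
}

# Usage:
# artifacts_all_rows 2026-09-01 user_id
```

The cursor is opaque, so the loop passes it back without parsing it. Setting `limit` to its maximum of 1000 keeps the number of requests low.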

#### Example

```bash
curl -G https://api.anthropic.com/v1/organizations/analytics/artifacts \
    -H 'anthropic-version: 2026-10-21' \
    -H "Authorization: Bearer $ANTHROPIC_API_KEY" \
    -d 'date=2026-09-01'
```

##### Response (200)

```json
{
  "data": [
    {
      "artifact_type": "artifact_type",
      "artifacts_created_count": 0,
      "distinct_user_count": 0,
      "is_shared": true,
      "published_artifacts_created_count": 0,
      "product": "product",
      "rbac_group_id": "rbac_group_id",
      "rbac_group_name": "rbac_group_name",
      "user_id": "user_id"
    }
  ],
  "next_page": "next_page"
}
```