---
title: API Keys
url: https://platform.claude.com/docs/en/api/organization/api_keys
---

# API Keys

## List API Keys

**GET** `/v1/organizations/api_keys`

List the API keys in your organization, one page at a time.

### Query parameters

- `after_id: optional string`

  ID of the object to use as a cursor for pagination. When provided, returns the page of results immediately after this object.

- `before_id: optional string`

  ID of the object to use as a cursor for pagination. When provided, returns the page of results immediately before this object.

- `created_by_user_id: optional string`

  Filter by the ID of the User who created the object.

- `"key_types[]": optional array of APIKeyType`

  Filter by type of API key. Admin API keys are listed only if you ask for them by including `"legacy_admin"`.

  - `"legacy_admin"`

  - `"legacy_workspace"`

  - `"service_account"`

  - `"user"`

- `limit: optional number`

  Number of items to return per page.

  Defaults to `20`. Ranges from `1` to `1000`.

  default: 20, minimum: 1, maximum: 1000

- `"principal_ids[]": optional array of string`

  Filter by the ID of the user or service account that the API key acts as.
  An empty value matches the API keys that act as neither.

- `status: optional "active" or "archived" or "expired" or "inactive"`

  Filter by API key status.

  - `"active"`

  - `"archived"`

  - `"expired"`

  - `"inactive"`

- `workspace_id: optional string`

  Filter by Workspace ID.
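
The filters above can be combined in one request. This minimal sketch filters by `status` and by one or more key types. The `list_keys` helper is hypothetical, and it assumes that an array parameter such as `key_types[]` is sent by repeating it once per value.

```bash
# Hypothetical helper. Usage: list_keys STATUS KEY_TYPE...
list_keys() {
  local key_status="$1" key_type
  shift
  # Replace each KEY_TYPE argument with a curl option pair.
  # Assumption: array values are sent by repeating the parameter.
  # %5B%5D is the URL-encoded form of [].
  for key_type in "$@"; do
    set -- "$@" --data-urlencode "key_types%5B%5D=$key_type"
    shift
  done
  # -G sends the --data-urlencode values as a GET query string.
  curl -sS -G https://api.anthropic.com/v1/organizations/api_keys \
      -H 'anthropic-version: 2026-10-21' \
      -H "Authorization: Bearer $ANTHROPIC_API_KEY" \
      --data-urlencode "status=$key_status" \
      "$@"
}
```

For example, `list_keys active legacy_admin user` asks for the active Admin API keys and user keys.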

### Headers

- `"anthropic-version": optional string`

  The version of the Claude API you want to use.

  Read more about versioning and our version history [here](https://platform.claude.com/docs/en/api/versioning?sdk=http).

### Returns

- `data: array of APIKey`

  - `type: "api_key"`

    Object type.

    For API Keys, this is always `"api_key"`.

    default: api_key

  - `id: string`

    ID of the API key.

  - `created_at: string`

    RFC 3339 datetime string indicating when the API Key was created.

    format: date-time

  - `created_by: APIKeyCreatedBy or null`

    The ID and type of the actor that created the API key, or `null` when the
    creator is not recorded (legacy, workload-identity-federated, or
    system-created keys).

    - `type: "service_account" or "user"`

      Type of the actor that created the object.

      - `"service_account"`

      - `"user"`

    - `id: string`

      ID of the actor that created the object.

  - `expires_at: string or null`

    RFC 3339 datetime string indicating when the API Key expires, or `null` if it never expires.

    format: date-time

  - `key_type: APIKeyType`

    Type of the API key.

    - `"user"` or `"service_account"`: acts as the user or service account in `principal`.
    - `"legacy_workspace"`: has a Workspace and no `principal`.
    - `"legacy_admin"`: an Admin API key, which has no Workspace and no `principal`.

    The type never needs extra data of its own, because `principal` and `scope` already hold the details.

    - `"legacy_admin"`

    - `"legacy_workspace"`

    - `"service_account"`

    - `"user"`

  - `name: string`

    Name of the API key.

  - `partial_key_hint: string or null`

    Partially redacted hint for the API key.

  - `principal: APIKeyUserActor or APIKeyServiceAccountActor or null`

    The principal the API key acts as (a User or a Service Account), or `null` if the API key is not bound to a principal.

    - `APIKeyUserActor object`

      - `type: "user_actor"`

        Principal type. Always `"user_actor"` for a User.

        default: user_actor

      - `user_id: string`

        ID of the User the API key acts as.

    - `APIKeyServiceAccountActor object`

      - `type: "service_account_actor"`

        Principal type. Always `"service_account_actor"` for a Service Account.

        default: service_account_actor

      - `service_account_id: string`

        ID of the Service Account the API key acts as.

  - `scope: APIKeyOrganizationScope or APIKeyWorkspaceScope`

    Where the API key belongs. An API key in a Workspace has the scope `{"type": "workspace", "workspace_id": "wrkspc_..."}`, with the Workspace's real ID even when it is the organization's default Workspace. An Admin API key, or a principal-bound API key that has no Workspace, has the scope `{"type": "organization"}`.

    - `APIKeyOrganizationScope object`

      - `type: "organization"`

        Scope type. Always `"organization"`: the API key has no Workspace. Only a principal-bound API key or an Admin API key can have this scope.

        default: organization

    - `APIKeyWorkspaceScope object`

      - `type: "workspace"`

        Scope type. Always `"workspace"`: the API key belongs to one Workspace.

        default: workspace

      - `workspace_id: string`

        ID of the Workspace the API key belongs to, including when it is the organization's default Workspace.

  - `status: "active" or "archived" or "expired" or "inactive"`

    Status of the API key.

    - `"active"`

    - `"archived"`

    - `"expired"`

    - `"inactive"`

- `first_id: string or null`

  First ID in the `data` list. Can be used as the `before_id` for the previous page.

- `has_more: boolean`

  Indicates if there are more results in the requested page direction.

- `last_id: string or null`

  Last ID in the `data` list. Can be used as the `after_id` for the next page.
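
To read every page, pass `last_id` back as `after_id` until `has_more` is `false`. A minimal sketch of that loop follows; the `list_all_key_ids` helper is hypothetical, and it assumes `jq` is installed for parsing the response.

```bash
# Hypothetical helper: print the ID of every listed API key, one per line.
# Assumption: jq is available.
list_all_key_ids() {
  local cursor="" page
  while :; do
    # after_id is added only once a cursor exists; --fail stops on HTTP errors.
    page=$(curl -sS --fail -G https://api.anthropic.com/v1/organizations/api_keys \
        -H 'anthropic-version: 2026-10-21' \
        -H "Authorization: Bearer $ANTHROPIC_API_KEY" \
        --data-urlencode 'limit=1000' \
        ${cursor:+--data-urlencode "after_id=$cursor"}) || return 1
    printf '%s' "$page" | jq -r '.data[].id'
    # Stop when there are no more results in this direction.
    [ "$(printf '%s' "$page" | jq -r '.has_more')" = true ] || break
    # last_id can be null, so stop if there is no cursor to continue from.
    cursor=$(printf '%s' "$page" | jq -r '.last_id // empty')
    [ -n "$cursor" ] || break
  done
}
```

Using the maximum `limit` of `1000` keeps the number of requests low. To page backward, pass `first_id` as `before_id` instead.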

### Example

```bash
curl https://api.anthropic.com/v1/organizations/api_keys \
    -H 'anthropic-version: 2026-10-21' \
    -H "Authorization: Bearer $ANTHROPIC_API_KEY"
```

#### Response (200)

```json
{
  "data": [
    {
      "id": "apikey_01BcDeFgHjKmNpQrStUvWxYz",
      "created_at": "2024-10-30T23:58:27.427722Z",
      "created_by": {
        "id": "user_01WxYzAbCdEfGhJkMnPqRsTu",
        "type": "user"
      },
      "expires_at": "2024-10-30T23:58:27.427722Z",
      "key_type": "user",
      "name": "Developer Key",
      "partial_key_hint": "sk-ant-api03-R2D...igAA",
      "principal": {
        "type": "user_actor",
        "user_id": "user_01WxYzAbCdEfGhJkMnPqRsTu"
      },
      "scope": {
        "type": "workspace",
        "workspace_id": "wrkspc_01AbCdEfGhJkLmNpQrStUvWx"
      },
      "status": "active",
      "type": "api_key"
    }
  ],
  "first_id": "first_id",
  "has_more": true,
  "last_id": "last_id"
}
```

## Retrieve API Key (Admin API)

**GET** `/v1/organizations/api_keys/{api_key_id}`

Retrieve information about a single API key in your organization, looked up by its ID. This Admin API endpoint requires an Admin API key, is intended for programmatic key management, and never returns the key's secret value. To view or create your own API keys, go to [API keys](https://platform.claude.com/keys/api-keys) in the Claude Console.

### Path parameters

- `api_key_id: string`

  ID of the API key.

### Headers

- `"anthropic-version": optional string`

  The version of the Claude API you want to use.

  Read more about versioning and our version history [here](https://platform.claude.com/docs/en/api/versioning?sdk=http).

### Returns

- `APIKey object`

  - `type: "api_key"`

    Object type.

    For API Keys, this is always `"api_key"`.

    default: api_key

  - `id: string`

    ID of the API key.

  - `created_at: string`

    RFC 3339 datetime string indicating when the API Key was created.

    format: date-time

  - `created_by: APIKeyCreatedBy or null`

    The ID and type of the actor that created the API key, or `null` when the
    creator is not recorded (legacy, workload-identity-federated, or
    system-created keys).

    - `type: "service_account" or "user"`

      Type of the actor that created the object.

      - `"service_account"`

      - `"user"`

    - `id: string`

      ID of the actor that created the object.

  - `expires_at: string or null`

    RFC 3339 datetime string indicating when the API Key expires, or `null` if it never expires.

    format: date-time

  - `key_type: APIKeyType`

    Type of the API key.

    - `"user"` or `"service_account"`: acts as the user or service account in `principal`.
    - `"legacy_workspace"`: has a Workspace and no `principal`.
    - `"legacy_admin"`: an Admin API key, which has no Workspace and no `principal`.

    The type never needs extra data of its own, because `principal` and `scope` already hold the details.

    - `"legacy_admin"`

    - `"legacy_workspace"`

    - `"service_account"`

    - `"user"`

  - `name: string`

    Name of the API key.

  - `partial_key_hint: string or null`

    Partially redacted hint for the API key.

  - `principal: APIKeyUserActor or APIKeyServiceAccountActor or null`

    The principal the API key acts as (a User or a Service Account), or `null` if the API key is not bound to a principal.

    - `APIKeyUserActor object`

      - `type: "user_actor"`

        Principal type. Always `"user_actor"` for a User.

        default: user_actor

      - `user_id: string`

        ID of the User the API key acts as.

    - `APIKeyServiceAccountActor object`

      - `type: "service_account_actor"`

        Principal type. Always `"service_account_actor"` for a Service Account.

        default: service_account_actor

      - `service_account_id: string`

        ID of the Service Account the API key acts as.

  - `scope: APIKeyOrganizationScope or APIKeyWorkspaceScope`

    Where the API key belongs. An API key in a Workspace has the scope `{"type": "workspace", "workspace_id": "wrkspc_..."}`, with the Workspace's real ID even when it is the organization's default Workspace. An Admin API key, or a principal-bound API key that has no Workspace, has the scope `{"type": "organization"}`.

    - `APIKeyOrganizationScope object`

      - `type: "organization"`

        Scope type. Always `"organization"`: the API key has no Workspace. Only a principal-bound API key or an Admin API key can have this scope.

        default: organization

    - `APIKeyWorkspaceScope object`

      - `type: "workspace"`

        Scope type. Always `"workspace"`: the API key belongs to one Workspace.

        default: workspace

      - `workspace_id: string`

        ID of the Workspace the API key belongs to, including when it is the organization's default Workspace.

  - `status: "active" or "archived" or "expired" or "inactive"`

    Status of the API key.

    - `"active"`

    - `"archived"`

    - `"expired"`

    - `"inactive"`

### Example

```bash
curl https://api.anthropic.com/v1/organizations/api_keys/$API_KEY_ID \
    -H 'anthropic-version: 2026-10-21' \
    -H "Authorization: Bearer $ANTHROPIC_API_KEY"
```

#### Response (200)

```json
{
  "id": "apikey_01BcDeFgHjKmNpQrStUvWxYz",
  "created_at": "2024-10-30T23:58:27.427722Z",
  "created_by": {
    "id": "user_01WxYzAbCdEfGhJkMnPqRsTu",
    "type": "user"
  },
  "expires_at": "2024-10-30T23:58:27.427722Z",
  "key_type": "user",
  "name": "Developer Key",
  "partial_key_hint": "sk-ant-api03-R2D...igAA",
  "principal": {
    "type": "user_actor",
    "user_id": "user_01WxYzAbCdEfGhJkMnPqRsTu"
  },
  "scope": {
    "type": "workspace",
    "workspace_id": "wrkspc_01AbCdEfGhJkLmNpQrStUvWx"
  },
  "status": "active",
  "type": "api_key"
}
```
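
Both `principal` and `scope` can take more than one shape, so check their `type` field before reading the ID inside them. This sketch does that to summarize a key on one line. The `describe_key` helper and its output format are hypothetical, and it assumes `jq` is installed.

```bash
# Hypothetical helper: read one APIKey object on stdin and print
# "id key_type actor location status". Assumption: jq is available.
describe_key() {
  jq -r '
    # principal is null for keys that are not bound to a principal.
    (if .principal == null then "none"
     elif .principal.type == "user_actor" then .principal.user_id
     else .principal.service_account_id end) as $actor
    # Only the workspace scope carries a workspace_id.
    | (if .scope.type == "workspace" then .scope.workspace_id
       else "organization" end) as $location
    | "\(.id) \(.key_type) \($actor) \($location) \(.status)"'
}
```

Pipe the output of the `curl` command above into `describe_key` to use it.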

## Update API Key

**POST** `/v1/organizations/api_keys/{api_key_id}`

Update the name or status of an API key.

### Path parameters

- `api_key_id: string`

  ID of the API key.

### Headers

- `"anthropic-version": optional string`

  The version of the Claude API you want to use.

  Read more about versioning and our version history [here](https://platform.claude.com/docs/en/api/versioning?sdk=http).

### Body parameters

- `name: optional string or null`

  Name of the API key.

  minLength: 1, maxLength: 500

- `status: optional "active" or "archived" or "inactive" or null`

  Status of the API key.

  - `"active"`

  - `"archived"`

  - `"inactive"`
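
As a minimal sketch of using these parameters, the function below renames a key after checking the length limits on `name`. The `rename_key` helper is hypothetical. It assumes `jq` is installed.

```bash
# Hypothetical helper. Usage: rename_key API_KEY_ID NEW_NAME
rename_key() {
  local api_key_id="$1" new_name="$2" body
  # Enforce minLength 1 and maxLength 500 before sending the request.
  if [ "${#new_name}" -lt 1 ] || [ "${#new_name}" -gt 500 ]; then
    echo "name must be 1 to 500 characters" >&2
    return 1
  fi
  # Assumption: jq is available. It escapes quotes and other special characters.
  body=$(jq -cn --arg name "$new_name" '{name: $name}') || return 1
  curl -sS "https://api.anthropic.com/v1/organizations/api_keys/$api_key_id" \
      -H 'Content-Type: application/json' \
      -H 'anthropic-version: 2026-10-21' \
      -H "Authorization: Bearer $ANTHROPIC_API_KEY" \
      -d "$body"
}
```

Building the body with `jq` rather than by string concatenation keeps the JSON valid when the name contains quotes or backslashes.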

### Returns

- `APIKey object`

  - `type: "api_key"`

    Object type.

    For API Keys, this is always `"api_key"`.

    default: api_key

  - `id: string`

    ID of the API key.

  - `created_at: string`

    RFC 3339 datetime string indicating when the API Key was created.

    format: date-time

  - `created_by: APIKeyCreatedBy or null`

    The ID and type of the actor that created the API key, or `null` when the
    creator is not recorded (legacy, workload-identity-federated, or
    system-created keys).

    - `type: "service_account" or "user"`

      Type of the actor that created the object.

      - `"service_account"`

      - `"user"`

    - `id: string`

      ID of the actor that created the object.

  - `expires_at: string or null`

    RFC 3339 datetime string indicating when the API Key expires, or `null` if it never expires.

    format: date-time

  - `key_type: APIKeyType`

    Type of the API key.

    - `"user"` or `"service_account"`: acts as the user or service account in `principal`.
    - `"legacy_workspace"`: has a Workspace and no `principal`.
    - `"legacy_admin"`: an Admin API key, which has no Workspace and no `principal`.

    The type never needs extra data of its own, because `principal` and `scope` already hold the details.

    - `"legacy_admin"`

    - `"legacy_workspace"`

    - `"service_account"`

    - `"user"`

  - `name: string`

    Name of the API key.

  - `partial_key_hint: string or null`

    Partially redacted hint for the API key.

  - `principal: APIKeyUserActor or APIKeyServiceAccountActor or null`

    The principal the API key acts as (a User or a Service Account), or `null` if the API key is not bound to a principal.

    - `APIKeyUserActor object`

      - `type: "user_actor"`

        Principal type. Always `"user_actor"` for a User.

        default: user_actor

      - `user_id: string`

        ID of the User the API key acts as.

    - `APIKeyServiceAccountActor object`

      - `type: "service_account_actor"`

        Principal type. Always `"service_account_actor"` for a Service Account.

        default: service_account_actor

      - `service_account_id: string`

        ID of the Service Account the API key acts as.

  - `scope: APIKeyOrganizationScope or APIKeyWorkspaceScope`

    Where the API key belongs. An API key in a Workspace has the scope `{"type": "workspace", "workspace_id": "wrkspc_..."}`, with the Workspace's real ID even when it is the organization's default Workspace. An Admin API key, or a principal-bound API key that has no Workspace, has the scope `{"type": "organization"}`.

    - `APIKeyOrganizationScope object`

      - `type: "organization"`

        Scope type. Always `"organization"`: the API key has no Workspace. Only a principal-bound API key or an Admin API key can have this scope.

        default: organization

    - `APIKeyWorkspaceScope object`

      - `type: "workspace"`

        Scope type. Always `"workspace"`: the API key belongs to one Workspace.

        default: workspace

      - `workspace_id: string`

        ID of the Workspace the API key belongs to, including when it is the organization's default Workspace.

  - `status: "active" or "archived" or "expired" or "inactive"`

    Status of the API key.

    - `"active"`

    - `"archived"`

    - `"expired"`

    - `"inactive"`

### Errors

Any method can also return the general [HTTP errors](https://platform.claude.com/docs/en/api/errors?sdk=http).

Each code below is the value of `error.details.error_code` in the response body.

- `org_api_key_limit_exceeded` (HTTP status 400)

  The organization has reached its limit of active API keys.

- `workspace_api_key_limit_exceeded` (HTTP status 400)

  The workspace has reached its limit of active API keys.

- `api_key_requester_unconfirmed` (HTTP status 403)

  The API could not confirm that this request came from your organization, so it refused a change to an API key.

  - If you were updating an API key, the key did not change.
  - If you were archiving a service account, it is archived, but some of its API keys are not.
  - If you were removing a user, they are still a member, but they may be signed out and some of their API keys may be turned off.

  It is safe to send the same request again. If the error continues, contact Anthropic support and give them the `request_id` from this response.

- `sandbox_egress_restricted` (HTTP status 403)

  The request came from a Claude sandbox with restricted network access, which is not allowed to make this request. Send it from outside the sandbox, or from a sandbox with unrestricted network access.
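
A script can branch on `error.details.error_code` to decide what to do next. The sketch below maps each code above to a suggested action. The `next_step` helper and its action names are hypothetical, and it assumes that turning off unused keys makes room under the limits, since they count active API keys.

```bash
# Hypothetical helper: print a suggested action for an error code.
next_step() {
  case "$1" in
    org_api_key_limit_exceeded | workspace_api_key_limit_exceeded)
      # Assumption: turning off unused active keys makes room under the limit.
      echo "turn-off-unused-keys" ;;
    api_key_requester_unconfirmed)
      # The same request is safe to send again.
      echo "retry" ;;
    sandbox_egress_restricted)
      # Retrying from the same restricted sandbox does not help.
      echo "send-from-unrestricted-network" ;;
    *)
      # Anything else falls under the general HTTP errors.
      echo "see-http-errors" ;;
  esac
}
```

If the response body is saved in a hypothetical `response.json` and `jq` is installed, call it as `next_step "$(jq -r '.error.details.error_code // empty' response.json)"`.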

### Example

```bash
curl https://api.anthropic.com/v1/organizations/api_keys/$API_KEY_ID \
    -H 'Content-Type: application/json' \
    -H 'anthropic-version: 2026-10-21' \
    -H "Authorization: Bearer $ANTHROPIC_API_KEY" \
    -d '{}'
```

#### Response (200)

```json
{
  "id": "apikey_01BcDeFgHjKmNpQrStUvWxYz",
  "created_at": "2024-10-30T23:58:27.427722Z",
  "created_by": {
    "id": "user_01WxYzAbCdEfGhJkMnPqRsTu",
    "type": "user"
  },
  "expires_at": "2024-10-30T23:58:27.427722Z",
  "key_type": "user",
  "name": "Developer Key",
  "partial_key_hint": "sk-ant-api03-R2D...igAA",
  "principal": {
    "type": "user_actor",
    "user_id": "user_01WxYzAbCdEfGhJkMnPqRsTu"
  },
  "scope": {
    "type": "workspace",
    "workspace_id": "wrkspc_01AbCdEfGhJkLmNpQrStUvWx"
  },
  "status": "active",
  "type": "api_key"
}
```

## Enable API Key

**POST** `/v1/organizations/api_keys/{api_key_id}/enable`

Turn a disabled API key back on.

Its `status` becomes `active`. An archived or expired API key can't be turned back
on, and a disabled Admin API key can be turned back on only in the Console.
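
These rules can be checked before sending the request. This minimal sketch skips keys that can't be turned back on through this endpoint. The `enable_if_allowed` helper is hypothetical, and it assumes you already have the key's `status` and `key_type`, for example from retrieving the key.

```bash
# Hypothetical helper. Usage: enable_if_allowed API_KEY_ID STATUS KEY_TYPE
# Assumption: STATUS and KEY_TYPE come from a recent read of the key.
enable_if_allowed() {
  local api_key_id="$1" key_status="$2" key_type="$3"
  # Only a disabled (inactive) key can be turned back on.
  if [ "$key_status" != inactive ]; then
    echo "skipped: status is $key_status" >&2
    return 1
  fi
  # A disabled Admin API key can be turned back on only in the Console.
  if [ "$key_type" = legacy_admin ]; then
    echo "skipped: enable Admin API keys in the Console" >&2
    return 1
  fi
  curl -sS "https://api.anthropic.com/v1/organizations/api_keys/$api_key_id/enable" \
      -X POST \
      -H 'Content-Length: 0' \
      -H 'anthropic-version: 2026-10-21' \
      -H "Authorization: Bearer $ANTHROPIC_API_KEY"
}
```

The check only avoids requests that are expected to fail. The key can change after you read it, so still handle errors from the response.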

### Path parameters

- `api_key_id: string`

  ID of the API key.

### Headers

- `"anthropic-version": optional string`

  The version of the Claude API you want to use.

  Read more about versioning and our version history [here](https://platform.claude.com/docs/en/api/versioning?sdk=http).

### Returns

- `APIKey object`

  - `type: "api_key"`

    Object type.

    For API Keys, this is always `"api_key"`.

    default: api_key

  - `id: string`

    ID of the API key.

  - `created_at: string`

    RFC 3339 datetime string indicating when the API Key was created.

    format: date-time

  - `created_by: APIKeyCreatedBy or null`

    The ID and type of the actor that created the API key, or `null` when the
    creator is not recorded (legacy, workload-identity-federated, or
    system-created keys).

    - `type: "service_account" or "user"`

      Type of the actor that created the object.

      - `"service_account"`

      - `"user"`

    - `id: string`

      ID of the actor that created the object.

  - `expires_at: string or null`

    RFC 3339 datetime string indicating when the API Key expires, or `null` if it never expires.

    format: date-time

  - `key_type: APIKeyType`

    Type of the API key.

    - `"user"` or `"service_account"`: acts as the user or service account in `principal`.
    - `"legacy_workspace"`: has a Workspace and no `principal`.
    - `"legacy_admin"`: an Admin API key, which has no Workspace and no `principal`.

    The type never needs extra data of its own, because `principal` and `scope` already hold the details.

    - `"legacy_admin"`

    - `"legacy_workspace"`

    - `"service_account"`

    - `"user"`

  - `name: string`

    Name of the API key.

  - `partial_key_hint: string or null`

    Partially redacted hint for the API key.

  - `principal: APIKeyUserActor or APIKeyServiceAccountActor or null`

    The principal the API key acts as (a User or a Service Account), or `null` if the API key is not bound to a principal.

    - `APIKeyUserActor object`

      - `type: "user_actor"`

        Principal type. Always `"user_actor"` for a User.

        default: user_actor

      - `user_id: string`

        ID of the User the API key acts as.

    - `APIKeyServiceAccountActor object`

      - `type: "service_account_actor"`

        Principal type. Always `"service_account_actor"` for a Service Account.

        default: service_account_actor

      - `service_account_id: string`

        ID of the Service Account the API key acts as.

  - `scope: APIKeyOrganizationScope or APIKeyWorkspaceScope`

    Where the API key belongs. An API key in a Workspace has the scope `{"type": "workspace", "workspace_id": "wrkspc_..."}`, with the Workspace's real ID even when it is the organization's default Workspace. An Admin API key, or a principal-bound API key that has no Workspace, has the scope `{"type": "organization"}`.

    - `APIKeyOrganizationScope object`

      - `type: "organization"`

        Scope type. Always `"organization"`: the API key has no Workspace. Only a principal-bound API key or an Admin API key can have this scope.

        default: organization

    - `APIKeyWorkspaceScope object`

      - `type: "workspace"`

        Scope type. Always `"workspace"`: the API key belongs to one Workspace.

        default: workspace

      - `workspace_id: string`

        ID of the Workspace the API key belongs to, including when it is the organization's default Workspace.

  - `status: "active" or "archived" or "expired" or "inactive"`

    Status of the API key.

    - `"active"`

    - `"archived"`

    - `"expired"`

    - `"inactive"`

### Errors

Any method can also return the general [HTTP errors](https://platform.claude.com/docs/en/api/errors?sdk=http).

Each code below is the value of `error.details.error_code` in the response body.

- `org_api_key_limit_exceeded` (HTTP status 400)

  The organization has reached its limit of active API keys.

- `workspace_api_key_limit_exceeded` (HTTP status 400)

  The workspace has reached its limit of active API keys.

- `api_key_requester_unconfirmed` (HTTP status 403)

  The API could not confirm that this request came from your organization, so it refused a change to an API key.

  - If you were updating an API key, the key did not change.
  - If you were archiving a service account, it is archived, but some of its API keys are not.
  - If you were removing a user, they are still a member, but they may be signed out and some of their API keys may be turned off.

  It is safe to send the same request again. If the error continues, contact Anthropic support and give them the `request_id` from this response.

- `sandbox_egress_restricted` (HTTP status 403)

  The request came from a Claude sandbox with restricted network access, which is not allowed to make this request. Send it from outside the sandbox, or from a sandbox with unrestricted network access.

### Example

```bash
curl https://api.anthropic.com/v1/organizations/api_keys/$API_KEY_ID/enable \
    -X POST \
    -H 'Content-Length: 0' \
    -H 'anthropic-version: 2026-10-21' \
    -H "Authorization: Bearer $ANTHROPIC_API_KEY"
```

#### Response (200)

```json
{
  "id": "apikey_01BcDeFgHjKmNpQrStUvWxYz",
  "created_at": "2024-10-30T23:58:27.427722Z",
  "created_by": {
    "id": "user_01WxYzAbCdEfGhJkMnPqRsTu",
    "type": "user"
  },
  "expires_at": "2024-10-30T23:58:27.427722Z",
  "key_type": "user",
  "name": "Developer Key",
  "partial_key_hint": "sk-ant-api03-R2D...igAA",
  "principal": {
    "type": "user_actor",
    "user_id": "user_01WxYzAbCdEfGhJkMnPqRsTu"
  },
  "scope": {
    "type": "workspace",
    "workspace_id": "wrkspc_01AbCdEfGhJkLmNpQrStUvWx"
  },
  "status": "active",
  "type": "api_key"
}
```

## Disable API Key

**POST** `/v1/organizations/api_keys/{api_key_id}/disable`

Turn an API key off until it's enabled again.

Its `status` becomes `inactive`, and requests that use it are refused.

### Path parameters

- `api_key_id: string`

  ID of the API key.

### Headers

- `"anthropic-version": optional string`

  The version of the Claude API you want to use.

  Read more about versioning and our version history [here](https://platform.claude.com/docs/en/api/versioning?sdk=http).

### Returns

- `APIKey object`

  - `type: "api_key"`

    Object type.

    For API Keys, this is always `"api_key"`.

    default: api_key

  - `id: string`

    ID of the API key.

  - `created_at: string`

    RFC 3339 datetime string indicating when the API Key was created.

    format: date-time

  - `created_by: APIKeyCreatedBy or null`

    The ID and type of the actor that created the API key, or `null` when the
    creator is not recorded (legacy, workload-identity-federated, or
    system-created keys).

    - `type: "service_account" or "user"`

      Type of the actor that created the object.

      - `"service_account"`

      - `"user"`

    - `id: string`

      ID of the actor that created the object.

  - `expires_at: string or null`

    RFC 3339 datetime string indicating when the API Key expires, or `null` if it never expires.

    format: date-time

  - `key_type: APIKeyType`

    Type of the API key.

    - `"user"` or `"service_account"`: acts as the user or service account in `principal`.
    - `"legacy_workspace"`: has a Workspace and no `principal`.
    - `"legacy_admin"`: an Admin API key, which has no Workspace and no `principal`.

    The type never needs extra data of its own, because `principal` and `scope` already hold the details.

    - `"legacy_admin"`

    - `"legacy_workspace"`

    - `"service_account"`

    - `"user"`

  - `name: string`

    Name of the API key.

  - `partial_key_hint: string or null`

    Partially redacted hint for the API key.

  - `principal: APIKeyUserActor or APIKeyServiceAccountActor or null`

    The principal the API key acts as (a User or a Service Account), or `null` if the API key is not bound to a principal.

    - `APIKeyUserActor object`

      - `type: "user_actor"`

        Principal type. Always `"user_actor"` for a User.

        default: user_actor

      - `user_id: string`

        ID of the User the API key acts as.

    - `APIKeyServiceAccountActor object`

      - `type: "service_account_actor"`

        Principal type. Always `"service_account_actor"` for a Service Account.

        default: service_account_actor

      - `service_account_id: string`

        ID of the Service Account the API key acts as.

  - `scope: APIKeyOrganizationScope or APIKeyWorkspaceScope`

    Where the API key belongs. An API key in a Workspace has the scope `{"type": "workspace", "workspace_id": "wrkspc_..."}`, with the Workspace's real ID even when it is the organization's default Workspace. An Admin API key, or a principal-bound API key that has no Workspace, has the scope `{"type": "organization"}`.

    - `APIKeyOrganizationScope object`

      - `type: "organization"`

        Scope type. Always `"organization"`: the API key has no Workspace. Only a principal-bound API key or an Admin API key can have this scope.

        default: organization

    - `APIKeyWorkspaceScope object`

      - `type: "workspace"`

        Scope type. Always `"workspace"`: the API key belongs to one Workspace.

        default: workspace

      - `workspace_id: string`

        ID of the Workspace the API key belongs to, including when it is the organization's default Workspace.

  - `status: "active" or "archived" or "expired" or "inactive"`

    Status of the API key.

    - `"active"`

    - `"archived"`

    - `"expired"`

    - `"inactive"`

### Errors

Any method can also return the general [HTTP errors](https://platform.claude.com/docs/en/api/errors?sdk=http).

Each code below is the value of `error.details.error_code` in the response body.

- `api_key_requester_unconfirmed` (HTTP status 403)

  The API could not confirm that this request came from your organization, so it refused a change to an API key.

  - If you were updating an API key, the key did not change.
  - If you were archiving a service account, it is archived, but some of its API keys are not.
  - If you were removing a user, they are still a member, but they may be signed out and some of their API keys may be turned off.

  It is safe to send the same request again. If the error continues, contact Anthropic support and give them the `request_id` from this response.

- `sandbox_egress_restricted` (HTTP status 403)

  The request came from a Claude sandbox with restricted network access, which is not allowed to make this request. Send it from outside the sandbox, or from a sandbox with unrestricted network access.
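
Because `api_key_requester_unconfirmed` is safe to retry, a script can resend the request a few times before giving up. A minimal sketch follows. The `disable_key` helper, the three attempts, and the delays are hypothetical. It assumes `jq` is installed and that `request_id` is a top-level field of the error body.

```bash
# Hypothetical helper: disable a key, retrying on api_key_requester_unconfirmed.
# Succeeds only if the returned status is "inactive". Assumption: jq is available.
disable_key() {
  local api_key_id="$1" attempt body code
  for attempt in 1 2 3; do
    body=$(curl -sS "https://api.anthropic.com/v1/organizations/api_keys/$api_key_id/disable" \
        -X POST \
        -H 'Content-Length: 0' \
        -H 'anthropic-version: 2026-10-21' \
        -H "Authorization: Bearer $ANTHROPIC_API_KEY") || return 1
    code=$(printf '%s' "$body" | jq -r '.error.details.error_code // empty')
    if [ "$code" != api_key_requester_unconfirmed ]; then
      # Success or a different error: print the body and stop retrying.
      printf '%s\n' "$body"
      [ "$(printf '%s' "$body" | jq -r '.status')" = inactive ] && return 0
      return 1
    fi
    # Wait a little longer after each attempt, except the last one.
    [ "$attempt" -eq 3 ] || sleep "$attempt"
  done
  # Assumption: request_id is a top-level field of the error body.
  echo "still refused, request_id: $(printf '%s' "$body" | jq -r '.request_id')" >&2
  return 1
}
```

The printed `request_id` is the value to give Anthropic support if the error continues.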

### Example

```bash
curl https://api.anthropic.com/v1/organizations/api_keys/$API_KEY_ID/disable \
    -X POST \
    -H 'Content-Length: 0' \
    -H 'anthropic-version: 2026-10-21' \
    -H "Authorization: Bearer $ANTHROPIC_API_KEY"
```

#### Response (200)

```json
{
  "id": "apikey_01BcDeFgHjKmNpQrStUvWxYz",
  "created_at": "2024-10-30T23:58:27.427722Z",
  "created_by": {
    "id": "user_01WxYzAbCdEfGhJkMnPqRsTu",
    "type": "user"
  },
  "expires_at": "2024-10-30T23:58:27.427722Z",
  "key_type": "user",
  "name": "Developer Key",
  "partial_key_hint": "sk-ant-api03-R2D...igAA",
  "principal": {
    "type": "user_actor",
    "user_id": "user_01WxYzAbCdEfGhJkMnPqRsTu"
  },
  "scope": {
    "type": "workspace",
    "workspace_id": "wrkspc_01AbCdEfGhJkLmNpQrStUvWx"
  },
  "status": "active",
  "type": "api_key"
}
```

## Revoke API Key

**POST** `/v1/organizations/api_keys/{api_key_id}/revoke`

Turn an API key off for good. This can't be undone.

Its `status` becomes `archived`, and requests that use it are refused. If the revoke
request returns a 5xx error, the API key might still work, so send the request again.
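
The retry on a 5xx error can be sketched as a short loop over the HTTP status code. The `revoke_key` helper, the five attempts, and the delays are hypothetical, and treating a failed connection like a 5xx error is an assumption.

```bash
# Hypothetical helper: revoke a key, retrying while the outcome is uncertain.
revoke_key() {
  local api_key_id="$1" attempt http_status
  for attempt in 1 2 3 4 5; do
    # -w prints only the status code; curl reports 000 if no response arrived.
    http_status=$(curl -sS -o /dev/null -w '%{http_code}' \
        "https://api.anthropic.com/v1/organizations/api_keys/$api_key_id/revoke" \
        -X POST \
        -H 'Content-Length: 0' \
        -H 'anthropic-version: 2026-10-21' \
        -H "Authorization: Bearer $ANTHROPIC_API_KEY") || true
    case "$http_status" in
      200) return 0 ;;
      # Assumption: a failed connection (000) is retried like a 5xx error.
      5?? | 000) [ "$attempt" -eq 5 ] || sleep "$attempt" ;;
      *) echo "revoke failed with HTTP $http_status" >&2; return 1 ;;
    esac
  done
  echo "revoke not confirmed: the API key might still work" >&2
  return 1
}
```

Treat a nonzero exit status as a sign that the key might still work.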

### Path parameters

- `api_key_id: string`

  ID of the API key.

### Headers

- `"anthropic-version": optional string`

  The version of the Claude API you want to use.

  Read more about versioning and our version history [here](https://platform.claude.com/docs/en/api/versioning?sdk=http).

### Returns

- `APIKey object`

  - `type: "api_key"`

    Object type.

    For API Keys, this is always `"api_key"`.

    default: api_key

  - `id: string`

    ID of the API key.

  - `created_at: string`

    RFC 3339 datetime string indicating when the API Key was created.

    format: date-time

  - `created_by: APIKeyCreatedBy or null`

    The ID and type of the actor that created the API key, or `null` when the
    creator is not recorded (legacy, workload-identity-federated, or
    system-created keys).

    - `type: "service_account" or "user"`

      Type of the actor that created the object.

      - `"service_account"`

      - `"user"`

    - `id: string`

      ID of the actor that created the object.

  - `expires_at: string or null`

    RFC 3339 datetime string indicating when the API Key expires, or `null` if it never expires.

    format: date-time

  - `key_type: APIKeyType`

    Type of the API key.

    - `"user"` or `"service_account"`: acts as the user or service account in `principal`.
    - `"legacy_workspace"`: has a Workspace and no `principal`.
    - `"legacy_admin"`: an Admin API key, which has no Workspace and no `principal`.

    The type never needs extra data of its own, because `principal` and `scope` already hold the details.

    - `"legacy_admin"`

    - `"legacy_workspace"`

    - `"service_account"`

    - `"user"`

  - `name: string`

    Name of the API key.

  - `partial_key_hint: string or null`

    Partially redacted hint for the API key.

  - `principal: APIKeyUserActor or APIKeyServiceAccountActor or null`

    The principal the API key acts as (a User or a Service Account), or `null` if the API key is not bound to a principal.

    - `APIKeyUserActor object`

      - `type: "user_actor"`

        Principal type. Always `"user_actor"` for a User.

        default: user_actor

      - `user_id: string`

        ID of the User the API key acts as.

    - `APIKeyServiceAccountActor object`

      - `type: "service_account_actor"`

        Principal type. Always `"service_account_actor"` for a Service Account.

        default: service_account_actor

      - `service_account_id: string`

        ID of the Service Account the API key acts as.

  - `scope: APIKeyOrganizationScope or APIKeyWorkspaceScope`

    Where the API key belongs. An API key in a Workspace has the scope `{"type": "workspace", "workspace_id": "wrkspc_..."}`, with the Workspace's real ID even when it is the organization's default Workspace. An Admin API key, or a principal-bound API key that has no Workspace, has the scope `{"type": "organization"}`.

    - `APIKeyOrganizationScope object`

      - `type: "organization"`

        Scope type. Always `"organization"`: the API key has no Workspace. Only a principal-bound API key or an Admin API key can have this scope.

        default: organization

    - `APIKeyWorkspaceScope object`

      - `type: "workspace"`

        Scope type. Always `"workspace"`: the API key belongs to one Workspace.

        default: workspace

      - `workspace_id: string`

        ID of the Workspace the API key belongs to, including when it is the organization's default Workspace.

  - `status: "active" or "archived" or "expired" or "inactive"`

    Status of the API key.

    - `"active"`

    - `"archived"`

    - `"expired"`

    - `"inactive"`

### Errors

Any method can also return the general [HTTP errors](https://platform.claude.com/docs/en/api/errors?sdk=http).

Each code below is the value of `error.details.error_code` in the response body.

- `api_key_requester_unconfirmed` (HTTP status 403)

  The API could not confirm that this request came from your organization, so it refused a change to an API key.

  - If you were updating an API key, the key did not change.
  - If you were archiving a service account, it is archived, but some of its API keys are not.
  - If you were removing a user, they are still a member, but they may be signed out and some of their API keys may be turned off.

  It is safe to send the same request again. If the error continues, contact Anthropic support and give them the `request_id` from this response.

- `sandbox_egress_restricted` (HTTP status 403)

  The request came from a Claude sandbox with restricted network access, and such a sandbox is not allowed to make this request. Send it from outside the sandbox, or from a sandbox with unrestricted network access.
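
These two errors call for different handling: `api_key_requester_unconfirmed` is safe to retry, while `sandbox_egress_restricted` needs the request to come from somewhere else. One minimal way to act on that difference is sketched here. The function name `revoke_api_key`, the three-attempt limit, and the delay are assumptions, and the error code is found with a plain substring match rather than a JSON parser.

```bash
# Hypothetical helper: revoke a key, retrying only on api_key_requester_unconfirmed.
revoke_api_key() {
  key_id=$1
  attempt=1
  while :; do
    # -w appends the HTTP status code on its own line after the body.
    response=$(curl -sS -X POST -w '\n%{http_code}' \
      "https://api.anthropic.com/v1/organizations/api_keys/$key_id/revoke" \
      -H 'Content-Length: 0' \
      -H 'anthropic-version: 2026-10-21' \
      -H "Authorization: Bearer $ANTHROPIC_API_KEY") || return 1
    http_status=$(printf '%s\n' "$response" | tail -n 1)
    body=$(printf '%s\n' "$response" | sed '$d')

    if [ "$http_status" = 200 ]; then
      printf '%s\n' "$body"
      return 0
    fi

    case "$http_status:$body" in
      403:*api_key_requester_unconfirmed*)
        # Assumption: three attempts, waiting 1s and then 2s between them.
        if [ "$attempt" -lt 3 ]; then
          sleep "$attempt"
          attempt=$((attempt + 1))
          continue
        fi
        ;;
    esac

    # Any other error, or the last failed attempt: print the body and give up.
    printf '%s\n' "$body" >&2
    return 1
  done
}
```

On failure the function prints the full response body to standard error, so the `request_id` is available if you need to contact support.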

### Example

```bash
curl "https://api.anthropic.com/v1/organizations/api_keys/$API_KEY_ID/revoke" \
    -X POST \
    -H 'Content-Length: 0' \
    -H 'anthropic-version: 2026-10-21' \
    -H "Authorization: Bearer $ANTHROPIC_API_KEY"
```

#### Response (200)

```json
{
  "id": "apikey_01BcDeFgHjKmNpQrStUvWxYz",
  "created_at": "2024-10-30T23:58:27.427722Z",
  "created_by": {
    "id": "user_01WxYzAbCdEfGhJkMnPqRsTu",
    "type": "user"
  },
  "expires_at": "2024-10-30T23:58:27.427722Z",
  "key_type": "user",
  "name": "Developer Key",
  "partial_key_hint": "sk-ant-api03-R2D...igAA",
  "principal": {
    "type": "user_actor",
    "user_id": "user_01WxYzAbCdEfGhJkMnPqRsTu"
  },
  "scope": {
    "type": "workspace",
    "workspace_id": "wrkspc_01AbCdEfGhJkLmNpQrStUvWx"
  },
  "status": "active",
  "type": "api_key"
}
```

## Domain types

### API Key

- `APIKey object`

  - `type: "api_key"`

    Object type.

    For API Keys, this is always `"api_key"`.

    default: api_key

  - `id: string`

    ID of the API key.

  - `created_at: string`

    RFC 3339 datetime string indicating when the API Key was created.

    format: date-time

  - `created_by: APIKeyCreatedBy or null`

    The ID and type of the actor that created the API key, or `null` when the
    creator is not recorded (legacy, workload-identity-federated, or
    system-created keys).

    - `type: "service_account" or "user"`

      Type of the actor that created the object.

      - `"service_account"`

      - `"user"`

    - `id: string`

      ID of the actor that created the object.

  - `expires_at: string or null`

    RFC 3339 datetime string indicating when the API Key expires, or `null` if it never expires.

    format: date-time

  - `key_type: APIKeyType`

    Type of the API key.

    - `"user"` or `"service_account"`: acts as the user or service account in `principal`.
    - `"legacy_workspace"`: has a Workspace and no `principal`.
    - `"legacy_admin"`: an Admin API key, which has no Workspace and no `principal`.

    No type will ever need more data, because `principal` and `scope` hold it.

    - `"legacy_admin"`

    - `"legacy_workspace"`

    - `"service_account"`

    - `"user"`

  - `name: string`

    Name of the API key.

  - `partial_key_hint: string or null`

    Partially redacted hint for the API key.

  - `principal: APIKeyUserActor or APIKeyServiceAccountActor or null`

    The principal the API key acts as (a User or a Service Account), or `null` if the API key is not bound to a principal.

    - `APIKeyUserActor object`

      - `type: "user_actor"`

        Principal type. Always `"user_actor"` for a User.

        default: user_actor

      - `user_id: string`

        ID of the User the API key acts as.

    - `APIKeyServiceAccountActor object`

      - `type: "service_account_actor"`

        Principal type. Always `"service_account_actor"` for a Service Account.

        default: service_account_actor

      - `service_account_id: string`

        ID of the Service Account the API key acts as.

  - `scope: APIKeyOrganizationScope or APIKeyWorkspaceScope`

    Where the API key belongs.

    - `{"type": "workspace", "workspace_id": "wrkspc_..."}`: the API key's Workspace, with the Workspace's real ID even when it is the organization's default Workspace.
    - `{"type": "organization"}`: the organization, for an Admin API key or a principal-bound API key that has no Workspace.

    - `APIKeyOrganizationScope object`

      - `type: "organization"`

        Scope type. Always `"organization"`: the API key has no Workspace. Only a principal-bound API key or an Admin API key can have this scope.

        default: organization

    - `APIKeyWorkspaceScope object`

      - `type: "workspace"`

        Scope type. Always `"workspace"`: the API key belongs to one Workspace.

        default: workspace

      - `workspace_id: string`

        ID of the Workspace the API key belongs to, including when it is the organization's default Workspace.

  - `status: "active" or "archived" or "expired" or "inactive"`

    Status of the API key.

    - `"active"`

    - `"archived"`

    - `"expired"`

    - `"inactive"`
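
Because `expires_at` can be `null`, a check for keys that expire soon has to treat that case separately. The sketch below compares `expires_at` with a cutoff to the second. The helper name `expires_by` is hypothetical, and it assumes both timestamps are in UTC with a `Z` suffix, like the sample response; RFC 3339 values with other offsets would need a real date parser.

```bash
# Hypothetical helper: succeeds when expires_at ($1) is at or before the cutoff ($2).
# Assumption: both values are UTC timestamps such as 2024-10-30T23:58:27.427722Z.
expires_by() {
  # A null expires_at means the key never expires.
  if [ "$1" = null ]; then
    return 1
  fi
  # Keep YYYY-MM-DDTHH:MM:SS and drop the separators to get a comparable integer.
  expires=$(printf '%s\n' "$1" | cut -c1-19 | tr -cd '0-9')
  cutoff=$(printf '%s\n' "$2" | cut -c1-19 | tr -cd '0-9')
  [ "$expires" -le "$cutoff" ]
}

if expires_by 2024-10-30T23:58:27.427722Z 2024-12-31T00:00:00Z; then
  echo 'expires by the cutoff'
fi
```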

### API Key Created By

- `APIKeyCreatedBy object`

  - `type: "service_account" or "user"`

    Type of the actor that created the object.

    - `"service_account"`

    - `"user"`

  - `id: string`

    ID of the actor that created the object.

### API Key Organization Scope

- `APIKeyOrganizationScope object`

  - `type: "organization"`

    Scope type. Always `"organization"`: the API key has no Workspace. Only a principal-bound API key or an Admin API key can have this scope.

    default: organization

### API Key Service Account Actor

- `APIKeyServiceAccountActor object`

  - `type: "service_account_actor"`

    Principal type. Always `"service_account_actor"` for a Service Account.

    default: service_account_actor

  - `service_account_id: string`

    ID of the Service Account the API key acts as.

### API Key Type

- `APIKeyType = "legacy_admin" or "legacy_workspace" or "service_account" or "user"`

  Type of an API key.

  - `"legacy_admin"`

  - `"legacy_workspace"`

  - `"service_account"`

  - `"user"`
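
Each type implies a combination of `principal` and `scope`, as described under `key_type` and `scope` in `APIKey`. The following sketch spells those combinations out. The helper name `matches_key_type` is hypothetical, and it assumes you have already extracted `key_type`, `principal.type` (or `null`), and `scope.type` from the response.

```bash
# Hypothetical helper: succeeds when the three fields form a documented combination.
# Arguments: key_type, principal.type (the literal "null" if absent), scope.type.
matches_key_type() {
  case "$1:$2:$3" in
    # Principal-bound keys can belong to a Workspace or to the organization.
    user:user_actor:workspace | user:user_actor:organization) return 0 ;;
    service_account:service_account_actor:workspace) return 0 ;;
    service_account:service_account_actor:organization) return 0 ;;
    # Legacy keys have no principal; the type determines the scope.
    legacy_workspace:null:workspace) return 0 ;;
    legacy_admin:null:organization) return 0 ;;
    *) return 1 ;;
  esac
}
```

For example, `matches_key_type user user_actor workspace` succeeds, while `matches_key_type legacy_workspace null organization` fails because only principal-bound and Admin API keys can have organization scope.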

### API Key User Actor

- `APIKeyUserActor object`

  - `type: "user_actor"`

    Principal type. Always `"user_actor"` for a User.

    default: user_actor

  - `user_id: string`

    ID of the User the API key acts as.
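
A principal's `user_id` or `service_account_id` is the kind of ID that the `principal_ids[]` filter of List API Keys accepts. A minimal sketch that finds the keys acting as one principal, assuming a hypothetical function name `list_keys_for_principal` and the same headers as the List API Keys example:

```bash
# Hypothetical helper: list the API keys that act as the given user or service account.
list_keys_for_principal() {
  # -G sends the --data-urlencode values as query parameters.
  # --globoff stops curl from treating [] as a URL glob pattern.
  curl -sS -G --globoff 'https://api.anthropic.com/v1/organizations/api_keys' \
    --data-urlencode "principal_ids[]=$1" \
    -H 'anthropic-version: 2026-10-21' \
    -H "Authorization: Bearer $ANTHROPIC_API_KEY"
}
```

For example, `list_keys_for_principal user_01WxYzAbCdEfGhJkMnPqRsTu` requests the first page of keys for that User, and an empty argument matches the API keys that act as neither a user nor a service account.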

### API Key Workspace Scope

- `APIKeyWorkspaceScope object`

  - `type: "workspace"`

    Scope type. Always `"workspace"`: the API key belongs to one Workspace.

    default: workspace

  - `workspace_id: string`

    ID of the Workspace the API key belongs to, including when it is the organization's default Workspace.

### Org API Key Limit Exceeded Error Details

- `OrgAPIKeyLimitExceededErrorDetails object`

  - `error_code: "org_api_key_limit_exceeded"`

### Workspace API Key Limit Exceeded Error Details

- `WorkspaceAPIKeyLimitExceededErrorDetails object`

  - `error_code: "workspace_api_key_limit_exceeded"`

## Errors

### org_api_key_limit_exceeded

HTTP status 400

- `error_code: "org_api_key_limit_exceeded"`

  The organization has reached its limit of active API keys.

  - `details: OrgAPIKeyLimitExceededErrorDetails`

    - `error_code: "org_api_key_limit_exceeded"`

### workspace_api_key_limit_exceeded

HTTP status 400

- `error_code: "workspace_api_key_limit_exceeded"`

  The Workspace has reached its limit of active API keys.

  - `details: WorkspaceAPIKeyLimitExceededErrorDetails`

    - `error_code: "workspace_api_key_limit_exceeded"`
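
Both limits count active API keys, so a reasonable first step after either error is to list the active keys in the affected scope and look for ones you no longer need. The sketch below does that with the `status`, `workspace_id`, and `limit` parameters of List API Keys. The function name `list_keys_for_limit_error` is hypothetical, and it assumes you pass the error code and, for the Workspace error, the Workspace ID.

```bash
# Hypothetical helper: list active keys in the scope that hit its limit.
# Arguments: error_code, and the Workspace ID for the Workspace limit.
list_keys_for_limit_error() {
  case $1 in
    org_api_key_limit_exceeded)
      query='status=active'
      ;;
    workspace_api_key_limit_exceeded)
      query="status=active&workspace_id=$2"
      ;;
    *)
      echo "not an API key limit error: $1" >&2
      return 1
      ;;
  esac
  # Fetches a single page at the maximum page size of 1000.
  curl -sS "https://api.anthropic.com/v1/organizations/api_keys?$query&limit=1000" \
    -H 'anthropic-version: 2026-10-21' \
    -H "Authorization: Bearer $ANTHROPIC_API_KEY"
}
```

The request does not set `key_types[]`, so Admin API keys are left out of the results. Use `after_id` to fetch further pages.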