---
title: Approve Spend Limit Increase Request
url: https://platform.claude.com/docs/en/api/organization/spend_limits/increase_requests/approve
---

# Approve Spend Limit Increase Request

**POST** `/v1/organizations/spend_limit_increase_requests/{spend_limit_increase_request_id}/approve`

Approve a pending spend limit increase request.

Approving sets the requester's per-user spend limit to `amount` and
moves the request to `approved`. If omitted, `period` defaults to the
period the member was blocked on. Anthropic emails the requester unless
`suppress_notification` is set.

## Path parameters

- `spend_limit_increase_request_id: string`

  ID of the spend limit increase request.

## Headers

- `"anthropic-version": optional string`

  The version of the Claude API you want to use.

  Read more about [versioning and our version history](https://platform.claude.com/docs/en/api/versioning?sdk=http).

## Body parameters

- `amount: string`

  New per-user spend limit as a non-negative integer decimal string in minor currency units (cents for USD): `"50000"` is $500.00.

- `period: optional SpendLimitPeriod or null`

  Period the new limit applies to. Defaults to the period the member was blocked on.

  - `"daily"`

  - `"monthly"`

  - `"weekly"`

- `suppress_notification: optional boolean`

  When set, Anthropic does not email the requester.
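
The three body parameters can be assembled as in this minimal sketch. `build_approve_body` is a hypothetical helper, not part of any SDK or CLI. It assumes that leaving a field out of the JSON triggers its default and that sending `true` counts as setting `suppress_notification`.

```bash
# Hypothetical helper: print a JSON body for the approve call.
# Usage: build_approve_body AMOUNT [PERIOD] [SUPPRESS]
build_approve_body() {
  local amount="$1" period="${2:-}" suppress="${3:-}" body

  # amount is a non-negative integer sent as a string, so allow digits only.
  case $amount in
    '' | *[!0-9]*) echo "amount must contain only digits" >&2; return 1 ;;
  esac
  body="{\"amount\":\"$amount\""

  # Assumption: omitting period falls back to the period the member was blocked on.
  case $period in
    '') ;;
    daily | weekly | monthly) body="$body,\"period\":\"$period\"" ;;
    *) echo "period must be daily, weekly, or monthly" >&2; return 1 ;;
  esac

  # Assumption: sending true is what suppresses the email to the requester.
  if [ "$suppress" = true ]; then
    body="$body,\"suppress_notification\":true"
  fi

  printf '%s}\n' "$body"
}

build_approve_body 50000              # {"amount":"50000"}
build_approve_body 50000 weekly true  # {"amount":"50000","period":"weekly","suppress_notification":true}
```

Note that `amount` is quoted in the output because the field is a string, while `suppress_notification` is a bare JSON boolean.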

## Returns

- `type: "spend_limit_increase_request"`

  default: spend_limit_increase_request

- `id: string`

- `actor: SpendLimitIncreaseRequestActor`

  Who submitted the increase request.

  - `SpendLimitUserActor object`

    A user within the organization. `name` and `email_address` are
    null when the underlying account is unavailable or has been deleted;
    `deleted` is true only for deleted accounts.

    - `type: "user_actor"`

      Actor type. Always `user_actor`.

      default: user_actor

    - `deleted: boolean`

      True only when the underlying account has been deleted.

      default: false

    - `email_address: string or null`

      The user's email address. Null when the account is unavailable or has been deleted.

    - `name: string or null`

      The user's current display name. Null when the account is unavailable, has been deleted, or has no name set.

    - `user_id: string`

      Tagged ID of the user.

  - `SpendLimitScopedAPIKeyActor object`

    A scoped Admin API key acting on behalf of the organization.

    - `type: "scoped_api_key_actor"`

      default: scoped_api_key_actor

    - `scoped_api_key_id: string`

- `created_at: string`

  format: date-time

- `period: SpendLimitPeriod`

  - `"daily"`

  - `"monthly"`

  - `"weekly"`

- `resolution: SpendLimitIncreaseRequestResolution or null`

  How the request was resolved, or `null` while it is pending.

  - `SpendLimitIncreaseRequestDecisionResolution object`

    The request was resolved in some way other than automatic approval: an
    approve or deny call to this API, an admin's action in claude.ai, or an
    action by Anthropic.

    - `type: "decision"`

      Always `decision` for this variant.

      default: decision

  - `SpendLimitIncreaseRequestAutoApprovalResolution object`

    The request was approved automatically under the organization's
    auto-approval setting. The member's per-user limit for the request's
    `period` was raised by a fixed amount for the rest of that period. While
    the raise is in place, that limit's `auto_raise` field says when it
    expires.

    - `type: "auto_approval"`

      Always `auto_approval` for this variant.

      default: auto_approval

    - `amount: string`

      The per-user limit the approval set, as a non-negative integer decimal string in the minor unit of `currency`.

    - `currency: string`

      ISO 4217 code of the currency of `amount` and `increase_amount`.

    - `increase_amount: string`

      The amount the approval added to the limit that blocked the member, as a non-negative integer decimal string in the minor unit of `currency`.

- `resolved_at: string or null`

  format: date-time

- `resolved_by: SpendLimitIncreaseRequestResolvedBy or null`

  Who approved or denied the increase request.

  - `SpendLimitUserActor object`

    A user within the organization. `name` and `email_address` are
    null when the underlying account is unavailable or has been deleted;
    `deleted` is true only for deleted accounts.

  - `SpendLimitScopedAPIKeyActor object`

    A scoped Admin API key acting on behalf of the organization.

- `spend_limit: SpendLimit or null`

  A configured spend limit: a cap on metered spend for one scope and period.

  - `type: "spend_limit"`

    Object type. Always `spend_limit`.

    default: spend_limit

  - `id: string`

    Unique tagged ID of the spend limit (`spl_...`).

  - `amount: string or null`

    Limit amount as a non-negative integer decimal string in the minor unit of `currency` (cents for USD): `"50000"` is $500.00. `null` means no numeric cap is configured at this scope; see the effective-limit report (`GET /spend_limits/effective`) for whether a limit applies.

  - `auto_raise: SpendLimitAutoRaise or null`

    Read-only. The automatic raise on this limit, or `null` if it has none. Only a Claude Enterprise member's per-user limit can have one. The raise is set when the member's spend limit increase request is approved automatically, and Anthropic reverts the limit some time after the raise's `expires_at`.

    Setting the limit to a different amount before the revert, through this API or in claude.ai, ends the raise permanently: this field becomes `null` and the limit is not reverted, even if a later write sets the raised amount again. Setting the same amount leaves the raise in place, and the limit still reverts. An automatic approval in a later period can start a new raise on the same limit.

    - `expires_at: string`

      RFC 3339 datetime at which the raise expires: the start of the limit's next period. The limit keeps the raised amount until Anthropic reverts it some time later, so this timestamp can be in the past.

      format: date-time

    - `reverts_to: SpendLimitAutoRaiseRevertsTo`

      What the revert does: restore the member's earlier per-user amount, or remove this limit so an inherited one applies again.

      - `SpendLimitAutoRaiseRevertsToAmount object`

        The member had a per-user limit before the raise. The revert restores
        this amount.

        - `type: "amount"`

          Always `amount` for this variant.

          default: amount

        - `amount: string`

          The per-user limit the member had before the raise, as a non-negative integer decimal string in the minor unit of the limit's `currency`.

      - `SpendLimitAutoRaiseRevertsToInherited object`

        The member had no per-user limit for this period before the raise. The
        revert removes this limit, and any inherited limit applies again.

        - `type: "inherited"`

          Always `inherited` for this variant.

          default: inherited

    - `spend_limit_increase_request_id: string`

      Tagged ID (`slir_...`) of the spend limit increase request whose automatic approval set this limit.

  - `created_at: string`

    RFC 3339 datetime at which the spend limit was created.

    format: date-time

  - `currency: string`

    ISO 4217 code of the organization's billing currency; the unit for `amount`.

  - `is_enabled: boolean`

    Read-only. For an `organization` limit, `false` when extra usage is switched off for the organization; `amount` is kept and applies again when extra usage is switched back on. Always `true` for other limits.

  - `period: SpendLimitPeriod`

    Length of the window the limit resets over. `amount` caps spend within each period.

  - `scope: SpendLimitUserScope or SpendLimitSeatTierScope or SpendLimitRBACGroupScope or 4 more`

    What the limit applies to. A tagged union on `type`; each variant carries the identifier for its scope.

    - `SpendLimitUserScope object`

      Scope selecting a single member of the organization.

      - `type: "user"`

        Scope type. Always `user` for this scope.

        default: user

      - `user_id: string`

        Tagged ID of the member the spend limit applies to.

    - `SpendLimitSeatTierScope object`

      - `type: "seat_tier"`

        default: seat_tier

      - `seat_tier: string`

    - `SpendLimitRBACGroupScope object`

      - `type: "rbac_group"`

        default: rbac_group

      - `rbac_group_id: string`

    - `SpendLimitOrganizationServiceScope object`

      - `type: "organization_service"`

        default: organization_service

      - `service: string`

    - `SpendLimitOrganizationScope object`

      - `type: "organization"`

        default: organization

    - `SpendLimitWorkspaceScope object`

      Scope selecting one workspace of a Claude Console organization.

      - `type: "workspace"`

        Scope type. Always `workspace` for this scope.

        default: workspace

      - `workspace_id: string`

        Tagged ID of the workspace the spend limit applies to.

    - `SpendLimitUsageTierScope object`

      Scope of the monthly spend cap Anthropic sets for a Claude Console
      organization from its usage tier, or a higher cap Anthropic granted the
      organization. Read-only; its `created_at` and `updated_at` are the
      organization's creation time, so `amount` can change while `updated_at` stays
      the same.

      - `type: "usage_tier"`

        Scope type. Always `usage_tier` for this scope.

        default: usage_tier

  - `updated_at: string`

    RFC 3339 datetime at which the spend limit was last modified.

    format: date-time

- `spend_summary: SpendSummary or null`

  Per-member effective-limit report row (`GET /spend_limits/effective`).

  - `actor: SpendLimitUserActor or SpendLimitScopedAPIKeyActor`

    - `SpendLimitUserActor object`

      A user within the organization. `name` and `email_address` are
      null when the underlying account is unavailable or has been deleted;
      `deleted` is true only for deleted accounts.

    - `SpendLimitScopedAPIKeyActor object`

      A scoped Admin API key acting on behalf of the organization.

  - `amount: string or null`

    Effective limit amount as a non-negative integer decimal string in the minor unit of `currency` (cents for USD). `null` means no limit applies for this row's `period`. Each period resolves independently, so another period may still cap this member.

  - `auto_raise: SpendLimitAutoRaise or null`

    The `auto_raise` of the limit that `spend_limit_id` identifies: `null` unless `source` is the member's own per-user limit (type `user`) and that limit has an automatic raise.

  - `currency: string`

    ISO 4217 code of the organization's billing currency; the unit for `amount` and `period_to_date_spend`.

  - `period: SpendLimitPeriod`

    Period this row's effective limit and spend are reported for.

  - `period_to_date_spend: string`

    The member's spend so far in the current period, as a non-negative decimal string in the minor unit of `currency` (cents for USD). May carry fractional minor units up to three decimal places (e.g. `"12050.5"`) because metered usage is not rounded to whole cents. Reads as `"0"` when the spend reading is temporarily unavailable.

  - `scope: SpendLimitUserScope or SpendLimitSeatTierScope or SpendLimitRBACGroupScope or 4 more`

    - `SpendLimitUserScope object`

      Scope selecting a single member of the organization.

    - `SpendLimitSeatTierScope object`

    - `SpendLimitRBACGroupScope object`

    - `SpendLimitOrganizationServiceScope object`

    - `SpendLimitOrganizationScope object`

    - `SpendLimitWorkspaceScope object`

      Scope selecting one workspace of a Claude Console organization.

    - `SpendLimitUsageTierScope object`

      Scope of the monthly spend cap Anthropic sets for a Claude Console
      organization from its usage tier, or a higher cap Anthropic granted the
      organization. Read-only; its `created_at` and `updated_at` are the
      organization's creation time, so `amount` can change while `updated_at` stays
      the same.

  - `source: SpendLimitUserScope or SpendLimitSeatTierScope or SpendLimitRBACGroupScope or 4 more`

    - `SpendLimitUserScope object`

      Scope selecting a single member of the organization.

    - `SpendLimitSeatTierScope object`

    - `SpendLimitRBACGroupScope object`

    - `SpendLimitOrganizationServiceScope object`

    - `SpendLimitOrganizationScope object`

    - `SpendLimitWorkspaceScope object`

      Scope selecting one workspace of a Claude Console organization.

    - `SpendLimitUsageTierScope object`

      Scope of the monthly spend cap Anthropic sets for a Claude Console
      organization from its usage tier, or a higher cap Anthropic granted the
      organization. Read-only; its `created_at` and `updated_at` are the
      organization's creation time, so `amount` can change while `updated_at` stays
      the same.

  - `spend_limit_id: string`

- `status: SpendLimitIncreaseRequestStatus`

  - `"approved"`

  - `"denied"`

  - `"pending"`

## Errors

Any method can also return the general [HTTP errors](https://platform.claude.com/docs/en/api/errors?sdk=http).

Each code below is the value of `error.details.error_code` in the response body.

- `sandbox_egress_restricted` (HTTP status 403)

  The request came from a Claude sandbox with restricted network access, and such sandboxes are not allowed to make this request. Send it from outside the sandbox, or from a sandbox with unrestricted network access.
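
One way to tell this error apart from a general HTTP error is to check both the status and `error.details.error_code`. `explain_error` is a hypothetical helper, and the sample body is an abbreviated assumption that includes only the nested `error_code` path. The `sed` match is a rough stand-in for a real JSON parser.

```bash
# Hypothetical helper: print guidance for a failed response.
# Usage: explain_error HTTP_STATUS RESPONSE_BODY
explain_error() {
  local http_status="$1" body="$2" code

  # Rough extraction: assumes "error_code" appears only under error.details.
  code=$(printf '%s\n' "$body" |
    sed -n 's/.*"error_code"[[:space:]]*:[[:space:]]*"\([^"]*\)".*/\1/p' |
    head -n 1)

  if [ "$http_status" = 403 ] && [ "$code" = sandbox_egress_restricted ]; then
    echo "resend from outside the sandbox or from an unrestricted one"
  else
    echo "general HTTP error $http_status"
  fi
}

# Assumed, abbreviated response body for illustration.
sample='{"error":{"details":{"error_code":"sandbox_egress_restricted"}}}'
explain_error 403 "$sample"
```

Retrying from the same restricted sandbox is unlikely to help, which is why this case gets its own branch.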

## Example

```bash
# Approve the request with a monthly limit of 50000 minor units ($500.00 in USD).
curl "https://api.anthropic.com/v1/organizations/spend_limit_increase_requests/$SPEND_LIMIT_INCREASE_REQUEST_ID/approve" \
    -H 'Content-Type: application/json' \
    -H 'anthropic-version: 2026-10-21' \
    -H "Authorization: Bearer $ANTHROPIC_API_KEY" \
    -d '{
          "amount": "50000",
          "period": "monthly"
        }'
```
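
The `"50000"` in this request is in minor units. A minimal sketch of the conversion, assuming a currency with two decimal places such as USD, is shown here. `usd_to_cents` is a hypothetical helper.

```bash
# Hypothetical helper: convert a dollar amount to a cents string.
# Assumption: the billing currency has two decimal places (e.g. USD).
usd_to_cents() {
  local value="$1" whole frac

  # Split on the decimal point; a whole-dollar value has zero cents.
  case $value in
    *.*) whole=${value%%.*}; frac=${value#*.} ;;
    *) whole=$value; frac=00 ;;
  esac

  case $whole in
    '' | *[!0-9]*) echo "invalid amount: $value" >&2; return 1 ;;
  esac

  # Pad one decimal digit to two; reject anything finer than a cent.
  case $frac in
    [0-9]) frac=${frac}0 ;;
    [0-9][0-9]) ;;
    *) echo "invalid amount: $value" >&2; return 1 ;;
  esac

  # Join the digits and strip leading zeros, keeping at least one digit.
  printf '%s%s\n' "$whole" "$frac" | sed 's/^0*\([0-9]\)/\1/'
}

usd_to_cents 500.00  # 50000
usd_to_cents 12.5    # 1250
```

Working on the digits as text avoids floating-point rounding in the value sent as `amount`.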

### Response (200)

```json
{
  "id": "id",
  "actor": {
    "deleted": true,
    "email_address": "email_address",
    "name": "name",
    "type": "user_actor",
    "user_id": "user_01WxYzAbCdEfGhJkMnPqRsTu"
  },
  "created_at": "2019-12-27T18:11:19.117Z",
  "period": "daily",
  "resolution": {
    "type": "decision"
  },
  "resolved_at": "2019-12-27T18:11:19.117Z",
  "resolved_by": {
    "deleted": true,
    "email_address": "email_address",
    "name": "name",
    "type": "user_actor",
    "user_id": "user_01WxYzAbCdEfGhJkMnPqRsTu"
  },
  "spend_limit": {
    "id": "id",
    "amount": "50000",
    "auto_raise": {
      "expires_at": "2019-12-27T18:11:19.117Z",
      "reverts_to": {
        "amount": "50000",
        "type": "amount"
      },
      "spend_limit_increase_request_id": "spend_limit_increase_request_id"
    },
    "created_at": "2019-12-27T18:11:19.117Z",
    "currency": "USD",
    "is_enabled": true,
    "period": "daily",
    "scope": {
      "type": "user",
      "user_id": "user_01WxYzAbCdEfGhJkMnPqRsTu"
    },
    "type": "spend_limit",
    "updated_at": "2019-12-27T18:11:19.117Z"
  },
  "spend_summary": {
    "actor": {
      "deleted": true,
      "email_address": "email_address",
      "name": "name",
      "type": "user_actor",
      "user_id": "user_01WxYzAbCdEfGhJkMnPqRsTu"
    },
    "amount": "50000",
    "auto_raise": {
      "expires_at": "2019-12-27T18:11:19.117Z",
      "reverts_to": {
        "amount": "50000",
        "type": "amount"
      },
      "spend_limit_increase_request_id": "spend_limit_increase_request_id"
    },
    "currency": "USD",
    "period": "daily",
    "period_to_date_spend": "12050.5",
    "scope": {
      "type": "user",
      "user_id": "user_01WxYzAbCdEfGhJkMnPqRsTu"
    },
    "source": {
      "type": "user",
      "user_id": "user_01WxYzAbCdEfGhJkMnPqRsTu"
    },
    "spend_limit_id": "spend_limit_id"
  },
  "status": "approved",
  "type": "spend_limit_increase_request"
}
```
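
The `spend_summary` in this response is enough to estimate how much of the limit is left. Because `period_to_date_spend` can carry up to three decimal places, this sketch does the subtraction in thousandths of a minor unit. `remaining_minor_units` is a hypothetical helper; it assumes the values were already extracted from the JSON, have no leading zeros, and that a JSON `null` is passed as the literal word `null`.

```bash
# Hypothetical helper: print the limit minus period-to-date spend, in minor units.
# Usage: remaining_minor_units AMOUNT PERIOD_TO_DATE_SPEND
remaining_minor_units() {
  local limit="$1" spend="$2" whole frac left

  # Assumption: a JSON null amount arrives as "null" (no limit for this period).
  if [ "$limit" = null ]; then
    echo "no limit"
    return 0
  fi

  # Split the spend into whole and fractional parts.
  case $spend in
    *.*) whole=${spend%%.*}; frac=${spend#*.} ;;
    *) whole=$spend; frac= ;;
  esac

  # Right-pad the fraction to exactly three digits.
  frac=$(printf '%s000' "$frac" | cut -c1-3)

  # Prefixing 1 and subtracting 1000 stops values like 080 parsing as octal.
  left=$((limit * 1000 - whole * 1000 - (1$frac - 1000)))

  # Clamp at zero when spend is above the limit.
  if [ "$left" -lt 0 ]; then left=0; fi

  printf '%d.%03d\n' $((left / 1000)) $((left % 1000))
}

remaining_minor_units 50000 12050.5  # 37949.500
```

Treat the result as an estimate: a spend of `"0"` can also mean the reading is temporarily unavailable, and a limit for another period may still cap the member.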