---
title: Apps
url: https://platform.claude.com/docs/en/api/organization/analytics/apps
---

# Apps

## Apps › Chat › Projects

### Get Chat Project Usage

**GET** `/v1/organizations/analytics/apps/chat/projects`

Get per-project activity for a single UTC day or a date range, with cursor-based pagination.

Returns activity metrics for each project in the organization, sorted by
project ID. Use `group_by[]` to break projects out per member or per RBAC
group, and `filter[]` to scope results; the parameter descriptions list the
supported dimensions. Available to organizations on a Claude Enterprise
plan. Requires an API key with the `read:analytics` scope.
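
A minimal sketch of a single-day request that combines both options, breaking projects out per member and scoping results to one RBAC group. The function name `fetch_project_activity` is hypothetical, and the host and headers are copied from this page's example request.

```bash
# fetch_project_activity is a hypothetical helper, not part of the API.
fetch_project_activity() {
  day=$1       # UTC date, YYYY-MM-DD
  group_id=$2  # tagged RBAC group id (rbac_group_...)

  # -G sends the --data-urlencode pairs as the query string of a GET request.
  curl -sS -G https://api.anthropic.com/v1/organizations/analytics/apps/chat/projects \
    -H 'anthropic-version: 2026-10-21' \
    -H "Authorization: Bearer $ANTHROPIC_API_KEY" \
    --data-urlencode "date=$day" \
    --data-urlencode 'group_by[]=user_id' \
    --data-urlencode "filter[]=rbac_group_id:$group_id"
}
```

Call it as `fetch_project_activity 2026-03-02 rbac_group_example`, where both arguments are placeholders. Quoting the bracketed parameter names keeps the shell from treating `[]` as a glob pattern.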

#### Query parameters

- `date: optional string`

  UTC date in YYYY-MM-DD format. The day to get project activity for. Data is typically available with a 1-day lag (varies by query; the error for a too-recent date names the latest available day) and may be revised by a few percent over the following days. No earlier than 2026-01-01.

  format: date

- `ending_date: optional string`

  UTC date in YYYY-MM-DD format. End of the date range (exclusive); only valid with `starting_date`. Data is typically available with a 1-day lag (varies by query; the error for a too-recent date names the latest available day), so this exclusive bound can be at most today. Defaults to today when omitted; the default is resolved once, when the first page is served, and reused for the rest of the pagination sequence. At most 366 days after `starting_date`.

  format: date

- `"filter[]": optional array of string`

  Filters as `dimension:value`, e.g. `filter[]=rbac_group_id:{id}`. Repeat the parameter to combine filters: values within one dimension are combined with OR, and different dimensions are combined with AND. Supported dimensions on this endpoint: `project_id`, `rbac_group_id`, `user_id`. `project_id` takes a tagged project id (`claude_proj_...`). `rbac_group_id` takes the tagged id (`rbac_group_...`, as emitted in responses and by the spend-limits API) or a bare group UUID, and matches users who held the group at any point during each covered UTC day (time-of-usage attribution). `user_id` takes a tagged user id (`user_...`), as emitted in responses. An unsupported dimension returns 400. At most 100 entries.

  maxItems: 100

- `"group_by[]": optional array of AnalyticsProjectGroupBy`

  Dimensions to break results out by (e.g. `group_by[]=user_id`). Supported on this endpoint: `rbac_group_id`, `user_id`. Grouped rows carry the requested dimension values as additional fields and paginate like ungrouped responses via `next_page`; an unsupported dimension returns 400. `rbac_group_id` attributes a user to every group they held at any point during each covered UTC day, so grouped rows are not an exclusive partition and can sum above org-level totals. At most 100 entries.

  maxItems: 100

  - `"rbac_group_id"`

  - `"user_id"`

- `limit: optional number`

  Number of results per page (1-1000, default 100).

  minimum: 1, maximum: 1000

- `order: optional AnalyticsOrder`

  Sort direction: `asc` or `desc`. Defaults to `asc` for the endpoint's sort column and to `desc` when `order_by` names a metric (a top-N ranking). Applies to `order_by`, or to the endpoint's default sort field when `order_by` is omitted.

  - `"asc"`

  - `"desc"`

- `order_by: optional string`

  Sort field. Supported on this endpoint: `project_id`, which is also the default. An unsupported value returns 400. Sending `order_by`, or sending `order` without `order_by`, returns 400 if the request also has `group_by[]` or a filter on `rbac_group_id` or `user_id`.

- `page: optional string`

  Opaque cursor from a previous response's `next_page` field.

- `starting_date: optional string`

  UTC date in YYYY-MM-DD format. Start of a date range (inclusive). Enables rollup (date-range) mode, which returns one row per entity aggregated over the whole range. Addable counters are summed across days. A distinct count is never summed where summing could double-count; its range value is instead recomputed exactly over the window, approximated with typical error under 2%, or null. The exception is the creation-event counts: their per-day values cannot overlap, so their range value is a per-day sum that is itself exact. Each field's own description says which case applies. Use either `date` or `starting_date`, not both. Data is typically available with a 1-day lag (varies by query; the error for a too-recent date names the latest available day) and may be revised by a few percent over the following days. No earlier than 2026-01-01.

  format: date
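
Several of the parameters above constrain each other, so a client can check the combinations locally before sending a request. The sketch below covers only the three combination rules stated in the descriptions; it does not validate date formats, the 366-day limit, or entry counts. The function name `check_params` and its messages are hypothetical, not server behavior.

```bash
# check_params is a hypothetical helper. It takes name=value pairs and
# returns 1 with a message on stderr for the first rule it finds violated.
check_params() {
  has_date=0 has_start=0 has_end=0 has_sort=0 has_breakdown=0

  for param in "$@"; do
    case $param in
      date=*) has_date=1 ;;
      starting_date=*) has_start=1 ;;
      ending_date=*) has_end=1 ;;
      # Either order_by or a bare order counts as an explicit sort.
      order_by=* | order=*) has_sort=1 ;;
      # Quotes make the brackets literal in these patterns.
      'group_by[]='* | 'filter[]=rbac_group_id:'* | 'filter[]=user_id:'*)
        has_breakdown=1 ;;
    esac
  done

  if [ "$has_date" = 1 ] && [ "$has_start" = 1 ]; then
    echo 'use either date or starting_date, not both' >&2
    return 1
  fi
  if [ "$has_end" = 1 ] && [ "$has_start" = 0 ]; then
    echo 'ending_date is only valid with starting_date' >&2
    return 1
  fi
  if [ "$has_sort" = 1 ] && [ "$has_breakdown" = 1 ]; then
    echo 'order/order_by conflicts with group_by[] or a group/user filter' >&2
    return 1
  fi
}

# ending_date is exclusive, so this range covers March 1 through March 31.
check_params 'starting_date=2026-03-01' 'ending_date=2026-04-01' && echo ok  # prints "ok"
```

A filter on `project_id` is left out of the conflict check because the `order_by` description names only `rbac_group_id` and `user_id` filters.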

#### Headers

- `"anthropic-version": optional string`

  The version of the Claude API you want to use.

  Read more in the [versioning and version history](https://platform.claude.com/docs/en/api/versioning?sdk=http) documentation.

#### Returns

- `data: array of AnalyticsProjectActivity`

  - `created_at: string or null`

    Project creation timestamp in RFC 3339 format. Null if the project was deleted before attribution was recorded.

    format: date-time

  - `created_by: AnalyticsUser or null`

    User who created the project. Null if the project was deleted before attribution was recorded, or if the creator's account no longer exists.

    - `type: "user"`

      Object type. Always `user`.

      default: user

    - `id: string`

      Tagged user identifier (e.g. `user_...`).

    - `email_address: string`

      Email address of the user.

  - `distinct_conversation_count: number or null`

    Number of distinct conversations in the project. Null on aggregated rows where a distinct count cannot be computed.

  - `distinct_user_count: number`

    Number of distinct users who used the project on the requested day or, in date-range mode, over the requested window. The date-range value is recomputed as an exact distinct count over the window, never a sum of per-day values.

  - `message_count: number`

    Number of messages sent in the project on the requested day or, in date-range mode, summed across the days in the window.

  - `project_id: string`

    Tagged project identifier (e.g. `claude_proj_...`).

  - `project_name: string`

    Name of the project.

  - `rbac_group_id: optional string or null`

    Tagged RBAC group identifier (`rbac_group_...`), matching the spend-limits API spelling. Present only when the request grouped by `rbac_group_id`.

  - `rbac_group_name: optional string or null`

    Resolved RBAC group display name, alongside `rbac_group_id` when name resolution is available. Null if the group has been deleted or its name could not be resolved; `rbac_group_id` remains the stable key.

  - `user_id: optional string or null`

    Tagged user identifier (e.g. `user_...`). Present only when the request grouped by `user_id`.

- `next_page: string or null`

  Opaque cursor for the next page, or null if there are no more results.
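
To illustrate why `distinct_user_count` values should not be added together, the sketch below counts users in a small, made-up activity log for one project. The helpers `activity` and `count_distinct`, and every row in the log, are hypothetical; this is not how the server computes its values, only the arithmetic behind the double-counting.

```bash
# Hypothetical log for one project: day, user, and a group held that day.
# user_a holds two groups on 2026-03-02, so that day lists the user twice.
activity() {
  cat <<'EOF'
2026-03-01 user_a rbac_group_x
2026-03-01 user_b rbac_group_x
2026-03-02 user_a rbac_group_x
2026-03-02 user_a rbac_group_y
2026-03-02 user_b rbac_group_x
EOF
}

# Hypothetical helper: count unique values of the given space-separated fields.
count_distinct() {
  cut -d' ' -f"$1" | sort -u | wc -l | tr -d ' '
}

# Exact distinct users over the whole window.
activity | count_distinct 2    # prints 2

# Unique (day, user) pairs equal the sum of per-day distinct counts.
activity | count_distinct 1,2  # prints 4

# Unique (user, group) pairs equal the sum of per-group distinct counts.
activity | count_distinct 2,3  # prints 3
```

Only two users are active, yet the per-day counts sum to 4 and the per-group counts sum to 3. For a multi-day total, request the range with `starting_date` instead of adding single-day responses.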

#### Example

```bash
# ANTHROPIC_API_KEY must hold an API key with the read:analytics scope.
curl https://api.anthropic.com/v1/organizations/analytics/apps/chat/projects \
    -H 'anthropic-version: 2026-10-21' \
    -H "Authorization: Bearer $ANTHROPIC_API_KEY"
```
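
The same request can be extended to rollup mode with repeated filters. This is a sketch under the documented filter rules; the function name `fetch_project_rollup` and the three tagged ids are hypothetical placeholders.

```bash
# fetch_project_rollup is a hypothetical helper, not part of the API.
fetch_project_rollup() {
  start=$1  # first UTC day, inclusive
  end=$2    # UTC day after the last one covered, exclusive

  # The ids below are placeholders. The two project_id filters combine with
  # OR, and the rbac_group_id filter combines with them using AND.
  curl -sS -G https://api.anthropic.com/v1/organizations/analytics/apps/chat/projects \
    -H 'anthropic-version: 2026-10-21' \
    -H "Authorization: Bearer $ANTHROPIC_API_KEY" \
    --data-urlencode "starting_date=$start" \
    --data-urlencode "ending_date=$end" \
    --data-urlencode 'filter[]=project_id:claude_proj_example_a' \
    --data-urlencode 'filter[]=project_id:claude_proj_example_b' \
    --data-urlencode 'filter[]=rbac_group_id:rbac_group_example'
}
```

For example, `fetch_project_rollup 2026-03-01 2026-03-08` covers the seven days from March 1 through March 7.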

##### Response (200)

```json
{
  "data": [
    {
      "created_at": "2019-12-27T18:11:19.117Z",
      "created_by": {
        "id": "id",
        "email_address": "email_address",
        "type": "user"
      },
      "distinct_conversation_count": 0,
      "distinct_user_count": 0,
      "message_count": 0,
      "project_id": "project_id",
      "project_name": "project_name",
      "rbac_group_id": "rbac_group_id",
      "rbac_group_name": "rbac_group_name",
      "user_id": "user_id"
    }
  ],
  "next_page": "next_page"
}
```
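
To read every page, pass each response's `next_page` value back as `page` until it is null. A minimal sketch, assuming the other query parameters are repeated unchanged on each request and that cursors contain no double quotes; the function name `fetch_all_pages` is hypothetical.

```bash
# fetch_all_pages is a hypothetical helper that prints each page's JSON body.
fetch_all_pages() {
  day=$1
  cursor=''

  while :; do
    # Assumption: the original parameters are resent alongside the cursor.
    set -- --data-urlencode "date=$day" --data-urlencode 'limit=1000'
    if [ -n "$cursor" ]; then
      set -- "$@" --data-urlencode "page=$cursor"
    fi

    # -f makes curl exit non-zero on HTTP errors such as a 400.
    body=$(curl -fsS -G https://api.anthropic.com/v1/organizations/analytics/apps/chat/projects \
      -H 'anthropic-version: 2026-10-21' \
      -H "Authorization: Bearer $ANTHROPIC_API_KEY" \
      "$@") || return 1
    printf '%s\n' "$body"

    # Assumption: the cursor has no double quotes. A null next_page does not
    # match the pattern, which leaves cursor empty and ends the loop.
    cursor=$(printf '%s\n' "$body" | sed -n 's/.*"next_page": *"\([^"]*\)".*/\1/p')
    [ -n "$cursor" ] || break
  done
}
```

The cursor is opaque, so the loop forwards it without inspecting it. The `sed` extraction only avoids an extra dependency; a JSON parser such as `jq` is more robust.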