---
title: Archive Federation Issuer
url: https://platform.claude.com/docs/en/api/organization/federation/issuers/archive
---

# Archive Federation Issuer

**POST** `/v1/organizations/federation_issuers/{federation_issuer_id}/archive`

**Requires an OAuth access token with the `org:admin` scope**, obtained from `ant auth login --scope org:admin` or through a workload identity federation (WIF) rule. Admin API keys are not accepted. See [Manage WIF with the Admin API](https://platform.claude.com/docs/en/manage-claude/wif-admin-api?sdk=http).

Archive a federation issuer.

This operation is idempotent: re-archiving an issuer returns it with its
original `archived_at`. The request is rejected with HTTP 400 if any live
(non-archived) federation rule still references the issuer. A rule's issuer
cannot be changed, so archive those rules first and, if they are still
needed, recreate them against another issuer.
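
A script can branch on the HTTP status to handle both outcomes. The following is a minimal sketch, assuming `curl` is available. The function name `archive_issuer`, its return codes, and the variable `ANTHROPIC_OAUTH_TOKEN` are hypothetical names chosen for illustration. It also assumes that a 400 most likely means a live rule still references the issuer; inspect the response body to confirm.

```bash
# Hypothetical helper: archive an issuer and report the outcome by HTTP status.
# Assumption: ANTHROPIC_OAUTH_TOKEN (hypothetical name) holds an org:admin OAuth access token.
archive_issuer() {
  issuer_id="$1"

  # Discard the response body and capture only the status code.
  http_status=$(curl -s -o /dev/null -w '%{http_code}' \
    -X POST \
    -H 'Content-Length: 0' \
    -H 'anthropic-version: 2026-10-21' \
    -H "Authorization: Bearer $ANTHROPIC_OAUTH_TOKEN" \
    "https://api.anthropic.com/v1/organizations/federation_issuers/$issuer_id/archive")

  case "$http_status" in
    200)
      # Returned for the first call and for repeat calls.
      echo "archived"
      ;;
    400)
      # Assumption: a live rule still references the issuer.
      echo "rejected: archive the live rules that reference $issuer_id first" >&2
      return 1
      ;;
    *)
      echo "unexpected status: $http_status" >&2
      return 2
      ;;
  esac
}
```

Because the endpoint is idempotent, retrying `archive_issuer "$FEDERATION_ISSUER_ID"` after a network failure does not change `archived_at` if the first call already succeeded.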

## Path parameters

- `federation_issuer_id: string`

  ID of the federation issuer to archive.

## Headers

- `"anthropic-version": optional string`

  The version of the Claude API you want to use.

  See [API versioning](https://platform.claude.com/docs/en/api/versioning?sdk=http) for details and the version history.

## Returns

- `FederationIssuer object`

  A registered external OIDC identity provider (IdP).

  Represents an IdP that the organization trusts for the RFC 7523
  `jwt-bearer` grant. The `issuer_url` must match the JWT `iss` claim exactly.

  - `type: "federation_issuer"`

    default: federation_issuer

  - `id: string`

    Tagged ID of the federation issuer.

  - `archived_at: string or null`

    When this issuer was archived. If set, all rules referencing this issuer reject token exchange.

    format: date-time

  - `archived_by_actor_id: string or null`

    Tagged ID (`user_`/`svac_`) of the actor that archived this issuer.

  - `check_jti: boolean`

    Whether the `jwt-bearer` exchange allows each `jti` value from this issuer to be used only once (replay protection). Applies only to assertions that carry a `jti` claim; tokens without one are accepted without this check.

  - `created_at: string`

    When this issuer was created.

    format: date-time

  - `created_by_actor_id: string or null`

    Tagged ID (`user_`/`svac_`) of the actor that created this issuer.

  - `issuer_url: string`

    The expected `iss` claim value. The `iss` claim of an incoming JWT must match it exactly.

  - `jwks: JWKSDiscovery or JWKSExplicitURL or JWKSInline`

    How signing keys are obtained for signature verification.

    - `JWKSDiscovery object`

      JWKS via the issuer's OIDC discovery document.

      - `type: "discovery"`

      - `ca_cert_pem: optional string or null`

        Optional custom CA (PEM) for TLS verification of the JWKS fetch.

        maxLength: 8192

      - `discovery_base: optional string or null`

        Set when the discovery URL differs from `issuer_url`.

    - `JWKSExplicitURL object`

      JWKS fetched from a fixed endpoint.

      - `type: "explicit_url"`

      - `url: string`

        JWKS endpoint.

        minLength: 1

      - `ca_cert_pem: optional string or null`

        Optional custom CA (PEM) for TLS verification of the JWKS fetch.

        maxLength: 8192

    - `JWKSInline object`

      JWKS supplied directly; no network fetch.

      - `type: "inline"`

      - `keys: array of map[unknown]`

        Inline JWK objects.

        minItems: 1

  - `jwks_polling_disabled_at: string or null`

    If set, Anthropic's JWKS poller has paused polling for this issuer after repeated fetch failures. Re-enable by sending `jwks_polling_disabled: false` via the issuer update endpoint (POST) once the upstream JWKS endpoint is fixed. You may need a Console session for this if the issuer backs a rule with any scope other than `workspace:developer` or `workspace:inference`. See [Permissions and constraints](https://platform.claude.com/docs/en/manage-claude/wif-admin-api?sdk=http#permissions-and-constraints).

    format: date-time

  - `max_jwt_lifetime_seconds: number`

    Maximum allowed iat→exp spread for assertions from this issuer (1-176400 seconds, i.e. up to 49h). Assertions must carry both `iat` and `exp`; a missing `iat` is rejected.

  - `name: string`

    Slug chosen by an admin to identify this issuer.

  - `poll_status: FederationIssuerPollStatus or null`

    Live state of Anthropic's JWKS polling for this issuer. Populated in both single-issuer retrieval and list responses, including for archived issuers. Typically null when the issuer uses inline keys (no polling), when poll status is temporarily unavailable, or when polling has not started yet.

    - `consecutive_failures: number`

      Consecutive fetch failures since the last success.

    - `last_fetched_at: string or null`

      When the last successful fetch completed.

      format: date-time

    - `next_poll_at: string or null`

      When the next fetch is scheduled. Null if paused.

      format: date-time

  - `updated_at: string`

    When this issuer was last updated.

    format: date-time

  - `updated_by_actor_id: string or null`

    Tagged ID (`user_`/`svac_`) of the actor that last updated this issuer.
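
Several of these fields (`archived_at`, `issuer_url`, `max_jwt_lifetime_seconds`, and `check_jti`) decide whether an assertion is accepted. The sketch below models only those documented checks and is not the server's implementation: it omits signature verification, expiry against the current time, and rule matching. The function name `check_assertion`, the sample values, the order of the checks, the file-based `jti` store, and treating the lifetime limit as inclusive are all assumptions.

```bash
# Hypothetical issuer settings, named after the response fields.
issuer_url="https://token.actions.githubusercontent.com"
archived_at=""                 # an empty string stands in for null
check_jti="true"
max_jwt_lifetime_seconds=3600  # sample value within the 1-176400 range

# Assumption: a temporary file stands in for the record of used jti values.
seen_jtis=$(mktemp)

# Hypothetical helper. Usage: check_assertion ISS IAT EXP JTI (pass "" for a missing claim).
check_assertion() {
  iss="$1"; iat="$2"; exp="$3"; jti="$4"

  if [ -n "$archived_at" ]; then
    echo "reject: issuer archived"
  elif [ "$iss" != "$issuer_url" ]; then
    # Exact string comparison, so a trailing slash is a mismatch.
    echo "reject: iss mismatch"
  elif [ -z "$iat" ] || [ -z "$exp" ]; then
    echo "reject: iat and exp are required"
  elif [ $((exp - iat)) -gt "$max_jwt_lifetime_seconds" ]; then
    # Assumption: a lifetime equal to the limit is allowed.
    echo "reject: lifetime too long"
  elif [ "$check_jti" = "true" ] && [ -n "$jti" ] && grep -qxF -- "$jti" "$seen_jtis"; then
    echo "reject: jti replayed"
  else
    # Record the jti, when present, so that a second use can be detected.
    if [ -n "$jti" ]; then printf '%s\n' "$jti" >> "$seen_jtis"; fi
    echo "accept"
  fi
}

check_assertion "$issuer_url" 1000 1600 "jti-1"  # prints "accept"
check_assertion "$issuer_url" 1000 1600 "jti-1"  # prints "reject: jti replayed"
check_assertion "$issuer_url/" 1000 1600 ""      # prints "reject: iss mismatch"
```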

## Errors

In addition to the codes listed here, any method can return the general [HTTP errors](https://platform.claude.com/docs/en/api/errors?sdk=http).

Each code below is the value of `error.details.error_code` in the response body.

- `sandbox_egress_restricted` (HTTP status 403)

  The request came from a Claude sandbox with restricted network access, and such sandboxes are not allowed to call this endpoint. Send the request from outside the sandbox, or from a sandbox with unrestricted network access.
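
Branching on the error code, rather than on the 403 status alone, separates this case from other permission failures. A minimal sketch, assuming `jq` is installed and the error body has been saved to a file; the helper names `error_code` and `next_step` and the file name `response.json` are hypothetical.

```bash
# Hypothetical helper: print error.details.error_code from a JSON body on stdin,
# or nothing if the field is absent. Assumption: jq is installed.
error_code() {
  jq -r '.error.details.error_code // empty'
}

# Hypothetical helper: map an error code to a suggested next step.
next_step() {
  case "$1" in
    sandbox_egress_restricted)
      echo "resend from outside the sandbox or from a sandbox with unrestricted network access"
      ;;
    *)
      # No endpoint-specific code: fall back to the general HTTP errors.
      echo "see the general HTTP errors"
      ;;
  esac
}
```

Combine the two helpers with `next_step "$(error_code < response.json)"`.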

## Example

```bash
curl https://api.anthropic.com/v1/organizations/federation_issuers/$FEDERATION_ISSUER_ID/archive \
    -X POST \
    -H 'Content-Length: 0' \
    -H 'anthropic-version: 2026-10-21' \
    -H "Authorization: Bearer $ANTHROPIC_API_KEY"
```

### Response (200)

```json
{
  "id": "fdis_01SDCCSbTxrXDpWc1phhtcfK",
  "archived_at": "2019-12-27T18:11:19.117Z",
  "archived_by_actor_id": "archived_by_actor_id",
  "check_jti": true,
  "created_at": "2024-10-30T23:58:27.427722Z",
  "created_by_actor_id": "created_by_actor_id",
  "issuer_url": "https://token.actions.githubusercontent.com",
  "jwks": {
    "type": "discovery",
    "ca_cert_pem": "ca_cert_pem",
    "discovery_base": "discovery_base"
  },
  "jwks_polling_disabled_at": "2019-12-27T18:11:19.117Z",
  "max_jwt_lifetime_seconds": 0,
  "name": "github-actions",
  "poll_status": {
    "consecutive_failures": 0,
    "last_fetched_at": "2019-12-27T18:11:19.117Z",
    "next_poll_at": "2019-12-27T18:11:19.117Z"
  },
  "type": "federation_issuer",
  "updated_at": "2024-10-30T23:58:27.427722Z",
  "updated_by_actor_id": "updated_by_actor_id"
}
```
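
To confirm the archive and read the JWKS polling state, a client can pull a few fields from this response. A minimal sketch, assuming `jq` is installed and the response has been saved to a file; the helper names `polling_state` and `summarize_issuer`, the state labels, and the order in which the fields are checked are assumptions made for illustration.

```bash
# Hypothetical helper. Usage: polling_state JWKS_TYPE DISABLED_AT FAILURES
# An empty string stands in for null.
polling_state() {
  jwks_type="$1"; disabled_at="$2"; failures="$3"

  if [ "$jwks_type" = "inline" ]; then
    echo "not polled (inline keys)"
  elif [ -n "$disabled_at" ]; then
    echo "paused since $disabled_at"
  elif [ -z "$failures" ]; then
    # poll_status was null: temporarily unavailable or not started yet.
    echo "status unavailable"
  elif [ "$failures" -gt 0 ]; then
    echo "failing ($failures consecutive failures)"
  else
    echo "no failures since the last success"
  fi
}

# Hypothetical helper: summarize a FederationIssuer JSON file. Assumption: jq is installed.
summarize_issuer() {
  file="$1"
  printf 'archived_at: %s\n' "$(jq -r '.archived_at // "not archived"' "$file")"
  printf 'polling: %s\n' "$(polling_state \
    "$(jq -r '.jwks.type' "$file")" \
    "$(jq -r '.jwks_polling_disabled_at // empty' "$file")" \
    "$(jq -r '.poll_status.consecutive_failures // empty' "$file")")"
}
```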