---
title: Archive Federation Rule
url: https://platform.claude.com/docs/en/api/organization/federation/rules/archive
---

# Archive Federation Rule

**POST** `/v1/organizations/federation_rules/{federation_rule_id}/archive`

**Requires an OAuth access token with the `org:admin` scope**, from `ant auth login --scope org:admin` or a workload identity federation rule; Admin API keys are not accepted. See [Manage WIF with the Admin API](https://platform.claude.com/docs/en/manage-claude/wif-admin-api?sdk=http).

Archive a federation rule.

Token exchange through this rule stops immediately, but tokens minted
before the rule was archived remain valid until they expire. Archiving
also clears the rule's workspace targeting (`workspace_id` and
`workspace_ids` are emptied). The operation is idempotent: archiving an
already-archived rule returns it with its original `archived_at`.

With an OAuth token, you can manage rules whose `oauth_scope` is
`workspace:developer` or `workspace:inference`. For other scopes, you may
need a Console session. See
[Permissions and constraints](https://platform.claude.com/docs/en/manage-claude/wif-admin-api?sdk=http#permissions-and-constraints).
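
Because archiving is idempotent, a request that times out can be retried without changing the rule's `archived_at`. The following is a minimal sketch of a retrying call. The helper name `archive_rule` and the retry count are chosen for illustration.

```bash
# Hypothetical helper: archive one rule, retrying transient failures.
# ANTHROPIC_AUTH_TOKEN holds an org:admin OAuth token.
archive_rule() {
  rule_id="$1"
  # --retry repeats the request on timeouts and transient statuses such as 429 and 503.
  # --fail turns a final HTTP error response into a non-zero exit status.
  curl "https://api.anthropic.com/v1/organizations/federation_rules/${rule_id}/archive" \
      -X POST \
      --silent --show-error --fail \
      --retry 3 \
      -H 'Content-Length: 0' \
      -H 'anthropic-version: 2026-10-21' \
      -H "Authorization: Bearer ${ANTHROPIC_AUTH_TOKEN}"
}
```

Call it as `archive_rule "$FEDERATION_RULE_ID"`. Note that `--fail` discards the body of an error response, so drop that flag if you need to inspect `error.details.error_code`.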

## Path parameters

- `federation_rule_id: string`

  ID of the federation rule to archive.

## Headers

- `"anthropic-version": optional string`

  The version of the Claude API you want to use.

  Read more about [versioning and our version history](https://platform.claude.com/docs/en/api/versioning?sdk=http).

## Returns

- `FederationRule object`

  Authorization rule binding an external OIDC identity to Anthropic.

  At token exchange, the rule evaluates its match conditions and mints an
  OAuth access token for the resolved target. The token is scoped to a
  single workspace where the rule is enabled; if the rule is enabled for
  more than one, the caller chooses the workspace at exchange time.

  For rules enabled via `workspace_ids` or `applies_to_all_workspaces`, the
  target service account must be a member of that workspace (it is
  implicitly a member of the default workspace). Rules carrying only the
  legacy `workspace_id` binding do not enforce this membership check.

  - `type: "federation_rule"`

    default: federation_rule

  - `id: string`

    Tagged ID of the federation rule.

  - `applies_to_all_workspaces: boolean`

    When true, this rule is enabled for every workspace in the org (including ones created after the rule). `workspace_ids` is ignored at exchange time.

  - `archived_at: string or null`

    If set, this rule is archived and rejects token exchange.

    format: date-time

  - `archived_by_actor_id: string or null`

    Tagged ID (`user_`/`svac_`) of the actor that archived this rule.

  - `attributes: map[string] or null`

    CEL expressions extracting named values from claims. Not yet supported; always null.

  - `created_at: string`

    When this rule was created.

    format: date-time

  - `created_by_actor_id: string or null`

    Tagged ID (`user_`/`svac_`) of the actor that created this rule.

  - `description: string or null`

    Optional free-text description.

  - `issuer_id: string`

    Tagged ID of the issuer whose tokens this rule accepts.

  - `issuer_name: string or null`

    Issuer's display name at read time.

  - `match: FederationRuleMatch`

    Conditions the verified JWT must satisfy for this rule to apply. All populated matcher fields must pass.

    - `audience: optional string or null`

      Exact match against the `aud` claim (any element if array). When omitted, the JWT's `aud` must still equal Anthropic's expected audience for the issuer; setting this field overrides that default.

      maxLength: 1024

    - `claims: optional map[string] or null`

      Exact-match `{claim: value}` pairs against top-level claims. Only string-valued claims can be matched; use `condition` for non-string claims.

    - `condition: optional string or null`

      CEL expression over claims for logic the structural fields can't express. Must evaluate to a boolean and may reference only the `claims` variable; a constant-true expression (such as `true`) is rejected with 400.

      maxLength: 4096

    - `subject_prefix: optional string or null`

      Match the verified JWT `sub` claim. Exact match unless the value ends with `*`, in which case it is a prefix match. Example: `repo:my-org/my-repo:ref:refs/heads/main`.

      maxLength: 1024

  - `name: string`

    Admin-chosen slug identifier.

  - `oauth_scope: string`

    Space-separated OAuth scopes granted on the minted token.

  - `target: ServiceAccountTarget`

    What this rule targets. Check `type` before reading the other fields. Tokens minted via a rule whose target `type` is `service_account` act as that service account.

    - `type: "service_account"`

    - `service_account_id: string`

      Tagged ID of the service account to mint tokens for.

    - `service_account_name: optional string or null`

      Service account's display name at read time. Ignored on writes.

  - `token_lifetime_seconds: number`

    Lifetime in seconds of access tokens minted via this rule. Minted tokens are capped at `max(60, min(this value, 2 × remaining assertion validity))` seconds.

  - `updated_at: string`

    When this rule was last updated.

    format: date-time

  - `updated_by_actor_id: string or null`

    Tagged ID (`user_`/`svac_`) of the actor that last updated this rule.

  - `workspace_id: string or null`

    Legacy single-workspace binding. Prefer `workspace_ids` and the `/federation_rules/{federation_rule_id}/workspaces` sub-resource for managing workspace enablement.

  - `workspace_ids: array of string`

    Tagged IDs of the workspaces this rule is enabled for. May be empty for older rules that only carry the legacy `workspace_id` binding. Ignored at exchange time when `applies_to_all_workspaces` is true (the list may still be non-empty).
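
The `subject_prefix` matcher switches between exact and prefix matching based on a trailing `*`. A minimal sketch of that behavior; `subject_matches` is a hypothetical helper, not the server's implementation.

```bash
# Hypothetical helper: succeeds (exit 0) when the JWT sub claim satisfies subject_prefix.
# Exact match unless the value ends with *, in which case it is a prefix match.
subject_matches() {
  pattern="$1"
  sub="$2"
  case "$pattern" in
    *'*')
      prefix="${pattern%?}"  # drop the trailing *
      # Quoting $prefix makes it match literally instead of as a glob.
      case "$sub" in
        "$prefix"*) return 0 ;;
        *) return 1 ;;
      esac
      ;;
    *)
      [ "$sub" = "$pattern" ]  # no trailing *: exact match
      ;;
  esac
}

sub='repo:my-org/my-repo:ref:refs/heads/main'
subject_matches 'repo:my-org/my-repo:*' "$sub" && echo 'match'   # prints "match"
subject_matches 'repo:my-org/my-repo' "$sub" || echo 'no match'  # prints "no match"
```

Ending the prefix at a delimiter (`my-repo:*` rather than `my-repo*`) avoids also matching subjects such as `repo:my-org/my-repo-fork:...`.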
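
The cap described for `token_lifetime_seconds` depends on both the rule's setting and how long the presented assertion remains valid. A minimal sketch of that formula; `minted_lifetime` is a hypothetical helper and the input values are made up for illustration.

```bash
# Hypothetical helper: max(60, min(rule lifetime, 2 x remaining assertion validity)).
# Both arguments and the result are whole seconds.
minted_lifetime() {
  rule_lifetime="$1"
  remaining="$2"
  cap=$((2 * remaining))
  if [ "$rule_lifetime" -lt "$cap" ]; then cap="$rule_lifetime"; fi  # the min(...) step
  if [ "$cap" -lt 60 ]; then cap=60; fi                              # the max(60, ...) floor
  echo "$cap"
}

# Illustrative values (assumptions, not defaults).
minted_lifetime 3600 7200  # prints 3600 (the rule's lifetime is the limit)
minted_lifetime 3600 300   # prints 600 (the assertion's validity is the limit)
minted_lifetime 3600 10    # prints 60 (the floor applies)
```

Assuming `token_lifetime_seconds` was not lowered shortly before archiving, the formula implies that tokens minted through the rule expire at most `max(60, token_lifetime_seconds)` seconds after `archived_at`.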
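
The fields `archived_at`, `applies_to_all_workspaces`, `workspace_ids`, and `workspace_id` together determine whether a rule covers a requested workspace. One possible reading of those descriptions is sketched here. The helper `workspace_binding`, its output labels, and the `ws_*` IDs are hypothetical.

```bash
# Hypothetical helper. Pass an empty string for null fields.
# Usage: workspace_binding ARCHIVED_AT APPLIES_TO_ALL LEGACY_ID REQUESTED_ID [WORKSPACE_IDS...]
workspace_binding() {
  archived_at="$1"; applies_to_all="$2"; legacy_id="$3"; requested="$4"
  shift 4
  # An archived rule rejects token exchange regardless of its targeting.
  if [ -n "$archived_at" ]; then echo 'rejected'; return; fi
  # applies_to_all_workspaces causes workspace_ids to be ignored.
  if [ "$applies_to_all" = true ]; then echo 'membership-required'; return; fi
  for id in "$@"; do
    if [ "$id" = "$requested" ]; then echo 'membership-required'; return; fi
  done
  # Rules carrying only the legacy workspace_id binding do not enforce membership.
  if [ "$#" -eq 0 ] && [ -n "$legacy_id" ] && [ "$legacy_id" = "$requested" ]; then
    echo 'legacy'
    return
  fi
  echo 'not-enabled'
}

workspace_binding '' false '' ws_a ws_a ws_b           # prints "membership-required"
workspace_binding '' false ws_a ws_a                   # prints "legacy"
workspace_binding '2024-10-30T23:58:27Z' true '' ws_a  # prints "rejected"
```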

## Errors

Any method can also return the general [HTTP errors](https://platform.claude.com/docs/en/api/errors?sdk=http).

Each code below is the value of `error.details.error_code` in the response body.

- `sandbox_egress_restricted` (HTTP status 403)

  The request came from a Claude sandbox with restricted network access; such sandboxes cannot make this request. Send it from outside the sandbox, or from a sandbox with unrestricted network access.
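
A 403 status alone does not identify the cause, so a client may want to check `error.details.error_code` as well. A minimal sketch, assuming the status and body were already captured; `explain_failure` is a hypothetical helper, and the sample body is trimmed to the documented path rather than copied from a real response.

```bash
# Hypothetical helper: print a hint for a failed request from its status and body.
explain_failure() {
  status="$1"
  body="$2"
  # Text search for the error_code key; it does not verify the JSON nesting.
  code_re='"error_code"[[:space:]]*:[[:space:]]*"sandbox_egress_restricted"'
  if [ "$status" = 403 ] && printf '%s' "$body" | grep -Eq "$code_re"; then
    echo 'restricted sandbox: resend from outside it'
  else
    echo "HTTP $status: see the general HTTP errors"
  fi
}

# Assumption: a trimmed sample body; real responses may carry additional fields.
explain_failure 403 '{"error":{"details":{"error_code":"sandbox_egress_restricted"}}}'
# prints "restricted sandbox: resend from outside it"
```

If `jq` is available, `jq -r '.error.details.error_code'` reads the field by its exact path and is more robust than a text search.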

## Example

```bash
curl https://api.anthropic.com/v1/organizations/federation_rules/$FEDERATION_RULE_ID/archive \
    -X POST \
    -H 'Content-Length: 0' \
    -H 'anthropic-version: 2026-10-21' \
    -H "Authorization: Bearer $ANTHROPIC_API_KEY"
```

### Response (200)

```json
{
  "id": "fdrl_01SDCCSbTxrXDpWc1phhtcfK",
  "applies_to_all_workspaces": true,
  "archived_at": "2019-12-27T18:11:19.117Z",
  "archived_by_actor_id": "archived_by_actor_id",
  "attributes": {
    "foo": "string"
  },
  "created_at": "2024-10-30T23:58:27.427722Z",
  "created_by_actor_id": "created_by_actor_id",
  "description": "description",
  "issuer_id": "issuer_id",
  "issuer_name": "issuer_name",
  "match": {
    "audience": "audience",
    "claims": {
      "foo": "string"
    },
    "condition": "condition",
    "subject_prefix": "subject_prefix"
  },
  "name": "prod-deploy-pipeline",
  "oauth_scope": "oauth_scope",
  "target": {
    "service_account_id": "svac_01SDCCSbTxrXDpWc1phhtcfK",
    "type": "service_account",
    "service_account_name": "service_account_name"
  },
  "token_lifetime_seconds": 0,
  "type": "federation_rule",
  "updated_at": "2024-10-30T23:58:27.427722Z",
  "updated_by_actor_id": "updated_by_actor_id",
  "workspace_id": "workspace_id",
  "workspace_ids": [
    "string"
  ]
}
```