---
title: Archive Service Account
url: https://platform.claude.com/docs/en/api/organization/service_accounts/archive
---

# Archive Service Account

**POST** `/v1/organizations/service_accounts/{service_account_id}/archive`

**Requires an OAuth access token with the `org:admin` scope**, obtained from `ant auth login --scope org:admin` or a workload identity federation (WIF) rule; Admin API keys are not accepted. See [Manage WIF with the Admin API](https://platform.claude.com/docs/en/manage-claude/wif-admin-api?sdk=http).

Archive a service account.

The operation is idempotent: re-archiving returns the service account with its
original `archived_at`. As with issuer archival, the request is rejected with
400 if any live (non-archived) federation rule still targets this service
account. Archive those rules first, or change their target to another service
account.
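
The following is a minimal sketch of how a script might branch on these outcomes. The function name `archive_service_account` and the variable `ACCESS_TOKEN` (an OAuth access token with the `org:admin` scope) are hypothetical. A 400 may have other causes, so the message only suggests checking federation rules.

```bash
# Hypothetical helper: archive a service account and report the outcome.
# ACCESS_TOKEN is an assumed variable holding an org:admin OAuth token.
archive_service_account() {
  local id="$1" http_status

  # Discard the body and capture only the HTTP status code.
  http_status=$(curl -sS -o /dev/null -w '%{http_code}' -X POST \
    -H 'Content-Length: 0' \
    -H 'anthropic-version: 2026-10-21' \
    -H "Authorization: Bearer $ACCESS_TOKEN" \
    "https://api.anthropic.com/v1/organizations/service_accounts/$id/archive") || return 1

  case "$http_status" in
    200)
      # Covers both a first archive and a re-archive.
      echo "archived: $id"
      ;;
    400)
      # Assumption: a live federation rule is the likely cause of the 400.
      echo "rejected: check for live federation rules targeting $id" >&2
      return 2
      ;;
    *)
      echo "unexpected HTTP status $http_status for $id" >&2
      return 1
      ;;
  esac
}
```

Because re-archiving succeeds, a cleanup script can call `archive_service_account "$SERVICE_ACCOUNT_ID"` without first checking whether the account is already archived.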

## Path parameters

- `service_account_id: string`

  ID of the service account to archive.

## Headers

- `"anthropic-version": optional string`

  The version of the Claude API you want to use.

  See [API versioning and version history](https://platform.claude.com/docs/en/api/versioning?sdk=http) for details.

## Returns

- `ServiceAccount object`

  Named non-human identity within the caller's organization.

  A service account is purely an identity: a name and an organization.
  Authorization lives on whatever references it (federation rules).

  - `type: "service_account"`

    default: service_account

  - `id: string`

    Tagged ID of the service account.

  - `archived_at: string or null`

    When this service account was archived; `null` if it is not archived.

    format: date-time

  - `archived_by_actor_id: string or null`

    Tagged ID (`user_`/`svac_`) of the actor that archived this service account.

  - `created_at: string`

    When this service account was created.

    format: date-time

  - `created_by_actor_id: string or null`

    Tagged ID (`user_`/`svac_`) of the actor that created this service account.

  - `description: string or null`

    Optional free-text description.

  - `name: string`

    Admin-chosen slug identifier.

  - `organization_role: "admin" or "developer"`

    Org-level role. A token with `org:admin` scope can do only what the service account's roles allow. Rules granting `org:admin` are managed in the Console.

    - `"admin"`

    - `"developer"`

  - `updated_at: string`

    When this service account was last updated.

    format: date-time

  - `updated_by_actor_id: string or null`

    Tagged ID (`user_`/`svac_`) of the actor that last updated this service account.
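
The `archived_at` field indicates whether an account is archived. This sketch reads it from a `ServiceAccount` object on standard input. The helpers `archived_at_of` and `is_archived` are hypothetical, the inputs are trimmed sample objects, and the `sed` pattern is a simple text match that assumes the key and its value share a line, not a full JSON parse.

```bash
# Hypothetical helper: print archived_at when it is a string, nothing when null.
# Assumes the key and its value appear on the same line.
archived_at_of() {
  sed -n 's/.*"archived_at"[[:space:]]*:[[:space:]]*"\([^"]*\)".*/\1/p'
}

# Hypothetical helper: succeed only when archived_at is set.
is_archived() {
  [ -n "$(archived_at_of)" ]
}

echo '{"type": "service_account", "archived_at": "2019-12-27T18:11:19.117Z"}' | archived_at_of
# prints 2019-12-27T18:11:19.117Z

echo '{"type": "service_account", "archived_at": null}' | is_archived || echo "not archived"
# prints not archived
```

For anything beyond a single-field check, a JSON-aware tool is the safer choice.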

## Errors

In addition to the codes listed below, this method can return any of the general [HTTP errors](https://platform.claude.com/docs/en/api/errors?sdk=http).

Each code below is the value of `error.details.error_code` in the response body.

- `api_key_requester_unconfirmed` (HTTP status 403)

  The API could not confirm that this request came from your organization, so it refused a change to an API key. If you were updating an API key, the key did not change. If you were archiving a service account, it is archived, but some of its API keys are not. If you were removing a user, they are still a member, but they may be signed out and some of their API keys may be turned off. It is safe to send the same request again. If the error continues, contact Anthropic support and give them the `request_id` from this response.

- `sandbox_egress_restricted` (HTTP status 403)

  The request came from a Claude sandbox with restricted network access, and such sandboxes are not allowed to make this request. Send it from outside the sandbox, or from a sandbox with unrestricted network access.
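
Both codes share HTTP status 403, but only `api_key_requester_unconfirmed` is described as safe to resend. The sketch below shows one way to retry that case alone. The function name `archive_with_retry`, the variable `ACCESS_TOKEN`, the limit of three attempts, and the linear delay are illustrative assumptions, and the error code is detected with a text match rather than a full JSON parse.

```bash
# Hypothetical helper: retry only on api_key_requester_unconfirmed.
# ACCESS_TOKEN is an assumed variable holding an org:admin OAuth token.
archive_with_retry() {
  local id="$1" attempt=1 max_attempts=3 response http_status body

  while :; do
    # Append the HTTP status on its own final line after the body.
    response=$(curl -sS -w '\n%{http_code}' -X POST \
      -H 'Content-Length: 0' \
      -H 'anthropic-version: 2026-10-21' \
      -H "Authorization: Bearer $ACCESS_TOKEN" \
      "https://api.anthropic.com/v1/organizations/service_accounts/$id/archive") || return 1
    http_status=$(printf '%s\n' "$response" | tail -n 1)
    body=$(printf '%s\n' "$response" | sed '$d')

    if [ "$http_status" = "200" ]; then
      printf '%s\n' "$body"
      return 0
    fi

    if [ "$http_status" = "403" ] && [ "$attempt" -lt "$max_attempts" ] &&
      printf '%s\n' "$body" |
        grep -q '"error_code"[[:space:]]*:[[:space:]]*"api_key_requester_unconfirmed"'; then
      # Assumed policy: wait 1 second, then 2 seconds, between attempts.
      sleep "$attempt"
      attempt=$((attempt + 1))
    else
      # Print the full error body so any request_id in it stays available.
      printf 'HTTP %s: %s\n' "$http_status" "$body" >&2
      return 1
    fi
  done
}
```

`sandbox_egress_restricted` fails on the first attempt, since resending from the same sandbox would not change the result.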

## Example

```bash
curl https://api.anthropic.com/v1/organizations/service_accounts/$SERVICE_ACCOUNT_ID/archive \
    -X POST \
    -H 'Content-Length: 0' \
    -H 'anthropic-version: 2026-10-21' \
    -H "Authorization: Bearer $ANTHROPIC_API_KEY"
```

### Response (200)

```json
{
  "id": "svac_01SDCCSbTxrXDpWc1phhtcfK",
  "archived_at": "2019-12-27T18:11:19.117Z",
  "archived_by_actor_id": "archived_by_actor_id",
  "created_at": "2024-10-30T23:58:27.427722Z",
  "created_by_actor_id": "created_by_actor_id",
  "description": "description",
  "name": "ci-deploy-bot",
  "organization_role": "admin",
  "type": "service_account",
  "updated_at": "2024-10-30T23:58:27.427722Z",
  "updated_by_actor_id": "updated_by_actor_id"
}
```