---
title: Archive Workspace
url: https://platform.claude.com/docs/en/api/organization/workspaces/archive
---

# Archive Workspace

**POST** `/v1/organizations/workspaces/{workspace_id}/archive`

Archives the Workspace identified by `workspace_id` and returns the Workspace object.

## Path parameters

- `workspace_id: string`

  ID of the Workspace to archive.

## Headers

- `"anthropic-version": optional string`

  The version of the Claude API you want to use.

  Read more about [versioning and our version history](https://platform.claude.com/docs/en/api/versioning?sdk=http).

## Returns

- `Workspace object`

  - `type: "workspace"`

    Object type.

    For Workspaces, this is always `"workspace"`.

    default: workspace

  - `id: string`

    ID of the Workspace.

  - `archived_at: string or null`

    RFC 3339 datetime string indicating when the Workspace was archived, or `null` if the Workspace is not archived.

    format: date-time

  - `compartment_id: string`

    Identifier for this Workspace's encryption compartment.

    When you configure an AWS KMS customer-managed encryption key (CMEK) that isn't
    bound to a user profile, reference this value in your KMS key-policy condition so
    the key is scoped to this compartment. On GCP and Azure, Anthropic enforces the
    compartment binding automatically, so you do not need to reference this value in
    your key configuration.

    See the CMEK integration guide for the required key configuration. Unless your
    organization is on Claude Platform on AWS, that configuration includes a separate
    value used during key validation. On Claude Platform on AWS there is no separate
    validation value: your organization's own key is validated against this
    Workspace's `compartment_id` when the key is attached. If the key policy uses the
    compartment condition, add this value to the policy before attaching the key.

  - `created_at: string`

    RFC 3339 datetime string indicating when the Workspace was created.

    format: date-time

  - `data_residency: DataResidency`

    Data residency configuration.

    - `allowed_inference_geos: array of AllowedInferenceGeo or "unrestricted"`

      Permitted inference geo values. `"unrestricted"` means all geos are allowed.

      - `Geos = array of AllowedInferenceGeo`

        - `"global"`

        - `"us"`

      - `"unrestricted"`

    - `default_inference_geo: "global" or "us"`

      Default inference geo applied when requests omit the parameter.

      - `"global"`

      - `"us"`

    - `workspace_geo: "us"`

      Geographic region where Workspace data is stored. Immutable after creation.

  - `display_color: string`

    Hex color code representing the Workspace in the Anthropic Console.

  - `external_key_id: string or null`

    ID of the customer-managed encryption key (CMEK) configuration to use for this
    Workspace. Setting this field requires CMEK to be enabled for your
    organization. When set, data stored for this Workspace is encrypted with the
    referenced key. Create key configurations with the External Keys API.

    On Claude Platform on AWS, the value for an AWS KMS key is the key's ARN, and your
    organization's own key must be a single-Region key in the same Region as the
    Workspace. If that key is outside the Workspace's AWS account, it can be attached
    only by updating an active Workspace. On that platform, the key is validated
    against this Workspace when it is attached, so a key-policy problem is reported
    as an error on the request that attaches the key.

    This field is write-once: after a key is attached to a Workspace, it cannot be
    detached or replaced. To rotate key material, rotate the underlying key in your
    cloud KMS; the `external_key_id` stays the same.

  - `name: string`

    Name of the Workspace.

  - `tags: map[string]`

    User-defined tags as string key-value pairs. Keys must not begin with `anthropic`.

  - `user_profile_id: string or null`

    ID of the user profile attached to the Workspace, or `null` if it has none. Every inference request through a Workspace that has a user profile must name that profile.
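
The interaction between the `data_residency` fields can be sketched as a small client-side check: a request that omits the geo falls back to `default_inference_geo`, and the result must appear in `allowed_inference_geos` unless that field is `"unrestricted"`. The helper name `resolve_inference_geo` is hypothetical, and passing the allowed geos as a space-separated string is an assumption made for brevity.

```bash
# Hypothetical helper: print the geo a request would use, or return 1 if it is not permitted.
#   $1: allowed_inference_geos, as "unrestricted" or a space-separated list (assumed format)
#   $2: default_inference_geo
#   $3: geo named in the request (optional)
resolve_inference_geo() {
  local allowed="$1"
  local geo="${3:-$2}"  # fall back to the default when the request omits the geo
  local candidate

  if [ "$allowed" = "unrestricted" ]; then
    printf '%s\n' "$geo"
    return 0
  fi

  # $allowed is intentionally unquoted so it splits into individual geo values.
  for candidate in $allowed; do
    if [ "$candidate" = "$geo" ]; then
      printf '%s\n' "$geo"
      return 0
    fi
  done
  return 1
}

resolve_inference_geo "unrestricted" "global"                   # prints "global"
resolve_inference_geo "us" "us" "global" || echo "not allowed"  # prints "not allowed"
```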

## Errors

Each code below is the value of `error.details.error_code` in the response body.

Like any method, this one can also return the general [HTTP errors](https://platform.claude.com/docs/en/api/errors?sdk=http).

- `sandbox_egress_restricted` (HTTP status 403)

  The request came from a Claude sandbox with restricted network access, and such a sandbox is not allowed to make this request. Send it from outside the sandbox, or from a sandbox with unrestricted network access.

- `storage_attached_during_archive` (HTTP status 409)

  The Workspace was archived, but External Storage was attached to it while the archive operation was in progress and is still attached. To detach it, archive the Workspace again as a caller with the `data-controls:external-storage:attach` permission.
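
One way to act on these codes is to branch on the HTTP status together with `error_code`. In this minimal sketch, the helper name `next_step`, its output strings, and the trimmed sample body are hypothetical, and the `sed` extraction assumes `error_code` appears only once in the body.

```bash
# Hypothetical helper: map an HTTP status ($1) and response body ($2) to a follow-up action.
next_step() {
  local http_status="$1"
  local code
  # Assumption: "error_code" appears at most once, under error.details.
  code=$(printf '%s\n' "$2" |
    sed -n 's/.*"error_code"[[:space:]]*:[[:space:]]*"\([^"]*\)".*/\1/p')

  case "$http_status:$code" in
    200:*)
      echo "archived" ;;
    403:sandbox_egress_restricted)
      echo "resend from outside the restricted sandbox" ;;
    409:storage_attached_during_archive)
      echo "archive again with data-controls:external-storage:attach" ;;
    *)
      echo "see the general HTTP errors" ;;
  esac
}

# Illustrative body, trimmed to the only field the helper reads.
next_step 409 '{"error":{"details":{"error_code":"storage_attached_during_archive"}}}'
```

The 409 case differs from a plain failure because the Workspace is already archived; only the storage detachment remains. Where `jq` is available, `jq -r '.error.details.error_code // empty'` is a more robust way to read the code.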

## Example

```bash
# The request has no body, so Content-Length is 0.
curl "https://api.anthropic.com/v1/organizations/workspaces/$WORKSPACE_ID/archive" \
    -X POST \
    -H 'Content-Length: 0' \
    -H 'anthropic-version: 2026-10-21' \
    -H "Authorization: Bearer $ANTHROPIC_API_KEY"
```

### Response (200)

```json
{
  "id": "wrkspc_01AbCdEfGhJkLmNpQrStUvWx",
  "archived_at": "2024-11-01T23:59:27.427722Z",
  "compartment_id": "f8a7b6c5-4d3e-4f1a-8b9c-0d1e2f3a4b5c",
  "created_at": "2024-10-30T23:58:27.427722Z",
  "data_residency": {
    "allowed_inference_geos": "unrestricted",
    "default_inference_geo": "global",
    "workspace_geo": "us"
  },
  "display_color": "#6C5BB9",
  "external_key_id": "ekey_01SDCCSbTxrXDpWc1phhtcfK",
  "name": "Workspace Name",
  "tags": {
    "env": "prod",
    "team": "platform"
  },
  "type": "workspace",
  "user_profile_id": "uprof_01SDCCSbTxrXDpWc1phhtcfK"
}
```
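
In a script, the call can be confirmed by checking that `archived_at` in the response is a timestamp rather than `null`. This sketch wraps the same request in a hypothetical `archive_workspace` function and assumes that no other key in the body (for example, a tag) is named `archived_at`.

```bash
# Hypothetical helper: archive Workspace $1 and print its archived_at timestamp.
archive_workspace() {
  local body archived_at

  # --fail makes curl exit non-zero on HTTP status 400 and above.
  body=$(curl -sS --fail \
    "https://api.anthropic.com/v1/organizations/workspaces/$1/archive" \
    -X POST \
    -H 'Content-Length: 0' \
    -H 'anthropic-version: 2026-10-21' \
    -H "Authorization: Bearer $ANTHROPIC_API_KEY") || return 1

  # Matches only a quoted value, so "archived_at": null yields an empty string.
  # Assumption: no other key in the body is named archived_at.
  archived_at=$(printf '%s\n' "$body" |
    sed -n 's/.*"archived_at"[[:space:]]*:[[:space:]]*"\([^"]*\)".*/\1/p')

  [ -n "$archived_at" ] || return 1
  printf '%s\n' "$archived_at"
}
```

Call it as `archive_workspace "$WORKSPACE_ID"`. Because `--fail` discards the error body, drop that flag if the script needs to read `error.details.error_code`.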

## Example (Claude Platform on AWS)

```bash
# Sign the request with AWS SigV4; x-amz-security-token carries the session token.
curl "https://aws-external-anthropic.$AWS_REGION.api.aws/v1/organizations/workspaces/$WORKSPACE_ID/archive" \
    -X POST \
    -H 'anthropic-version: 2026-10-21' \
    --aws-sigv4 "aws:amz:$AWS_REGION:aws-external-anthropic" \
    --user "$AWS_ACCESS_KEY_ID:$AWS_SECRET_ACCESS_KEY" \
    -H "x-amz-security-token: $AWS_SESSION_TOKEN" \
    -H "anthropic-workspace-id: $ANTHROPIC_AWS_WORKSPACE_ID"
```

## Example (Google Cloud, Anthropic managed)

```bash
# Authenticate with an Application Default Credentials access token from gcloud.
curl "https://claude.googleapis.com/v1/projects/$ANTHROPIC_GOOGLE_CLOUD_PROJECT/locations/global/claudeOrganization/invoke/v1/organizations/workspaces/$WORKSPACE_ID/archive" \
    -X POST \
    -H 'Content-Length: 0' \
    -H 'anthropic-version: 2026-10-21' \
    -H "Authorization: Bearer $(gcloud auth application-default print-access-token)"
```
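
The three `curl` examples share the same endpoint path and differ in base URL and authentication. A minimal sketch of selecting the URL per platform follows; the helper name `archive_url` and the labels `api`, `aws`, and `gcp` are hypothetical, while the URLs and environment variables come from those examples.

```bash
# Hypothetical helper: print the archive URL for platform $1 and Workspace ID $2.
# The labels api, aws, and gcp are assumptions, not values defined by the API.
archive_url() {
  local suffix="/v1/organizations/workspaces/$2/archive"

  case "$1" in
    api)
      printf 'https://api.anthropic.com%s\n' "$suffix" ;;
    aws)
      # ${VAR:?} aborts with an error if the variable is unset or empty.
      printf 'https://aws-external-anthropic.%s.api.aws%s\n' \
        "${AWS_REGION:?}" "$suffix" ;;
    gcp)
      printf 'https://claude.googleapis.com/v1/projects/%s/locations/global/claudeOrganization/invoke%s\n' \
        "${ANTHROPIC_GOOGLE_CLOUD_PROJECT:?}" "$suffix" ;;
    *)
      echo "unknown platform: $1" >&2
      return 1 ;;
  esac
}

archive_url api wrkspc_01AbCdEfGhJkLmNpQrStUvWx
```

The helper covers only the URL; each platform still needs its own authentication flags and headers.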