---
title: Artifacts
url: https://platform.claude.com/docs/en/api/organization/analytics/artifacts
---

# Artifacts

## Get Artifact Activity

**GET** `/v1/organizations/analytics/artifacts`

Get artifact-creation activity for a given day, broken out by MIME type.

Returns the full (`artifact_type`, `is_shared`) cube for the organization,
that is, activity counts for each combination of artifact type and shared
state. The cube can be broken out per product, per member, or per RBAC group
via `group_by[]`, and scoped via `filter[]`. Only grouped queries paginate;
otherwise `next_page` is null. Requires an API key with the `read:analytics`
scope.

### Query parameters

- `date: string`

  The UTC day to get artifact activity for, in YYYY-MM-DD format. Must be no earlier than 2026-01-01. Data is typically available after a 1-day lag, which varies by query; the error for a too-recent date names the latest available day. Counts may be revised by a few percent over the following days.

  format: date

- `"filter[]": optional array of string`

  Filters as `dimension:value`, e.g. `filter[]=rbac_group_id:{id}`. Repeat the parameter within a dimension for OR and across dimensions for AND. An unsupported dimension returns 400. At most 100 entries.

  Supported dimensions on this endpoint and their value forms:

  - `artifact_type`: a canonical artifact MIME type (e.g. `text/markdown`) or `other`.

  - `is_shared`: `true` or `false`.

  - `product`: `chat_cowork_unified`, `chat`, `claude_code`, or `cowork` (the surfaces that create artifacts). `chat_cowork_unified` is accepted only where Chat and Cowork unified is available.

  - `rbac_group_id`: the tagged id (`rbac_group_...`, as emitted in responses and by the spend-limits API) or a bare group UUID. Matches users who held the group at any point during each covered UTC day (time-of-usage attribution).

  - `user_id`: a tagged user id (`user_...`), as emitted in responses.

  maxItems: 100

- `"group_by[]": optional array of AnalyticsArtifactGroupBy`

  Dimensions to break results out by: any combination of `product`, `user_id`, and `rbac_group_id`. The ungrouped artifact-type cube is finite and returned in full; grouped queries multiply the cube and paginate via `next_page`. `product` takes the values `chat_cowork_unified`, `chat`, `claude_code`, or `cowork` (the surfaces that create artifacts). `rbac_group_id` attributes a user to every group they held at any point during the requested UTC day, so grouped rows are not an exclusive partition: a user in two groups is counted under both. At most 100 entries.

  maxItems: 100

  - `"product"`

  - `"rbac_group_id"`

  - `"user_id"`

- `limit: optional number`

  Maximum rows to return (1-1000, default 100). The ungrouped artifact-type cube is finite and returned in full; `limit` is the page size only when `group_by[]` multiplies the cube.

  minimum: 1, maximum: 1000

- `page: optional string`

  Opaque cursor from a previous response's `next_page` field. Valid only with `group_by[]`; the ungrouped cube is never paginated.
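The sketch below shows how repeated `filter[]` entries might combine with `group_by[]` in one request. The function names `artifact_activity` and `shared_chat_or_cowork_by_user` are hypothetical; the URL and headers are copied from this page's curl example.

```bash
# Hypothetical wrapper: takes a UTC date, then forwards any extra curl arguments.
artifact_activity() {
  day="$1"
  shift
  curl -sS -G https://api.anthropic.com/v1/organizations/analytics/artifacts \
      -H 'anthropic-version: 2026-10-21' \
      -H "Authorization: Bearer $ANTHROPIC_API_KEY" \
      --data-urlencode "date=$day" \
      "$@"
}

# Hypothetical query: (product = chat OR cowork) AND is_shared = true,
# broken out per member with a page size of 500 rows.
shared_chat_or_cowork_by_user() {
  artifact_activity "$1" \
      --data-urlencode 'filter[]=product:chat' \
      --data-urlencode 'filter[]=product:cowork' \
      --data-urlencode 'filter[]=is_shared:true' \
      --data-urlencode 'group_by[]=user_id' \
      --data-urlencode 'limit=500'
}

# Usage: shared_chat_or_cowork_by_user 2026-09-01
```

`--data-urlencode` percent-encodes each value, which matters for MIME types such as `image/svg+xml`, where a raw `+` in a query string is commonly decoded as a space.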

### Headers

- `"anthropic-version": optional string`

  The version of the Claude API you want to use.

  See [versioning and version history](https://platform.claude.com/docs/en/api/versioning?sdk=http) for details.

### Returns

- `data: array of AnalyticsArtifactActivity`

  - `artifact_type: string`

    Canonical artifact MIME type (e.g. `text/markdown`, `application/vnd.ant.react`, `image/svg+xml`), or `other`. Claude Code and Cowork artifacts report as `text/html`.

  - `artifacts_created_count: number`

    Number of artifacts created in this bucket on the requested day.

  - `distinct_user_count: number`

    Number of distinct users who created artifacts in this bucket on the requested day.

  - `is_shared: boolean`

    Whether the artifacts in this bucket have ever been shared. A Claude Code or Cowork artifact counts as shared once anyone beyond its creator may open it: named members, the whole organization, or anyone with the link.

  - `published_artifacts_created_count: number`

    Number of the artifacts counted in `artifacts_created_count` that have been published (for Claude Code and Cowork artifacts: open to anyone with the link). Never exceeds `artifacts_created_count`.

  - `product: optional string or null`

    Product that produced this row's activity: one of `chat`, `claude_code`, `cowork`, `office_agent`, or `chat_cowork_unified` (Chat and Cowork unified). These are the canonical Cost & Usage product names; an `office_agent` row's per-surface breakdown is in its `office_metrics`. Present only when the request grouped by `product`.

    On `/artifacts`, only `chat`, `claude_code`, `cowork`, and `chat_cowork_unified` occur (the surfaces that create artifacts). On `/plugins`, only `cowork`, `claude_code`, and `chat_cowork_unified` occur (the only surfaces with plugin attribution). `/apps/chat/projects` does not support the product dimension (a `product` entry in `group_by[]` or `filter[]` there is rejected).

  - `rbac_group_id: optional string or null`

    Tagged RBAC group identifier (`rbac_group_...`), matching the spend-limits API spelling. Present only when the request grouped by `rbac_group_id`.

  - `rbac_group_name: optional string or null`

    Resolved RBAC group display name, alongside `rbac_group_id` when name resolution is available. Null if the group has been deleted or its name could not be resolved; `rbac_group_id` remains the stable key.

  - `user_id: optional string or null`

    Tagged user identifier (e.g. `user_...`). Present only when the request grouped by `user_id`.

- `next_page: string or null`

  Cursor for the next page of a grouped query; always null for the ungrouped artifact-type cube, which is returned in full.
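A grouped query can be read to the end by passing each `next_page` value back as `page`. This minimal sketch stops when `next_page` is null, which means there are no more results; the function name `fetch_grouped_pages` is hypothetical.

```bash
# Hypothetical helper: prints the JSON body of every page of a grouped query.
fetch_grouped_pages() {
  day="$1"
  dimension="$2"
  cursor=''
  while :; do
    # Send `page` only once a previous response has supplied a cursor.
    if [ -n "$cursor" ]; then
      set -- --data-urlencode "page=$cursor"
    else
      set --
    fi
    body=$(curl -fsS -G https://api.anthropic.com/v1/organizations/analytics/artifacts \
        -H 'anthropic-version: 2026-10-21' \
        -H "Authorization: Bearer $ANTHROPIC_API_KEY" \
        --data-urlencode "date=$day" \
        --data-urlencode "group_by[]=$dimension" \
        "$@") || return 1
    printf '%s\n' "$body"
    # Extract the cursor; a null value yields an empty string.
    cursor=$(printf '%s\n' "$body" | jq -r '.next_page // empty')
    [ -n "$cursor" ] || break
  done
}

# Usage: fetch_grouped_pages 2026-09-01 rbac_group_id
```

The `date` and `group_by[]` values are repeated on every request, and the cursor is forwarded unchanged because it is opaque.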

### Example

```bash
curl -G https://api.anthropic.com/v1/organizations/analytics/artifacts \
    -H 'anthropic-version: 2026-10-21' \
    -H "Authorization: Bearer $ANTHROPIC_API_KEY" \
    -d 'date=2026-09-01'
```
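Because data typically lags by a day, a scheduled job might start from yesterday and step back when a date is too recent. This is a rough sketch that assumes GNU `date` and that a too-recent date returns an HTTP error status; the function name `latest_artifact_activity` and the three-day window are hypothetical choices.

```bash
# Hypothetical helper: tries 1, 2, then 3 days ago (UTC) and prints the first success.
latest_artifact_activity() {
  for lag in 1 2 3; do
    # Assumption: GNU date, which accepts relative expressions via -d.
    day=$(date -u -d "$lag days ago" +%Y-%m-%d)
    # Assumption: a too-recent date returns an HTTP error, so -f makes curl exit non-zero.
    if curl -fsS -G https://api.anthropic.com/v1/organizations/analytics/artifacts \
        -H 'anthropic-version: 2026-10-21' \
        -H "Authorization: Bearer $ANTHROPIC_API_KEY" \
        -d "date=$day"; then
      return 0
    fi
    echo "request for $day failed" >&2
  done
  return 1
}

# Usage: latest_artifact_activity > artifacts.json
```

The loop treats every HTTP error alike, including authentication failures, and `-f` discards the error body. Reading the latest available day from that error would avoid the extra requests.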

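#### Response (200)

The sample lists every field with placeholder values. For the ungrouped request above, the grouping fields (`product`, `rbac_group_id`, `rbac_group_name`, `user_id`) are absent and `next_page` is null.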

```json
{
  "data": [
    {
      "artifact_type": "artifact_type",
      "artifacts_created_count": 0,
      "distinct_user_count": 0,
      "is_shared": true,
      "published_artifacts_created_count": 0,
      "product": "product",
      "rbac_group_id": "rbac_group_id",
      "rbac_group_name": "rbac_group_name",
      "user_id": "user_id"
    }
  ],
  "next_page": "next_page"
}
```
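To get a daily total from an ungrouped response, the per-bucket counts can be summed. The sketch below assumes each artifact falls in exactly one (`artifact_type`, `is_shared`) bucket; the function name `sum_field` and the sample rows are hypothetical.

```bash
# Hypothetical helper: sums one integer field across all rows read from stdin.
# The opening quote in the pattern keeps "artifacts_created_count" from also
# matching "published_artifacts_created_count".
sum_field() {
  grep -o "\"$1\": *[0-9][0-9]*" | awk -F: '{ total += $2 } END { print total + 0 }'
}

# Made-up ungrouped response, trimmed to the fields used here.
# Assumption: ungrouped buckets do not overlap, so artifact counts are additive.
sample='{"data": [
  {"artifact_type": "text/markdown", "is_shared": false,
   "artifacts_created_count": 3, "published_artifacts_created_count": 0},
  {"artifact_type": "text/html", "is_shared": true,
   "artifacts_created_count": 2, "published_artifacts_created_count": 1}
], "next_page": null}'

printf '%s\n' "$sample" | sum_field artifacts_created_count            # prints 5
printf '%s\n' "$sample" | sum_field published_artifacts_created_count  # prints 1
```

The same sum would overcount on rows grouped by `rbac_group_id`, since those rows are not an exclusive partition. It would also overcount `distinct_user_count`, because one user can create artifacts in several buckets.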