---
title: Chat
url: https://platform.claude.com/docs/en/api/organization/analytics/apps/chat
---

# Chat

## Chat › Projects

### Get Chat Project Usage

**GET** `/v1/organizations/analytics/apps/chat/projects`

Get per-project activity for a given day or date range, with cursor-based pagination.

Returns activity metrics for each project in the organization, sorted by
project ID. Use `group_by[]` to break projects out per member or per RBAC
group, and `filter[]` to scope results; the parameter descriptions list the
supported dimensions. Available to organizations on a Claude Enterprise
plan. Requires an API key with the `read:analytics` scope.
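
As a minimal sketch of a per-member breakdown, the function below requests one page for one UTC day with `group_by[]=user_id`. The function name `projects_by_member` is hypothetical; the URL and headers are copied from the Example section on this page.

```bash
# Hypothetical helper: one page of per-member project activity for one UTC day.
# Usage: projects_by_member YYYY-MM-DD
projects_by_member() {
  # --get moves the --data-urlencode pairs into the query string.
  curl --silent --show-error --get \
    https://api.anthropic.com/v1/organizations/analytics/apps/chat/projects \
    -H 'anthropic-version: 2026-10-21' \
    -H "Authorization: Bearer $ANTHROPIC_API_KEY" \
    --data-urlencode "date=$1" \
    --data-urlencode 'group_by[]=user_id'
}
```

Swapping `user_id` for `rbac_group_id` should give the per-group breakdown instead.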

#### Query parameters

- `date: optional string`

  The day to get project activity for, as a UTC date in YYYY-MM-DD format. Must be no earlier than 2026-01-01. Data is typically available with a 1-day lag (this varies by query; the error for a too-recent date names the latest available day) and may be revised by a few percent over the following days.

  format: date

- `ending_date: optional string`

  End of the date range (exclusive), as a UTC date in YYYY-MM-DD format; only valid with `starting_date`. Data is typically available with a 1-day lag (this varies by query; the error for a too-recent date names the latest available day), so the latest allowed value is today. When omitted, it defaults to today, resolved once when the first page is served and reused for the rest of the pagination sequence. Must be at most 366 days after `starting_date`.

  format: date

- `"filter[]": optional array of string`

  Filters in the form `dimension:value`, e.g. `filter[]=rbac_group_id:{id}`. Repeat the parameter to combine filters: values within one dimension are ORed, and different dimensions are ANDed. Supported dimensions on this endpoint: `project_id`, `rbac_group_id`, `user_id`. An unsupported dimension returns 400. At most 100 entries.

  Value forms: `project_id` takes a tagged project ID (`claude_proj_...`). `rbac_group_id` takes either the tagged ID (`rbac_group_...`, as emitted in responses and by the spend-limits API) or a bare group UUID, and matches users who held the group at any point during each covered UTC day (time-of-usage attribution). `user_id` takes a tagged user ID (`user_...`), as emitted in responses.

  maxItems: 100

- `"group_by[]": optional array of AnalyticsProjectGroupBy`

  Dimensions to break results out by (e.g. `group_by[]=user_id`). Supported on this endpoint: `rbac_group_id`, `user_id`. An unsupported dimension returns 400. Grouped rows carry the requested dimension values as additional fields and paginate via `next_page`, like ungrouped responses. `rbac_group_id` attributes a user to every group they held at any point during each covered UTC day, so grouped rows are not an exclusive partition and can sum to more than the org-level totals. At most 100 entries.

  maxItems: 100

  - `"rbac_group_id"`

  - `"user_id"`

- `limit: optional number`

  Number of results per page (1-1000, default 100).

  minimum: 1, maximum: 1000

- `order: optional AnalyticsOrder`

  Sort direction: `asc` or `desc`. Applies to `order_by`, or to the endpoint's default sort field when `order_by` is omitted. Defaults to `asc` for the endpoint's default sort field and to `desc` when `order_by` names a metric (a top-N ranking).

  - `"asc"`

  - `"desc"`

- `order_by: optional string`

  Sort field. The only value supported on this endpoint is `project_id`, which is also the default; any other value returns 400. If the request also has `group_by[]` or a filter on `rbac_group_id` or `user_id`, sending `order_by` (or sending `order` without `order_by`) returns 400.

- `page: optional string`

  Opaque cursor from a previous response's `next_page` field.

- `starting_date: optional string`

  Start of a date range (inclusive), as a UTC date in YYYY-MM-DD format. Must be no earlier than 2026-01-01. Use either `date` or `starting_date`, not both.

  Enables rollup mode: one row per entity, aggregated over the whole range. Addable counters are summed across days. A distinct count is never summed where summing could double-count; instead, its range value is recomputed exactly over the window, approximated (typical error under 2%), null, or, for creation-event counts whose per-day values cannot overlap, a per-day sum that is itself exact. Each field's own description says which applies.

  Data is typically available with a 1-day lag (this varies by query; the error for a too-recent date names the latest available day) and may be revised by a few percent over the following days.

  format: date
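
Because `ending_date` is exclusive, covering a given last day means sending the day after it. The sketch below builds the two range parameters from an inclusive pair of dates and checks the 366-day limit. The function name `range_query` is hypothetical, and the date arithmetic assumes GNU `date`.

```bash
# Hypothetical helper: turn an inclusive [first, last] pair into range parameters.
# Assumes GNU date (the -d option with relative offsets).
range_query() {
  local first="$1" last="$2" end days
  # ending_date is exclusive, so it is the day after the last day wanted.
  end=$(date -u -d "$last +1 day" +%F) || return 1
  days=$(( ($(date -u -d "$end" +%s) - $(date -u -d "$first" +%s)) / 86400 ))
  # Reject reversed ranges and ranges longer than 366 days.
  if [ "$days" -lt 1 ] || [ "$days" -gt 366 ]; then
    echo "range must cover 1 to 366 days (got $days)" >&2
    return 1
  fi
  printf 'starting_date=%s&ending_date=%s\n' "$first" "$end"
}

range_query 2026-03-01 2026-03-31
# starting_date=2026-03-01&ending_date=2026-04-01
```

The helper does not check the other bounds (no earlier than 2026-01-01, no later than today); it leaves those to the API.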

#### Headers

- `"anthropic-version": optional string`

  The version of the Claude API you want to use.

  Read more about [versioning and our version history](https://platform.claude.com/docs/en/api/versioning?sdk=http).

#### Returns

- `data: array of AnalyticsProjectActivity`

  - `created_at: string or null`

    Project creation timestamp in RFC 3339 format. Null if the project was deleted before attribution was recorded.

    format: date-time

  - `created_by: AnalyticsUser or null`

    User who created the project. Null if the project was deleted before attribution was recorded, or if the creator's account no longer exists.

    - `type: "user"`

      Object type. Always `user`.

      default: user

    - `id: string`

      Tagged user identifier (e.g. `user_...`).

    - `email_address: string`

      Email address of the user.

  - `distinct_conversation_count: number or null`

    Number of distinct conversations in the project. Null on aggregated rows where a distinct count cannot be computed.

  - `distinct_user_count: number`

    Number of distinct users who used the project on the requested day or, in date-range mode, over the requested window. The range value is recomputed as an exact distinct count over the window, never a sum of per-day values.

  - `message_count: number`

    Number of messages sent in the project on the requested day or, in date-range mode, summed across the days in the requested window.

  - `project_id: string`

    Tagged project identifier (e.g. `claude_proj_...`).

  - `project_name: string`

    Name of the project.

  - `rbac_group_id: optional string or null`

    Tagged RBAC group identifier (`rbac_group_...`), matching the spend-limits API spelling. Present only when the request grouped by `rbac_group_id`.

  - `rbac_group_name: optional string or null`

    Resolved RBAC group display name, alongside `rbac_group_id` when name resolution is available. Null if the group has been deleted or its name could not be resolved; `rbac_group_id` remains the stable key.

  - `user_id: optional string or null`

    Tagged user identifier (e.g. `user_...`). Present only when the request grouped by `user_id`.

- `next_page: string or null`

  Opaque cursor for the next page, or null if there are no more results.
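
To read every page, pass each response's `next_page` value back as `page` until it is null. A minimal sketch follows. The function name `fetch_all_pages` is hypothetical. It resends the other query parameters with every page and reads the cursor with `jq`.

```bash
# Hypothetical helper: print the raw JSON body of every page for one UTC day.
fetch_all_pages() {
  local day="$1" cursor='' body
  while :; do
    # date and limit are resent on every request.
    set -- --data-urlencode "date=$day" --data-urlencode 'limit=1000'
    if [ -n "$cursor" ]; then
      set -- "$@" --data-urlencode "page=$cursor"
    fi
    # --fail makes curl exit non-zero on HTTP errors, which stops the loop.
    body=$(curl --silent --show-error --fail --get \
      https://api.anthropic.com/v1/organizations/analytics/apps/chat/projects \
      -H 'anthropic-version: 2026-10-21' \
      -H "Authorization: Bearer $ANTHROPIC_API_KEY" \
      "$@") || return 1
    printf '%s\n' "$body"
    # A null next_page yields an empty string.
    cursor=$(printf '%s\n' "$body" | jq -r '.next_page // empty')
    [ -n "$cursor" ] || break
  done
}
```

The cursor is passed back unchanged because it is opaque.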

#### Example

```bash
curl https://api.anthropic.com/v1/organizations/analytics/apps/chat/projects \
    -H 'anthropic-version: 2026-10-21' \
    -H "Authorization: Bearer $ANTHROPIC_API_KEY"
```
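
The same request can be scoped with repeated `filter[]` parameters. This sketch asks for activity in either of two projects (OR within `project_id`) by members of one RBAC group (AND across dimensions). The function name `filtered_activity` is hypothetical, and `--fail-with-body` assumes curl 7.76.0 or later.

```bash
# Hypothetical helper: (project A OR project B) AND group, for one UTC day.
# Usage: filtered_activity DAY GROUP_ID PROJECT_A PROJECT_B
filtered_activity() {
  # Assumes curl 7.76.0+: --fail-with-body exits non-zero on a 400
  # but still prints the error body.
  curl --silent --show-error --fail-with-body --get \
    https://api.anthropic.com/v1/organizations/analytics/apps/chat/projects \
    -H 'anthropic-version: 2026-10-21' \
    -H "Authorization: Bearer $ANTHROPIC_API_KEY" \
    --data-urlencode "date=$1" \
    --data-urlencode "filter[]=rbac_group_id:$2" \
    --data-urlencode "filter[]=project_id:$3" \
    --data-urlencode "filter[]=project_id:$4"
}
```

The request deliberately omits `order` and `order_by`, since either one combined with an `rbac_group_id` filter returns 400.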

##### Response (200)

```json
{
  "data": [
    {
      "created_at": "2019-12-27T18:11:19.117Z",
      "created_by": {
        "id": "id",
        "email_address": "email_address",
        "type": "user"
      },
      "distinct_conversation_count": 0,
      "distinct_user_count": 0,
      "message_count": 0,
      "project_id": "project_id",
      "project_name": "project_name",
      "rbac_group_id": "rbac_group_id",
      "rbac_group_name": "rbac_group_name",
      "user_id": "user_id"
    }
  ],
  "next_page": "next_page"
}
```
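
When rows are grouped by `rbac_group_id`, adding up `message_count` can overshoot the org-level total because a user is attributed to every group they held. The sketch below illustrates the arithmetic on made-up input; `compare_totals`, the users, the groups, and the counts are all hypothetical, and it assumes a user's messages count in full toward each of their groups.

```bash
# Hypothetical helper. Input lines: user, message count, comma-separated groups.
# Assumption: a user's messages count in full toward every group they held.
compare_totals() {
  awk '{
    total += $2                          # each message counted once
    grouped += $2 * split($3, g, ",")    # counted once per group held
  }
  END { printf "org=%d grouped=%d\n", total, grouped }'
}

# Made-up data: user_b held two groups, so their 5 messages count twice.
printf '%s\n' 'user_a 10 eng' 'user_b 5 eng,sales' | compare_totals
# org=15 grouped=20
```

For org-level totals, an ungrouped request avoids this overlap.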