---
title: Compliance Settings
url: https://platform.claude.com/docs/en/api/organization/compliance_settings
---

# Compliance Settings

## Get Compliance Settings

**GET** `/v1/organizations/compliance_settings`

Retrieve your organization's Compliance Settings.

Compliance Settings is a singleton resource: each organization has exactly
one, addressed without an identifier. The `state` field reports whether the
Compliance API is enabled. For an organization with a parent organization,
`state` is `enabled` if the Compliance API is enabled for that organization
itself; otherwise it is the state inherited from the parent's configuration.
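
The inheritance rule can be modeled as a small function. This is a minimal sketch of the described behavior, not the server's implementation; `effective_state` is a hypothetical name, and treating an omitted parent argument as "no parent organization" is an assumption of the sketch.

```bash
# Hypothetical model of the inheritance rule; not part of the API.
# Usage: effective_state OWN_STATE [PARENT_STATE]
# Assumption: an omitted PARENT_STATE means there is no parent organization.
effective_state() {
  local own="$1" parent="${2:-}"
  if [ "$own" = "enabled" ] || [ -z "$parent" ]; then
    # Enabled on its own, or nothing to inherit from.
    echo "$own"
  else
    # Otherwise fall back to the parent's state.
    echo "$parent"
  fi
}

effective_state disabled enabled    # enabled (inherited from the parent)
effective_state enabled disabled    # enabled (on for the organization itself)
effective_state disabled disabled   # disabled
effective_state disabled            # disabled (no parent)
```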

### Headers

- `"anthropic-version": optional string`

  The version of the Claude API you want to use.

  See [versioning and version history](https://platform.claude.com/docs/en/api/versioning?sdk=http) for details.

### Returns

- `OrganizationComplianceSettings object`

  - `type: "compliance_settings"`

    default: compliance_settings

  - `state: ComplianceSettingsState`

    Whether the Compliance API is enabled for this organization.

    - `ComplianceSettingsStateEnabled object`

      - `type: "enabled"`

        default: enabled

    - `ComplianceSettingsStateDisabled object`

      - `type: "disabled"`

        default: disabled

### Example

```bash
curl https://api.anthropic.com/v1/organizations/compliance_settings \
    -H 'anthropic-version: 2026-10-21' \
    -H "Authorization: Bearer $ANTHROPIC_API_KEY"
```

#### Response (200)

```json
{
  "state": {
    "type": "enabled"
  },
  "type": "compliance_settings"
}
```
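
Scripts usually need only the nested `state.type` value, which is distinct from the top-level `type` field. A minimal sketch that extracts it with standard shell tools follows; `get_compliance_state` is a hypothetical helper, and it assumes the `state` object contains only the `type` field.

```bash
# Hypothetical helper: prints "enabled" or "disabled", or returns 1 on failure.
get_compliance_state() {
  local body
  # --fail makes curl exit non-zero on HTTP 400 and above.
  body=$(curl --silent --show-error --fail \
      https://api.anthropic.com/v1/organizations/compliance_settings \
      -H 'anthropic-version: 2026-10-21' \
      -H "Authorization: Bearer $ANTHROPIC_API_KEY") || return 1

  # Strip whitespace so pretty-printed and compact JSON match the same pattern.
  # Assumption: the "state" object holds only the "type" field.
  case "$(printf '%s' "$body" | tr -d ' \t\r\n')" in
    *'"state":{"type":"enabled"}'*) echo "enabled" ;;
    *'"state":{"type":"disabled"}'*) echo "disabled" ;;
    *)
      printf 'unexpected response: %s\n' "$body" >&2
      return 1
      ;;
  esac
}
```

Call it as `state=$(get_compliance_state)`. Where `jq` is available, piping the body through `jq -r '.state.type'` is more robust than pattern matching.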

### Example (Claude Platform on AWS)

```bash
# --aws-sigv4 signs the request with AWS Signature Version 4 (curl 7.75.0 or later).
curl "https://aws-external-anthropic.${AWS_REGION}.api.aws/v1/organizations/compliance_settings" \
    -H 'anthropic-version: 2026-10-21' \
    --aws-sigv4 "aws:amz:$AWS_REGION:aws-external-anthropic" \
    --user "$AWS_ACCESS_KEY_ID:$AWS_SECRET_ACCESS_KEY" \
    -H "x-amz-security-token: $AWS_SESSION_TOKEN" \
    -H "anthropic-workspace-id: $ANTHROPIC_AWS_WORKSPACE_ID"
```
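
A session token accompanies temporary AWS credentials only. One way to support both credential types is to send `x-amz-security-token` only when `AWS_SESSION_TOKEN` is set. In this sketch, `aws_compliance_request` is a hypothetical wrapper, and it assumes the endpoint accepts long-term credentials without that header.

```bash
# Hypothetical wrapper around the signed request; extra arguments go to curl.
aws_compliance_request() {
  # Assumption: the token header can be omitted for long-term credentials.
  if [ -n "${AWS_SESSION_TOKEN:-}" ]; then
    set -- "$@" -H "x-amz-security-token: $AWS_SESSION_TOKEN"
  fi

  curl --silent --show-error --fail \
      "https://aws-external-anthropic.${AWS_REGION}.api.aws/v1/organizations/compliance_settings" \
      -H 'anthropic-version: 2026-10-21' \
      --aws-sigv4 "aws:amz:${AWS_REGION}:aws-external-anthropic" \
      --user "${AWS_ACCESS_KEY_ID}:${AWS_SECRET_ACCESS_KEY}" \
      -H "anthropic-workspace-id: ${ANTHROPIC_AWS_WORKSPACE_ID}" \
      "$@"
}
```

With no arguments, `aws_compliance_request` sends the GET request. Passing `-H 'Content-Type: application/json' -d '{"state": {"type": "enabled"}}'` turns it into an update, because `-d` makes curl send a POST.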

## Update Compliance Settings

**POST** `/v1/organizations/compliance_settings`

Update your organization's Compliance Settings.

Setting `state` to `enabled` turns on the Compliance API and starts
capturing organization activity events. Setting it to `disabled` turns off
the API and stops capturing those events. Access Transparency events are an
exception: they are still captured while the Compliance API is disabled, and
the Compliance API activity feed returns them once the API is enabled again.
The `state` field reports whether the Compliance API is enabled.
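
The capture rules reduce to a single condition, sketched here as a model of the described behavior. The `is_captured` function and the `activity` and `access_transparency` labels are hypothetical names, not API values.

```bash
# Hypothetical model; the event-kind labels are illustrative, not API values.
# Usage: is_captured STATE EVENT_KIND (exit status 0 means captured)
is_captured() {
  # Everything is captured while enabled; Access Transparency events always are.
  [ "$1" = "enabled" ] || [ "$2" = "access_transparency" ]
}

# Print the outcome for every state and event-kind combination.
for state in enabled disabled; do
  for kind in activity access_transparency; do
    if is_captured "$state" "$kind"; then
      result="captured"
    else
      result="not captured"
    fi
    printf '%s, %s: %s\n' "$state" "$kind" "$result"
  done
done
```

Only `disabled, activity` prints `not captured`, so disabling the API leaves a gap in ordinary activity events but not in Access Transparency events.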

Updates are idempotent: a request that sets `state` to its current value
succeeds and leaves the resource unchanged. Automated provisioning never
disables Compliance Settings.
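
Because repeating a request with the same value changes nothing, a setup script can enable the API without reading the current state first and can retry safely. A minimal sketch, where `ensure_compliance_enabled` is a hypothetical helper and the retry count of 3 is an arbitrary choice:

```bash
# Hypothetical helper: succeeds whether or not the API is already enabled.
ensure_compliance_enabled() {
  # --retry repeats the request on transient failures such as timeouts
  # or HTTP 429 and 503. The count of 3 is an arbitrary assumption.
  curl --silent --show-error --fail --retry 3 --output /dev/null \
      https://api.anthropic.com/v1/organizations/compliance_settings \
      -H 'Content-Type: application/json' \
      -H 'anthropic-version: 2026-10-21' \
      -H "Authorization: Bearer $ANTHROPIC_API_KEY" \
      -d '{"state": {"type": "enabled"}}'
}
```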

A `disabled` request that would turn the Compliance API off can be refused
with a 400 error (`error_code` `compliance_api_in_use`) if the organization
has a feature that requires it. The error message says which feature.
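
A client can tell this refusal apart from other failures by checking both the status code and the body. A minimal sketch follows; `disable_compliance_api` and its exit codes (0 for success, 2 for the refusal, 1 for anything else) are hypothetical conventions.

```bash
# Hypothetical helper. Exit codes are assumptions of this sketch:
# 0 = disabled, 2 = refused (compliance_api_in_use), 1 = any other failure.
disable_compliance_api() {
  local response http_code body
  # --write-out appends the HTTP status code on its own final line.
  response=$(curl --silent --show-error --write-out '\n%{http_code}' \
      https://api.anthropic.com/v1/organizations/compliance_settings \
      -H 'Content-Type: application/json' \
      -H 'anthropic-version: 2026-10-21' \
      -H "Authorization: Bearer $ANTHROPIC_API_KEY" \
      -d '{"state": {"type": "disabled"}}') || return 1

  http_code=$(printf '%s\n' "$response" | tail -n 1)  # last line
  body=$(printf '%s\n' "$response" | sed '$d')        # everything before it

  if [ "$http_code" = "200" ]; then
    echo "disabled"
    return 0
  fi

  if [ "$http_code" = "400" ] &&
      printf '%s' "$body" | grep -q '"compliance_api_in_use"'; then
    # Print the whole body, since its message names the blocking feature.
    printf 'refused: %s\n' "$body" >&2
    return 2
  fi

  printf 'HTTP %s: %s\n' "$http_code" "$body" >&2
  return 1
}
```

The sketch omits `--fail` on purpose, because that flag discards the response body that carries the error code.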

### Headers

- `"anthropic-version": optional string`

  The version of the Claude API you want to use.

  See [versioning and version history](https://platform.claude.com/docs/en/api/versioning?sdk=http) for details.

### Body parameters

- `state: ComplianceSettingsStateParam`

  The desired state. Accepts the string shorthand `"enabled"` or `"disabled"` in place of the object form. The response always uses the canonical object form.

  - `ComplianceSettingsStateEnabledParam object`

    - `type: "enabled"`

  - `ComplianceSettingsStateDisabledParam object`

    - `type: "disabled"`
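
With the string shorthand, `{"state": "enabled"}` is equivalent to `{"state": {"type": "enabled"}}`, which simplifies building the body from a variable. A minimal sketch, assuming a hypothetical `set_compliance_state` helper that validates its argument locally before sending:

```bash
# Hypothetical helper. Usage: set_compliance_state enabled|disabled
set_compliance_state() {
  # Reject anything other than the two documented values before sending.
  case "${1:-}" in
    enabled | disabled) ;;
    *)
      echo "state must be 'enabled' or 'disabled'" >&2
      return 2
      ;;
  esac

  # String shorthand: "state" is a plain string instead of {"type": ...}.
  curl --silent --show-error --fail \
      https://api.anthropic.com/v1/organizations/compliance_settings \
      -H 'Content-Type: application/json' \
      -H 'anthropic-version: 2026-10-21' \
      -H "Authorization: Bearer $ANTHROPIC_API_KEY" \
      -d "{\"state\": \"$1\"}"
}
```

Code that parses the response should still read `state.type`, regardless of which form the request used.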

### Returns

- `OrganizationComplianceSettings object`

  - `type: "compliance_settings"`

    default: compliance_settings

  - `state: ComplianceSettingsState`

    Whether the Compliance API is enabled for this organization.

    - `ComplianceSettingsStateEnabled object`

      - `type: "enabled"`

        default: enabled

    - `ComplianceSettingsStateDisabled object`

      - `type: "disabled"`

        default: disabled

### Errors

Any method can also return the general [HTTP errors](https://platform.claude.com/docs/en/api/errors?sdk=http).

Each code below is the value of `error.details.error_code` in the response body.

- `compliance_api_in_use` (HTTP status 400)

  The Compliance API can't be disabled because the organization has a feature that requires it. The error message says which feature. For help, contact Anthropic support.

- `sandbox_egress_restricted` (HTTP status 403)

  The request came from a Claude sandbox with restricted network access, and such sandboxes can't make this request. Send it from outside the sandbox, or from a sandbox with unrestricted network access.
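
These codes let a client branch on the cause of a failure instead of parsing the message text. A minimal sketch, where `explain_error` is a hypothetical helper and the sample body is trimmed to the `error.details.error_code` path (a real response may include other fields):

```bash
# Hypothetical helper: reads an error body on stdin and prints a next step.
explain_error() {
  local code
  # Join lines, then capture the "error_code" value.
  # Assumption: the key appears once in the body.
  code=$(tr -d '\r\n' |
      sed -n 's/.*"error_code"[[:space:]]*:[[:space:]]*"\([^"]*\)".*/\1/p')

  case "$code" in
    compliance_api_in_use)
      echo "A feature requires the Compliance API; see the error message." ;;
    sandbox_egress_restricted)
      echo "Resend from outside the restricted sandbox." ;;
    *)
      echo "See the general HTTP errors reference." ;;
  esac
}

# Trimmed, illustrative body containing only the documented path.
printf '%s' '{"error": {"details": {"error_code": "sandbox_egress_restricted"}}}' |
    explain_error
# Resend from outside the restricted sandbox.
```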

### Example

```bash
# Passing -d makes curl send a POST request.
curl https://api.anthropic.com/v1/organizations/compliance_settings \
    -H 'Content-Type: application/json' \
    -H 'anthropic-version: 2026-10-21' \
    -H "Authorization: Bearer $ANTHROPIC_API_KEY" \
    -d '{
          "state": {
            "type": "enabled"
          }
        }'
```

#### Response (200)

```json
{
  "state": {
    "type": "enabled"
  },
  "type": "compliance_settings"
}
```

### Example (Claude Platform on AWS)

```bash
# --aws-sigv4 signs the request with AWS Signature Version 4 (curl 7.75.0 or later).
curl "https://aws-external-anthropic.${AWS_REGION}.api.aws/v1/organizations/compliance_settings" \
    -H 'Content-Type: application/json' \
    -H 'anthropic-version: 2026-10-21' \
    --aws-sigv4 "aws:amz:$AWS_REGION:aws-external-anthropic" \
    --user "$AWS_ACCESS_KEY_ID:$AWS_SECRET_ACCESS_KEY" \
    -H "x-amz-security-token: $AWS_SESSION_TOKEN" \
    -H "anthropic-workspace-id: $ANTHROPIC_AWS_WORKSPACE_ID" \
    -d '{
          "state": {
            "type": "enabled"
          }
        }'
```

## Domain types

### Compliance API In Use Error Details

- `ComplianceAPIInUseErrorDetails object`

  - `error_code: "compliance_api_in_use"`

### Compliance Settings State

- `ComplianceSettingsState = ComplianceSettingsStateEnabled or ComplianceSettingsStateDisabled`

  - `ComplianceSettingsStateEnabled object`

    - `type: "enabled"`

      default: enabled

  - `ComplianceSettingsStateDisabled object`

    - `type: "disabled"`

      default: disabled

### Compliance Settings State Disabled

- `ComplianceSettingsStateDisabled object`

  - `type: "disabled"`

    default: disabled

### Compliance Settings State Disabled Param

- `ComplianceSettingsStateDisabledParam object`

  - `type: "disabled"`

### Compliance Settings State Enabled

- `ComplianceSettingsStateEnabled object`

  - `type: "enabled"`

    default: enabled

### Compliance Settings State Enabled Param

- `ComplianceSettingsStateEnabledParam object`

  - `type: "enabled"`

### Compliance Settings State Param

- `ComplianceSettingsStateParam = ComplianceSettingsStateEnabledParam or ComplianceSettingsStateDisabledParam`

  - `ComplianceSettingsStateEnabledParam object`

    - `type: "enabled"`

  - `ComplianceSettingsStateDisabledParam object`

    - `type: "disabled"`

### Organization Compliance Settings

- `OrganizationComplianceSettings object`

  - `type: "compliance_settings"`

    default: compliance_settings

  - `state: ComplianceSettingsState`

    Whether the Compliance API is enabled for this organization.

    - `ComplianceSettingsStateEnabled object`

      - `type: "enabled"`

        default: enabled

    - `ComplianceSettingsStateDisabled object`

      - `type: "disabled"`

        default: disabled

## Errors

### compliance_api_in_use

HTTP status 400

- `error_code: "compliance_api_in_use"`

  The Compliance API can't be disabled because the organization has a feature that requires it. The error message says which feature. For help, contact Anthropic support.

  - `details: ComplianceAPIInUseErrorDetails`

    - `error_code: "compliance_api_in_use"`