---
title: Connectors
url: https://platform.claude.com/docs/en/api/organization/analytics/connectors
---

# Connectors

## Get Connector Usage

**GET** `/v1/organizations/analytics/connectors`

Get per-connector usage for a single day or a date range, with cursor-based pagination.

Returns connector usage metrics for the organization, sorted by connector
name by default. Connector names from different sources are normalized to
one form: for example, "Atlassian MCP server" and "mcp-atlassian" both
appear as "atlassian". Use `group_by[]` to break usage out per member, per
RBAC group, or per product surface, and `filter[]` to scope results; the
parameter descriptions list the supported dimensions. Available to
organizations on a Claude Enterprise plan. Requires an API key with the
`read:analytics` scope.
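
The following is a minimal sketch of combining `group_by[]` and `filter[]` in one request. The `connectors_url` helper, the date, and the connector names are hypothetical; the path, parameter names, and headers come from this page. The helper encodes only the characters these sample values need, so it is not a general URL encoder.

```bash
# Hypothetical helper: joins key=value pairs into a request URL.
# Assumption: only "[]", ":" and spaces need percent-encoding in these values.
connectors_url() {
  local query='' pair
  for pair in "$@"; do
    pair=${pair//\[\]/%5B%5D}
    pair=${pair//:/%3A}
    pair="${pair// /%20}"
    query+="${query:+&}${pair}"
  done
  printf 'https://api.anthropic.com/v1/organizations/analytics/connectors?%s\n' "$query"
}

# Two filters on the same dimension are ORed: atlassian or github,
# with results broken out by product. The date is a placeholder.
url=$(connectors_url \
  'date=2026-06-10' \
  'group_by[]=product' \
  'filter[]=connector_name:atlassian' \
  'filter[]=connector_name:github')
echo "$url"

# Send the request only when a key is configured.
if [ -n "${ANTHROPIC_API_KEY:-}" ]; then
  curl -sS "$url" \
    -H 'anthropic-version: 2026-10-21' \
    -H "Authorization: Bearer $ANTHROPIC_API_KEY"
fi
```

Encoding the brackets also keeps curl from treating `[]` in the URL as a globbing pattern.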

### Query parameters

- `date: optional string`

  UTC date in YYYY-MM-DD format. The day to get connector usage for. Data is typically available with a 1-day lag (varies by query; the error for a too-recent date names the latest available day) and may be revised by a few percent over the following days. No earlier than 2026-01-01.

  format: date

- `ending_date: optional string`

  UTC date in YYYY-MM-DD format. End of the date range (exclusive); only valid with `starting_date`. Data is typically available with a 1-day lag (varies by query; the error for a too-recent date names the latest available day), so this can be at most today. When omitted, it defaults to today, resolved once when the first page is served and reused for the rest of the pagination sequence. At most 366 days after `starting_date`.

  format: date

- `"filter[]": optional array of string`

  Filters as `dimension:value`, e.g. `filter[]=rbac_group_id:{id}`. Repeat the parameter to combine filters: entries for the same dimension are ORed, and entries for different dimensions are ANDed. Supported dimensions on this endpoint: `connector_name`, `product`, `rbac_group_id`, `user_id`. An unsupported dimension returns 400. At most 100 entries.

  `connector_name` matches case-insensitively. A display name such as 'GitHub MCP' also matches its normalized stored form ('github'), and for rows whose `connector_name` is an opaque connector id, the connector's display name (`connector_display_name`) also matches.

  `product` is one of `chat_cowork_unified`, `chat`, `claude_code`, `cowork`, or `office_agent`. `chat_cowork_unified` is accepted only where Chat and Cowork unified is available.

  `rbac_group_id` takes the tagged id (`rbac_group_...`, as emitted in responses and by the spend-limits API) or a bare group UUID, and matches users who held the group at any point during each covered UTC day (time-of-usage attribution).

  `user_id` takes a tagged user id (`user_...`), as emitted in responses.

  maxItems: 100

- `"group_by[]": optional array of AnalyticsConnectorGroupBy`

  Dimensions to break results out by (e.g. `group_by[]=user_id`). Supported on this endpoint: `product`, `rbac_group_id`, `user_id`. Grouped rows carry the requested dimension values as additional fields and paginate like ungrouped responses via `next_page`; an unsupported dimension returns 400. `rbac_group_id` attributes a user to every group they held at any point during each covered UTC day, so grouped rows are not an exclusive partition and can sum above org-level totals. At most 100 entries.

  maxItems: 100

  - `"product"`

  - `"rbac_group_id"`

  - `"user_id"`

- `limit: optional number`

  Number of results per page (1-1000, default 100).

  minimum: 1, maximum: 1000

- `order: optional AnalyticsOrder`

  Sort direction: `asc` or `desc`. Applies to `order_by`, or to the endpoint's default sort field when `order_by` is omitted. Defaults to `asc` for the default sort field and to `desc` when `order_by` names a metric (a top-N ranking).

  - `"asc"`

  - `"desc"`

- `order_by: optional string`

  Sort field. Supported on this endpoint: `connector_name`, `distinct_user_count`, `read_call_count`, `unclassified_call_count`, `write_call_count`. An unsupported value returns 400. The default is `connector_name`. Sending `connector_name` explicitly, or sending `order` without `order_by`, returns 400 if the request also has `group_by[]` or a filter on `product`, `rbac_group_id`, or `user_id`. Sorting by `read_call_count`, `write_call_count`, or `unclassified_call_count` returns 400 when the requested dates include a day before 2026-05-29.

- `page: optional string`

  Opaque cursor from a previous response's `next_page` field.

- `starting_date: optional string`

  UTC date in YYYY-MM-DD format. Start of a date range (inclusive). Use either `date` or `starting_date`, not both. Data is typically available with a 1-day lag (varies by query; the error for a too-recent date names the latest available day) and may be revised by a few percent over the following days. No earlier than 2026-01-01.

  Enables rollup mode: one row per entity, aggregated over the whole range. Addable counters are summed across days. A distinct count is never summed where summing could double-count; its range value is instead recomputed exactly over the window, approximated with typical error under 2%, or null. Creation-event counts are the exception: their per-day values cannot overlap, so their per-day sum is itself exact. Each field's own description says which rule applies.

  format: date
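
Several of the date and sort constraints above can be checked before a request is sent. This is a rough client-side sketch: `check_request` and its messages are hypothetical, it covers only a subset of the rules (not the 366-day limit, the data lag, or the grouping restrictions), and the server's response remains authoritative.

```bash
# Hypothetical pre-flight check. Pass '' for any parameter you omit.
# Usage: check_request DATE STARTING_DATE ENDING_DATE ORDER_BY
check_request() {
  local date=$1 start=$2 end=$3 order_by=$4
  local first=${date:-$start}  # earliest day the request covers

  if [[ -n $date && -n $start ]]; then
    echo 'use date or starting_date, not both'; return 1
  fi
  if [[ -n $end && -z $start ]]; then
    echo 'ending_date requires starting_date'; return 1
  fi
  # YYYY-MM-DD strings sort chronologically, so string comparison suffices.
  if [[ -n $first && $first < 2026-01-01 ]]; then
    echo 'no data before 2026-01-01'; return 1
  fi
  case $order_by in
    read_call_count | write_call_count | unclassified_call_count)
      if [[ -n $first && $first < 2026-05-29 ]]; then
        echo 'call-count sort needs dates from 2026-05-29'; return 1
      fi
      ;;
  esac
  echo ok
}

check_request 2026-06-10 '' '' write_call_count                 # ok
check_request '' 2026-05-01 2026-06-01 read_call_count || true  # call-count sort needs dates from 2026-05-29
```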

### Headers

- `"anthropic-version": optional string`

  The version of the Claude API you want to use.

  Read more about [versioning and our version history](https://platform.claude.com/docs/en/api/versioning?sdk=http).

### Returns

- `data: array of AnalyticsConnectorActivity`

  - `chat_metrics: AnalyticsConnectorChatMetrics`

    Claude.ai activity metrics for a single connector on a given day.

    - `distinct_conversation_connector_used_count: number or null`

      Number of distinct conversations in which the connector was used. Approximate (typical error <2%) in date-range mode. Null on aggregated rows where a distinct count cannot be computed.

  - `claude_code_metrics: AnalyticsConnectorClaudeCodeMetrics`

    Claude Code activity metrics for a single connector on a given day.

    - `distinct_session_connector_used_count: number or null`

      Number of distinct Claude Code sessions in which the connector was used. Approximate (typical error <2%) in date-range mode. Null on aggregated rows where a distinct count cannot be computed.

  - `connector_display_name: string or null`

    Human-readable display name for rows whose `connector_name` is an opaque connector id rather than a readable name, resolved at request time from the organization's connectors (including connectors that have since been removed). `connector_name` remains the row's stable key for sorting and pagination, and `filter[]=connector_name:{value}` also matches these rows by display name. Display names are not unique, and the same connector's claude.ai usage can appear under a separate row with a readable `connector_name`. Null when `connector_name` is already a readable name, when the id cannot be resolved to one of the organization's connectors, or when display-name resolution is not enabled for this organization.

  - `connector_name: string`

    Name of the connector. Some rows carry an opaque connector id here instead of a readable name; `connector_display_name` holds the resolved name for those rows.

  - `cowork_metrics: AnalyticsConnectorCoworkMetrics`

    Cowork activity metrics for a single connector on a given day.

    - `distinct_session_connector_used_count: number or null`

      Number of distinct Cowork sessions in which the connector was used. Approximate (typical error <2%) in date-range mode. Null on aggregated rows where a distinct count cannot be computed.

  - `distinct_user_count: number`

    Number of distinct users who used the connector on the requested day or, in date-range mode, over the requested window. The date-range value is recomputed as an exact distinct count over the window, never a sum of per-day values.

  - `individual_auth_distinct_user_count: number or null`

    Number of distinct users whose use of this connector on the requested day ran on their own individual credential, connected through their own consent flow. Companion bucket to `managed_auth_distinct_user_count`, whose description gives the measurement, attribution, and null rules for both fields. Users whose requests used no stored credential count in neither bucket.

  - `managed_auth_distinct_user_count: number or null`

    Number of distinct users whose use of this connector on the requested day ran on Enterprise Managed Auth (an organization-managed credential provisioned through the organization's identity provider), read from the token record each request used.

    Null, never 0, when managed-auth reporting is not enabled for the organization; when the value cannot be attributed to the row; when no credentialed requests and no managed-token mint events (a managed credential being provisioned for a user's use of the connector) were observed that day; or when the day predates 2026-07-01, the first day the backing data exists (forward-only data, no backfill).

    When credentialed requests or mint events were observed and attributed, both managed-auth fields populate, reporting 0 for a bucket with no users. The two counts are independent, not a partition: a user whose requests that day used both kinds of credential counts in both. Mint events carry user attribution but not surface attribution, so they count as observed auth activity on `user_id` and `rbac_group_id` cuts (attributed to the user the credential was provisioned for) but never on a cut that references `product` (group or filter).

    Date-range rollup mode (`starting_date`/`ending_date`) computes both fields exactly over the window, as distinct users with at least one qualifying day, when the whole window starts on or after 2026-07-01. The null-versus-0 and mint-event rules then apply to the window in place of the day. A range starting earlier reports every managed-auth field as null, never a partial-window value.

  - `office_metrics: AnalyticsConnectorOfficeMetrics`

    Office Agent activity metrics for a single connector on a given day, broken out by Office product.

    - `excel: AnalyticsConnectorOfficeProductMetrics`

      Office Agent activity metrics for a single connector on a given day within one Office product.

      - `distinct_session_connector_used_count: number or null`

        Number of distinct Office Agent sessions in which the connector was used. Approximate (typical error <2%) in date-range mode. Null on aggregated rows where a distinct count cannot be computed.

    - `outlook: AnalyticsConnectorOfficeProductMetrics`

      Office Agent activity metrics for a single connector on a given day within one Office product.

    - `powerpoint: AnalyticsConnectorOfficeProductMetrics`

      Office Agent activity metrics for a single connector on a given day within one Office product.

    - `word: AnalyticsConnectorOfficeProductMetrics`

      Office Agent activity metrics for a single connector on a given day within one Office product.

  - `read_call_count: number or null`

    Number of connector tool calls on the requested day whose trusted read-only annotation marked them read-only. Call count, not distinct users. Every call recorded on a classified surface lands in exactly one of `read_call_count`, `write_call_count`, or `unclassified_call_count`, so the three sum to the day's classified calls.

    Classification is forward-only per surface: claude.ai from 2026-06-01, Claude Code from 2026-05-30, Claude in Office from 2026-05-29, Cowork from 2026-06-02 (calls from Cowork clients predating annotation forwarding land in `unclassified_call_count`). Null, never 0, when the value cannot be stated: the read/write split is not enabled for this organization, or the day predates 2026-05-29.

    For a date-range total, sum the per-day values, but treat a window that extends before 2026-05-29 as null rather than summing only its covered days. Date-range rollup mode (`starting_date`/`ending_date`) applies both rules server-side.

  - `unclassified_call_count: number or null`

    Number of connector tool calls on the requested day with no trusted read-only annotation. The annotation is optional in the MCP spec and is discarded when connector access controls are active, so unclassified calls are common. Compare this field with the other two buckets to see how much of the day's classified activity the read/write split actually covers. Call count, not distinct users. One of the three call-classification buckets; see `read_call_count` for the per-surface data-start dates, null conditions, and date-range guidance.

  - `write_call_count: number or null`

    Number of connector tool calls on the requested day whose trusted read-only annotation marked them not read-only. Call count, not distinct users. One of the three call-classification buckets; see `read_call_count` for the per-surface data-start dates, null conditions, and date-range guidance.

  - `chat_cowork_unified_metrics: optional AnalyticsConnectorChatCoworkUnifiedMetrics or null`

    Connector use recorded while members had Chat and Cowork unified (Cowork's features inside claude.ai chat) turned on, split into chat conversations and Cowork sessions. A count is null in date-range mode where it cannot be computed. Omitted from the response where Chat and Cowork unified is not available.

    - `chat: AnalyticsConnectorChatCoworkUnifiedChatMetrics`

      A connector's use in chat conversations recorded while members had
      Chat and Cowork unified turned on.

      - `distinct_conversation_connector_used_count: number or null`

        Same measure as `chat_metrics.distinct_conversation_connector_used_count`, for activity recorded while members had Chat and Cowork unified turned on. Approximate (typical error <2%) in date-range mode. Null on aggregated rows where a distinct count cannot be computed.

    - `sessions: AnalyticsConnectorChatCoworkUnifiedSessionsMetrics`

      A connector's use in Cowork sessions recorded while members had
      Chat and Cowork unified turned on.

      - `distinct_session_connector_used_count: number or null`

        Same measure as `cowork_metrics.distinct_session_connector_used_count`, for activity recorded while members had Chat and Cowork unified turned on. Approximate (typical error <2%) in date-range mode. Null on aggregated rows where a distinct count cannot be computed.

  - `product: optional string or null`

    Product that produced this row's activity: one of `chat`, `claude_code`, `cowork`, `office_agent`, or `chat_cowork_unified` (Chat and Cowork unified). Present only when the request grouped by `product`. These are the canonical Cost & Usage product names; an `office_agent` row's per-surface breakdown is in its `office_metrics`.

    Other endpoints support a subset of these values. On `/plugins`, only `cowork`, `claude_code`, and `chat_cowork_unified` occur (the only surfaces with plugin attribution). On `/artifacts`, only `chat`, `claude_code`, `cowork`, and `chat_cowork_unified` occur (the surfaces that create artifacts). `/apps/chat/projects` does not support the product dimension and rejects a `product` entry in `group_by[]` or `filter[]`.

  - `rbac_group_id: optional string or null`

    Tagged RBAC group identifier (`rbac_group_...`), matching the spend-limits API spelling. Present only when the request grouped by `rbac_group_id`.

  - `rbac_group_name: optional string or null`

    Resolved RBAC group display name, alongside `rbac_group_id` when name resolution is available. Null if the group has been deleted or its name could not be resolved; `rbac_group_id` remains the stable key.

  - `user_id: optional string or null`

    Tagged user identifier (e.g. `user_...`). Present only when the request grouped by `user_id`.

- `next_page: string or null`

  Opaque cursor for the next page, or null if there are no more results.
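
If you assemble a date-range total for `read_call_count`, `write_call_count`, or `unclassified_call_count` from single-day responses, the summing rule might look like this sketch. The `range_total` helper and its "day value" input format are hypothetical, and treating any null day as making the whole total null is an assumption that extends the documented 2026-05-29 rule.

```bash
# Hypothetical helper: reads "YYYY-MM-DD value" lines on stdin and prints
# the range total, or "null" when the total cannot be stated.
range_total() {
  local day value total=0
  while read -r day value; do
    # Documented: a window reaching before 2026-05-29 is null.
    # Assumption: a single null day also makes the whole total null.
    if [[ $day < 2026-05-29 || $value == null ]]; then
      echo null
      return
    fi
    total=$((total + value))
  done
  echo "$total"
}

range_total <<< $'2026-06-03 4\n2026-06-04 6'     # 10
range_total <<< $'2026-05-28 null\n2026-05-29 6'  # null
```

Summing is valid here because these fields count calls. It would double-count the `distinct_*` fields, so use rollup mode for those.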

### Example

```bash
curl https://api.anthropic.com/v1/organizations/analytics/connectors \
    -H 'anthropic-version: 2026-10-21' \
    -H "Authorization: Bearer $ANTHROPIC_API_KEY"
```
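
To read every page, pass each response's `next_page` back as `page` until it is null. A minimal sketch, assuming the same query parameters are resent with every page and that the cursor contains no escaped quotes; `fetch_page`, `fetch_all`, and the date are hypothetical.

```bash
# Hypothetical helper: fetches one page; $1 is the cursor ('' for the first page).
fetch_page() {
  # Assumption: the original parameters are resent unchanged on every page.
  local args=(--data-urlencode 'date=2026-06-10' --data-urlencode 'limit=100')
  if [ -n "$1" ]; then
    args+=(--data-urlencode "page=$1")
  fi
  curl -sS --fail -G https://api.anthropic.com/v1/organizations/analytics/connectors \
    "${args[@]}" \
    -H 'anthropic-version: 2026-10-21' \
    -H "Authorization: Bearer $ANTHROPIC_API_KEY"
}

# Hypothetical helper: prints each response body until next_page is null.
fetch_all() {
  local cursor='' body
  while :; do
    body=$(fetch_page "$cursor") || return 1
    printf '%s\n' "$body"
    # A null next_page has no quotes, so the pattern yields an empty string.
    cursor=$(printf '%s\n' "$body" | sed -n 's/.*"next_page": *"\([^"]*\)".*/\1/p')
    [ -n "$cursor" ] || break
  done
}

# Run only when a key is configured.
if [ -n "${ANTHROPIC_API_KEY:-}" ]; then
  fetch_all
fi
```

The `sed` extraction keeps the sketch dependency-free; a real JSON parser such as `jq` is the more robust choice.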

#### Response (200)

```json
{
  "data": [
    {
      "chat_metrics": {
        "distinct_conversation_connector_used_count": 0
      },
      "claude_code_metrics": {
        "distinct_session_connector_used_count": 0
      },
      "connector_display_name": "connector_display_name",
      "connector_name": "connector_name",
      "cowork_metrics": {
        "distinct_session_connector_used_count": 0
      },
      "distinct_user_count": 0,
      "individual_auth_distinct_user_count": 0,
      "managed_auth_distinct_user_count": 0,
      "office_metrics": {
        "excel": {
          "distinct_session_connector_used_count": 0
        },
        "outlook": {
          "distinct_session_connector_used_count": 0
        },
        "powerpoint": {
          "distinct_session_connector_used_count": 0
        },
        "word": {
          "distinct_session_connector_used_count": 0
        }
      },
      "read_call_count": 0,
      "unclassified_call_count": 0,
      "write_call_count": 0,
      "chat_cowork_unified_metrics": {
        "chat": {
          "distinct_conversation_connector_used_count": 0
        },
        "sessions": {
          "distinct_session_connector_used_count": 0
        }
      },
      "product": "product",
      "rbac_group_id": "rbac_group_id",
      "rbac_group_name": "rbac_group_name",
      "user_id": "user_id"
    }
  ],
  "next_page": "next_page"
}
```
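
One way to summarize a row from this response is to prefer `connector_display_name` as the label when it is set and to report the share of calls the read/write split covers. In this sketch, `summarize_row`, the coverage percentage, and the sample values are hypothetical, and the field values are assumed to have been extracted from the JSON already.

```bash
# Hypothetical helper. Pass JSON nulls as the literal string "null".
# Usage: summarize_row NAME DISPLAY_NAME READ WRITE UNCLASSIFIED
summarize_row() {
  local name=$1 display=$2 reads=$3 writes=$4 unclassified=$5
  local label=$name total

  # Display names are for presentation only; connector_name stays the key.
  if [[ $display != null ]]; then
    label=$display
  fi

  # Keep null distinct from 0: null means the split cannot be stated.
  if [[ $reads == null || $writes == null || $unclassified == null ]]; then
    printf '%s coverage=null\n' "$label"
    return
  fi

  total=$((reads + writes + unclassified))
  if ((total == 0)); then
    printf '%s coverage=n/a\n' "$label"
    return
  fi
  # Integer percentage of calls annotated as read or write (rounded down).
  printf '%s coverage=%d%%\n' "$label" $(((reads + writes) * 100 / total))
}

summarize_row github null 60 20 20                        # github coverage=80%
summarize_row opaque-id-1 'Internal Wiki' null null null  # Internal Wiki coverage=null
```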