---
title: Create a Telemetry Destination
url: https://platform.claude.com/docs/en/api/organization/telemetry_destinations/create
---

# Create a Telemetry Destination

**POST** `/v1/organizations/telemetry_destinations`

Register an OpenTelemetry destination for the organization.

The destination starts in state `enabled`. An organization can have at most 10 destinations, including disabled ones.

See the [OpenTelemetry export guide](https://platform.claude.com/docs/en/manage-claude/opentelemetry/api?sdk=http#add-a-destination) to learn more about adding a destination.

## Headers

- `"anthropic-version": optional string`

  The version of the Claude API you want to use.

  Read more about [versioning and our version history](https://platform.claude.com/docs/en/api/versioning?sdk=http).

## Body parameters

- `endpoint_url: string`

  The base URL of your collector's OTLP/HTTP endpoint, for example `https://gateway.example.com`.

  The URL must use `https` and a hostname, not an IP address. The port, if given, must be 443. The URL must not contain a query string, a fragment, or a username and password. At most 2,048 characters.

  A path prefix, such as `/otlp`, is allowed. Don't include the per-signal path (`/v1/traces`), because the API appends it on delivery. If your collector takes traces on another path, also set `traces.endpoint_url`.

  minLength: 1, maxLength: 2048

- `workspaces: TelemetryDestinationWorkspacesParams`

  Which of the organization's workspaces the destination covers.

  - `TelemetryDestinationWorkspacesAllParams object`

    Cover every workspace of the organization. Doesn't take `workspace_ids`.

    An update that sets `all` empties the destination's workspace list.

    - `type: "all"`

  - `TelemetryDestinationWorkspacesIncludeParams object`

    Cover only the workspaces on the list.

    - `type: "include"`

    - `workspace_ids: optional array of string`

      The IDs of the workspaces on the destination's list (`wrkspc_...`). At most 100 per request.

      On create, these workspaces become the destination's list. If you leave `workspace_ids` out, the list starts empty. If the API refuses one of the IDs, it doesn't create the destination.

      On update, `workspace_ids` replaces the whole list. A workspace that stays on the list keeps its entry and its `created_at`. An empty array empties the list.

      If you leave `workspace_ids` out and the type stays the same, the list doesn't change. If you leave it out and the type changes, the new list starts empty. After a change to `include` without `workspace_ids`, the destination doesn't cover any workspace until one is added. After a change to `exclude` without `workspace_ids`, it covers every workspace.

      An ID sent more than once is added once. An archived workspace can't be added to a list. An update can keep an archived workspace that is already on the list.

  - `TelemetryDestinationWorkspacesExcludeParams object`

    Cover every workspace of the organization except the workspaces on the list.

    - `type: "exclude"`

    - `workspace_ids: optional array of string`

      The IDs of the workspaces on the destination's list (`wrkspc_...`). At most 100 per request.

      On create, these workspaces become the destination's list. If you leave `workspace_ids` out, the list starts empty. If the API refuses one of the IDs, it doesn't create the destination.

      On update, `workspace_ids` replaces the whole list. A workspace that stays on the list keeps its entry and its `created_at`. An empty array empties the list.

      If you leave `workspace_ids` out and the type stays the same, the list doesn't change. If you leave it out and the type changes, the new list starts empty. After a change to `include` without `workspace_ids`, the destination doesn't cover any workspace until one is added. After a change to `exclude` without `workspace_ids`, it covers every workspace.

      An ID sent more than once is added once. An archived workspace can't be added to a list. An update can keep an archived workspace that is already on the list.

- `display_name: optional string or null`

  Optional human-readable name for the destination, 1 to 255 characters.

- `headers: optional map[string]`

  Request headers that the API sends with every delivery, typically your collector's authentication header (for example `authorization`).

  The API never returns the values. Reads show only `header_names`.

  At most 20 headers. Names are at most 128 characters. Two names can't differ only in case. Values are printable ASCII, at most 4,096 characters, and can't begin or end with a space. Names and values together are at most 16,384 bytes.

  Reserved names are rejected, for example `host`, `cookie`, `user-agent`, and names that start with `content-`, `proxy-`, `x-forwarded-`, or `anthropic-`. For this check, `_` in a name counts as `-`.

- `traces: optional TelemetryDestinationTracesParams or null`

  The settings for the traces that the destination receives. If you leave `traces` out, every setting takes its default.

  - `content_mode: optional TelemetryDestinationContentMode or null`

    What the exported spans contain. Defaults to `metadata_only` on create.

    On update, `null` sets `metadata_only`.

    - `"metadata_only"`

      The spans contain identifiers, timing, status, token counts, and similar metadata. They don't contain prompt text, completion text, or tool inputs and outputs.

    - `"content"`

      The spans contain the same metadata as `metadata_only`, plus message and tool content.

      An organization with a data-handling restriction, such as one under HIPAA, can't choose this mode. The API exports only metadata for such an organization, even to a destination whose mode is already `content`.

  - `enabled: optional boolean`

    Whether the destination receives traces. Defaults to `true` on create. Can't be `null`.

  - `endpoint_url: optional string or null`

    The full URL of your collector's traces endpoint, for a collector that takes traces on a path other than `/v1/traces`. The API posts traces to it exactly as given and appends nothing.

    The rules for the destination's `endpoint_url` also apply to this URL, except that any path is allowed. This URL must have the same scheme, host, and port as the destination's `endpoint_url`. At most 2,048 characters.

    On create, `null` is the same as leaving it out. On update, `null` removes it, and the API then posts traces to the destination's `endpoint_url` with `/v1/traces` appended. Changing only this URL keeps the registered headers.

    maxLength: 2048

  - `max_content_bytes: optional number or null`

    The maximum number of bytes of content that one exported span can contain, from 1 up to the API's maximum. `null` sets no bound of your own, so only the API's maximum applies.

    On create, leaving it out is the same as `null`. The error for a value above the maximum states the maximum.

    format: int32
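
The rules for `endpoint_url` can be checked before you send a request. This is a minimal sketch: the helper name `check_endpoint_url` and its messages are hypothetical, it assumes a lowercase `https://` scheme, and the API's own validation remains the authority.

```bash
# Hypothetical helper: pre-check endpoint_url against the rules listed above.
# Prints "ok" on success, or prints a reason and returns 1.
check_endpoint_url() {
  url=$1
  [ "${#url}" -le 2048 ] || { echo "longer than 2048 characters"; return 1; }

  # Assumption: the scheme is written in lowercase.
  case $url in
    https://?*) ;;
    *) echo "must use https"; return 1 ;;
  esac
  case $url in
    *\?* | *\#*) echo "no query string or fragment"; return 1 ;;
  esac

  # The authority is everything between "https://" and the first "/".
  authority=${url#https://}
  authority=${authority%%/*}
  case $authority in
    *@*) echo "no username or password"; return 1 ;;
    \[*) echo "hostname required"; return 1 ;;   # bracketed IPv6 literal
    *:443) host=${authority%:443} ;;
    *:*) echo "port must be 443"; return 1 ;;
    *) host=$authority ;;
  esac

  # An empty host, or one made only of digits and dots, is not a hostname.
  case $host in
    *[!0-9.]*) ;;
    *) echo "hostname required"; return 1 ;;
  esac

  # The API appends /v1/traces itself.
  case $url in
    */v1/traces | */v1/traces/) echo "drop the per-signal path"; return 1 ;;
  esac
  echo "ok"
}

for url in https://gateway.example.com/otlp https://gateway.example.com:8443; do
  printf '%s: %s\n' "$url" "$(check_endpoint_url "$url")"
done
# https://gateway.example.com/otlp: ok
# https://gateway.example.com:8443: port must be 443
```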
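
The way an update changes the workspace list depends on the old type, the new type, and whether `workspace_ids` is sent. The sketch below models those cases. The helper `next_workspace_list` and the IDs are hypothetical, and the 100-ID limit and the rules for archived workspaces are left out.

```bash
# Hypothetical model of the update rules for the workspace list.
# Usage: next_workspace_list OLD_TYPE NEW_TYPE "OLD_IDS" ["NEW_IDS"]
# Lists are space-separated. Omit NEW_IDS to model leaving workspace_ids out.
next_workspace_list() {
  if [ "$2" = "all" ]; then
    echo ""                     # setting "all" empties the list
  elif [ "$#" -ge 4 ]; then
    # workspace_ids replaces the whole list; a repeated ID is added once.
    out=""
    for id in $4; do
      case " $out " in
        *" $id "*) ;;
        *) out="${out:+$out }$id" ;;
      esac
    done
    echo "$out"
  elif [ "$1" = "$2" ]; then
    echo "$3"                   # same type, no IDs sent: list unchanged
  else
    echo ""                     # type changed, no IDs sent: list starts empty
  fi
}

next_workspace_list include include "wrkspc_a" "wrkspc_b wrkspc_b"  # wrkspc_b
next_workspace_list include include "wrkspc_a"                      # wrkspc_a
```

Note that an empty result means opposite things for the two list types: an empty `include` list doesn't cover any workspace, and an empty `exclude` list covers every workspace.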
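
The reserved-name check for `headers` treats `_` as `-`, so a name such as `x_forwarded_for` is also rejected. A rough sketch of that check follows. The helper `is_reserved_header` is hypothetical, and it covers only the example names listed above (the API may reserve more).

```bash
# Hypothetical helper: succeed if a header name matches a listed reserved name.
is_reserved_header() {
  # "_" counts as "-".
  name=$(printf '%s' "$1" | tr '_' '-')
  case $name in
    host | cookie | user-agent) return 0 ;;
    content-* | proxy-* | x-forwarded-* | anthropic-*) return 0 ;;
    *) return 1 ;;
  esac
}

for header in authorization x_forwarded_for; do
  if is_reserved_header "$header"; then
    echo "$header: reserved"
  else
    echo "$header: not on the example list"
  fi
done
# authorization: not on the example list
# x_forwarded_for: reserved
```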
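
`endpoint_url` and `traces.endpoint_url` together decide where traces are posted. The sketch below shows that choice. The helper `traces_url` and the `/ingest/spans` path are hypothetical.

```bash
# Hypothetical helper: print the URL that traces would be posted to.
# Usage: traces_url ENDPOINT_URL [TRACES_ENDPOINT_URL]
traces_url() {
  if [ -n "${2:-}" ]; then
    printf '%s\n' "$2"                # used exactly as given
  else
    printf '%s/v1/traces\n' "$1"
  fi
}

traces_url https://gateway.example.com/otlp
# https://gateway.example.com/otlp/v1/traces
traces_url https://gateway.example.com https://gateway.example.com/ingest/spans
# https://gateway.example.com/ingest/spans
```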

## Returns

- `TelemetryDestination object`

  An OpenTelemetry destination: an OTLP/HTTP endpoint, the request headers sent with every delivery to it, what the exported spans contain, and which workspaces it covers. A destination belongs to an organization. A workspace's spans go to every enabled destination that covers it.

  - `type: "telemetry_destination"`

  - `id: string`

    The unique ID of the destination (`tdst_...`).

  - `created_at: string`

    Time the destination was created.

    format: date-time

  - `delivery_health: TelemetryDestinationDeliveryHealth`

    The most recent delivery results for this destination.

    - `traces: TelemetryDestinationSignalDeliveryHealth`

      The most recent results of span deliveries to this destination.

      - `last_error: string or null`

        A message that describes the most recent failed delivery to the destination, or `null` if no delivery has failed yet.

        Examples are `temporary DNS failure`, `TLS failure`, `timeout`, `connection failure`, `invalid address`, `HTTP error (status 503)`, and `redirect (status 301)`. The message is `invalid address` both for a hostname that doesn't exist and for an address that isn't publicly routable. It never contains the endpoint's response body, a header value, a network address, or TLS details.

        `last_error` and `last_error_at` always change together. A later successful delivery doesn't clear them. If `last_success_at` is later than `last_error_at`, a delivery has succeeded since this failure.

        See the [OpenTelemetry export guide](https://platform.claude.com/docs/en/manage-claude/opentelemetry/api?sdk=http#delivery-errors) to learn the likely cause of each error.

      - `last_error_at: string or null`

        Time of the failure that `last_error` describes. Changes together with `last_error`. `null` until a delivery first fails.

        format: date-time

      - `last_success_at: string or null`

        Time of the most recent successful delivery to the destination, or `null` if no delivery has succeeded yet.

        format: date-time

  - `display_name: string or null`

    Human-readable name for the destination, or `null` if none was set.

  - `endpoint_url: string`

    The base URL of the destination's OTLP/HTTP endpoint, exactly as registered.

    The API appends the per-signal path, such as `/v1/traces`, on delivery, unless `traces.endpoint_url` is set.

  - `header_names: array of string`

    Names of the registered request headers. Header values are write-only and are never returned.

  - `state: TelemetryDestinationState`

    Whether the destination receives deliveries.

    - `TelemetryDestinationStateEnabled object`

      The telemetry destination receives the spans of the workspaces that it covers.

      - `type: "enabled"`

    - `TelemetryDestinationStateDisabled object`

      The API doesn't deliver anything to the telemetry destination.

      Spans produced while it is disabled aren't delivered later.

      - `type: "disabled"`

      - `reason: TelemetryDestinationDisabledReason`

        Whether a caller or the API disabled the destination and, when the API did, why. Read-only.

        - `TelemetryDestinationDisabledReasonCaller object`

          A caller disabled the destination with an update that set `state` to `disabled`.

          - `type: "caller"`

        - `TelemetryDestinationDisabledReasonSustainedFailure object`

          The API disabled the destination because deliveries to it kept failing, with no successful delivery in between, for longer than a threshold. Anthropic configures the threshold, and it isn't part of this contract. If the most recent failure was an invalid address, the reason is `invalid_address` instead.

          - `type: "sustained_failure"`

        - `TelemetryDestinationDisabledReasonInvalidAddress object`

          The API disabled the destination because deliveries to it kept failing for longer than the same threshold as for `sustained_failure`, and the most recent failure was an invalid address.

          An address is invalid when the DNS answer says that the endpoint's hostname doesn't exist or doesn't have an address, or when the address that the API would connect to isn't publicly routable or is reserved, for example a loopback, link-local, private-network, or cloud-metadata address. The API doesn't connect to such an address, and it retries the delivery a bounded number of times, as it does after a timeout.

          A DNS lookup that times out or ends in a server failure is a temporary DNS failure, not an invalid address.

          - `type: "invalid_address"`

        - `TelemetryDestinationDisabledReasonRedirect object`

          The API disabled the destination because the endpoint answered a delivery with a 3xx status. Redirects are never followed, and one such answer disables the destination at once.

          - `type: "redirect"`

  - `traces: TelemetryDestinationTraces`

    The destination's settings for the traces it receives.

    - `content_mode: TelemetryDestinationContentMode`

      What the exported spans contain.

      - `"metadata_only"`

        The spans contain identifiers, timing, status, token counts, and similar metadata. They don't contain prompt text, completion text, or tool inputs and outputs.

      - `"content"`

        The spans contain the same metadata as `metadata_only`, plus message and tool content.

        An organization with a data-handling restriction, such as one under HIPAA, can't choose this mode. The API exports only metadata for such an organization, even to a destination whose mode is already `content`.

    - `enabled: boolean`

      Whether the destination receives traces. A destination whose `enabled` is `false` keeps its other settings.

    - `endpoint_url: string or null`

      The full URL that the API posts traces to, exactly as registered, or `null` if the destination doesn't have one.

      When it is `null`, the API posts traces to the destination's `endpoint_url` with `/v1/traces` appended.

    - `max_content_bytes: number or null`

      The maximum number of bytes of content that one exported span can contain, or `null` if only the API's maximum applies.

      Content means model prompts and responses, and tool inputs and outputs. The API shortens longer content to this size before it delivers the span. A destination whose `content_mode` is `metadata_only` keeps this value, which takes effect once `content_mode` is `content`.

      format: int32

  - `updated_at: string`

    Time of the last change to the destination's configuration or state. Changes to `delivery_health` don't affect it.

    An update that sets a header value always changes `updated_at`, even when the value is the same as before. Adding or removing a single workspace on the destination's list doesn't change it, but an update that changes the list does.

    format: date-time

  - `workspaces: TelemetryDestinationWorkspaces`

    Which of the organization's workspaces the destination covers.

    - `TelemetryDestinationWorkspacesAll object`

      The destination covers every workspace of the organization, including the default workspace, archived workspaces, and workspaces created later. It doesn't have a list.

      - `type: "all"`

    - `TelemetryDestinationWorkspacesInclude object`

      The destination covers the workspaces on its list, and no others.

      - `type: "include"`

    - `TelemetryDestinationWorkspacesExclude object`

      The destination covers every workspace of the organization except the workspaces on its list. A workspace created later is covered until it is added to the list.

      - `type: "exclude"`
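
Because a successful delivery doesn't clear `last_error`, the current health has to be read from the two timestamps in `delivery_health.traces`. This is a minimal sketch: the helper `delivery_status` and its labels are hypothetical, an empty argument stands for `null`, and it assumes both timestamps are UTC in the same fixed-width format so that string order matches time order.

```bash
# Hypothetical helper: summarize delivery health from the two timestamps.
# Usage: delivery_status LAST_ERROR_AT LAST_SUCCESS_AT  ("" stands for null)
delivery_status() {
  error_at=$1
  success_at=$2
  if [ -z "$error_at" ] && [ -z "$success_at" ]; then
    echo "no results yet"
  elif [ -z "$error_at" ]; then
    echo "no failures"
  # Assumption: same UTC format, so a string comparison orders by time.
  elif [ -n "$success_at" ] && [ "$success_at" \> "$error_at" ]; then
    echo "recovered"
  else
    echo "failing"
  fi
}

delivery_status "2019-12-27T18:11:19.117Z" "2019-12-27T18:12:00.000Z"  # recovered
delivery_status "2019-12-27T18:11:19.117Z" ""                          # failing
```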
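
The three reasons that the API itself sets when it disables a destination can be read as a small decision rule. The sketch below is one such reading, not the API's implementation. The helper `disable_reason`, the `yes`/`no` threshold flag, and the `none` result are hypothetical, and it assumes the reason can be derived from the `last_error` message.

```bash
# Hypothetical model of the API-set disable reasons.
# Usage: disable_reason LAST_ERROR PAST_THRESHOLD
# PAST_THRESHOLD is "yes" when failures, with no success in between,
# have lasted longer than the threshold that Anthropic configures.
disable_reason() {
  last_error=$1
  past_threshold=$2

  # Assumption: a 3xx answer shows up as "redirect (status ...)".
  # One such answer disables the destination at once.
  case $last_error in
    redirect*) echo "redirect"; return 0 ;;
  esac

  if [ "$past_threshold" != "yes" ]; then
    echo "none"                 # the API hasn't disabled the destination
  elif [ "$last_error" = "invalid address" ]; then
    echo "invalid_address"
  else
    echo "sustained_failure"
  fi
}

disable_reason "redirect (status 301)" no    # redirect
disable_reason "temporary DNS failure" yes   # sustained_failure
```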
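
The three `workspaces` types can be summarized as one membership test. In this sketch, the helper `covers` and the workspace IDs are hypothetical. The returned `workspaces` object contains only `type`, so the sketch assumes you already have the destination's list and pass it as arguments.

```bash
# Hypothetical helper: succeed if the destination covers the workspace.
# Usage: covers TYPE WORKSPACE_ID [LISTED_ID...]
covers() {
  coverage_type=$1
  workspace=$2
  shift 2

  # The remaining arguments are the destination's list.
  listed=false
  for id in "$@"; do
    if [ "$id" = "$workspace" ]; then listed=true; fi
  done

  case $coverage_type in
    all) return 0 ;;                     # no list: every workspace
    include) [ "$listed" = true ] ;;     # only workspaces on the list
    exclude) [ "$listed" = false ] ;;    # every workspace not on the list
    *) return 2 ;;                       # unknown type
  esac
}

# A workspace created later isn't on an exclude list, so it is covered.
if covers exclude wrkspc_new wrkspc_a; then echo "covered"; fi  # covered
```

Coverage alone doesn't mean that spans are delivered: the destination's `state` must also be `enabled`, and `traces.enabled` must be `true`.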

## Example

```bash
# Send only the two required fields; every other setting takes its default.
curl https://api.anthropic.com/v1/organizations/telemetry_destinations \
    -H 'Content-Type: application/json' \
    -H 'anthropic-version: 2026-10-21' \
    -H "Authorization: Bearer $ANTHROPIC_API_KEY" \
    -d '{
          "endpoint_url": "https://gateway.example.com",
          "workspaces": {
            "type": "all"
          }
        }'
```
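
The request above sends only the required fields. A sketch that also sets `display_name`, `headers`, an `include` list, and `traces` might look like the following. The function names, the display name, and the `Bearer` scheme for the collector are examples for illustration.

```bash
# Hypothetical helper: print a create request body.
# Usage: destination_body COLLECTOR_TOKEN WORKSPACE_ID
# Assumption: neither argument contains characters that need JSON escaping.
destination_body() {
  cat <<EOF
{
  "endpoint_url": "https://gateway.example.com/otlp",
  "display_name": "Production collector",
  "headers": {"authorization": "Bearer $1"},
  "workspaces": {"type": "include", "workspace_ids": ["$2"]},
  "traces": {"content_mode": "content"}
}
EOF
}

# Hypothetical helper: send the body to the create endpoint over stdin.
create_destination() {
  destination_body "$1" "$2" |
    curl https://api.anthropic.com/v1/organizations/telemetry_destinations \
        -H 'Content-Type: application/json' \
        -H 'anthropic-version: 2026-10-21' \
        -H "Authorization: Bearer $ANTHROPIC_API_KEY" \
        --data-binary @-
}

# Usage (COLLECTOR_TOKEN and WORKSPACE_ID are hypothetical variables):
# create_destination "$COLLECTOR_TOKEN" "$WORKSPACE_ID"
```

Passing the body over stdin keeps the collector's token out of curl's command-line arguments. The response lists `authorization` in `header_names` but never returns its value.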

### Response (200)

```json
{
  "id": "id",
  "created_at": "2019-12-27T18:11:19.117Z",
  "delivery_health": {
    "traces": {
      "last_error": "last_error",
      "last_error_at": "2019-12-27T18:11:19.117Z",
      "last_success_at": "2019-12-27T18:11:19.117Z"
    }
  },
  "display_name": "display_name",
  "endpoint_url": "endpoint_url",
  "header_names": [
    "string"
  ],
  "state": {
    "type": "enabled"
  },
  "traces": {
    "content_mode": "metadata_only",
    "enabled": true,
    "endpoint_url": "endpoint_url",
    "max_content_bytes": 0
  },
  "type": "telemetry_destination",
  "updated_at": "2019-12-27T18:11:19.117Z",
  "workspaces": {
    "type": "all"
  }
}
```

## Example (Claude Platform on AWS)

```bash
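# Sign the request with AWS SigV4.
# The x-amz-security-token header is needed only for temporary credentials.
curl "https://aws-external-anthropic.${AWS_REGION}.api.aws/v1/organizations/telemetry_destinations" \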
    -H 'Content-Type: application/json' \
    -H 'anthropic-version: 2026-10-21' \
    --aws-sigv4 "aws:amz:$AWS_REGION:aws-external-anthropic" \
    --user "$AWS_ACCESS_KEY_ID:$AWS_SECRET_ACCESS_KEY" \
    -H "x-amz-security-token: $AWS_SESSION_TOKEN" \
    -H "anthropic-workspace-id: $ANTHROPIC_AWS_WORKSPACE_ID" \
    -d '{
          "endpoint_url": "https://gateway.example.com",
          "workspaces": {
            "type": "all"
          }
        }'
```

## Example (Google Cloud, Anthropic managed)

```bash
# Authenticate with an access token from Application Default Credentials.
curl "https://claude.googleapis.com/v1/projects/${ANTHROPIC_GOOGLE_CLOUD_PROJECT}/locations/global/claudeOrganization/invoke/v1/organizations/telemetry_destinations" \
    -H 'Content-Type: application/json' \
    -H 'anthropic-version: 2026-10-21' \
    -H "Authorization: Bearer $(gcloud auth application-default print-access-token)" \
    -d '{
          "endpoint_url": "https://gateway.example.com",
          "workspaces": {
            "type": "all"
          }
        }'
```