---
title: Create External Key
url: https://platform.claude.com/docs/en/api/organization/external_keys/create
---

# Create External Key

**POST** `/v1/organizations/external_keys`

Create an external key config owned by the caller's organization.

## Headers

- `"anthropic-version": optional string`

  The version of the Claude API you want to use.

  Read more about [versioning and our version history](https://platform.claude.com/docs/en/api/versioning?sdk=http).

## Body parameters

- `provider_config: AWSExternalKeyConfig or GCPExternalKeyConfig or AzureExternalKeyConfigParam`

  The KMS provider, plus the details needed to locate and authenticate to the key.

  - `AWSExternalKeyConfig object`

    - `type: "aws"`

    - `kms_arn: string`

      Full ARN of the AWS KMS key. On Claude Platform on AWS, alias ARNs are rejected, and your organization's own key must be a single-Region key.

      maxLength: 2048

    - `region: optional string or null`

      AWS region. Derived from `kms_arn` if omitted.

    - `role_arn: optional string or null`

      **Deprecated**: Leave this field out.

      IAM role ARN. This field is ignored.

  - `GCPExternalKeyConfig object`

    - `type: "gcp"`

    - `key_name: string`

      Full resource name of the Cloud KMS key.

  - `AzureExternalKeyConfigParam object`

    Azure Key Vault provider configuration.

    - `type: "azure"`

    - `key_name: string`

      Name of the key within the vault.

    - `tenant_id: string`

      Azure AD tenant ID.

    - `vault_uri: string`

      Key Vault data-plane URI: `https://{vault-name}.vault.azure.net` or `https://{hsm-name}.managedhsm.azure.net`.

    - `client_id: optional string or null`

      Azure AD application (client) ID. Omit it to use Anthropic's multitenant app. Provide it only when using a single-tenant app registration in the customer's directory.

- `display_name: optional string or null`

  Human-friendly display name.

  minLength: 1, maxLength: 255

- `geo: optional "us"`

  Data residency geo. Only `us` is supported.

- `user_profile_id: optional string or null`

  ID of a user profile to bind the key to. A user profile represents one of your customers, so bind a customer's key to that customer's user profile. A key bound to a user profile can only be attached to a Workspace that has the same user profile, and the binding cannot be changed later.

  Omit this field only for your organization's own key, never for a customer's key. A key created without a user profile ID can't be attached to a Workspace that has a user profile, and you can't add a user profile ID to the key later.
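
The `type` field selects which `provider_config` variant applies, and each variant has its own required fields. The following is a minimal sketch of building a request body for each variant. The field names come from the list above; the helper functions and the sample values are hypothetical.

```bash
# Hypothetical helpers: each prints one provider_config variant as JSON.
# Values are interpolated as-is, so they must not contain quotes or backslashes.
aws_config() {    # args: kms_arn
  printf '{"type":"aws","kms_arn":"%s"}' "$1"
}
gcp_config() {    # args: key_name
  printf '{"type":"gcp","key_name":"%s"}' "$1"
}
azure_config() {  # args: key_name tenant_id vault_uri
  printf '{"type":"azure","key_name":"%s","tenant_id":"%s","vault_uri":"%s"}' "$1" "$2" "$3"
}

# Hypothetical helper. args: provider_config_json [user_profile_id]
# user_profile_id is included only when given (a customer's key).
request_body() {
  if [ -n "${2:-}" ]; then
    printf '{"provider_config":%s,"user_profile_id":"%s"}\n' "$1" "$2"
  else
    printf '{"provider_config":%s}\n' "$1"
  fi
}

# Your organization's own key: no user profile (placeholder values).
request_body "$(azure_config my-key 00000000-0000-0000-0000-000000000000 https://example-vault.vault.azure.net)"

# A customer's key: bound to that customer's user profile (placeholder values).
request_body "$(aws_config arn:aws:kms:us-east-1:111122223333:key/example-key-id)" uprof_example
```

Because the binding cannot be changed later, it is worth checking the printed body for `user_profile_id` before sending it.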

## Returns

- `ExternalKey object`

  Customer-managed encryption key (CMEK) config belonging to the caller's organization.

  Configs are organization-scoped, and workspaces attach to a config. Once any
  workspace references a config, its provider fields become effectively immutable,
  because the config is needed to decrypt data that is already encrypted.

  - `type: "external_key"`

    default: external_key

  - `id: string`

    Identifier of the external key config: a tagged ID prefixed with `ekey_` or, on Claude Platform on AWS, the ARN of an AWS KMS key.

  - `attachment: ExternalKeyAttachedAttachment or ExternalKeyUnattachedAttachment`

    Whether any workspace uses this config to encrypt its data. Live and archived workspaces count (an archived workspace's data remains encrypted under the config); deleted workspaces do not. The encryption path uses only an attached config; an `unattached` config is inert and can be deleted.

    - `ExternalKeyAttachedAttachment object`

      - `type: "attached"`

        default: attached

    - `ExternalKeyUnattachedAttachment object`

      - `type: "unattached"`

        default: unattached

  - `created_at: string`

    format: date-time

  - `display_name: string or null`

    Human-friendly display name. Null if none was set.

  - `geo: string`

    Data residency geo. Selects the region this key is used in.

  - `provider_config: AWSExternalKeyConfig or GCPExternalKeyConfig or AzureExternalKeyConfig`

    The KMS provider, plus the details needed to locate and authenticate to the key.

    - `AWSExternalKeyConfig object`

      - `type: "aws"`

      - `kms_arn: string`

        Full ARN of the AWS KMS key. On Claude Platform on AWS, alias ARNs are rejected, and your organization's own key must be a single-Region key.

        maxLength: 2048

      - `region: optional string or null`

        AWS region. Derived from `kms_arn` if omitted.

      - `role_arn: optional string or null`

        **Deprecated**: Leave this field out.

        IAM role ARN. This field is ignored.

    - `GCPExternalKeyConfig object`

      - `type: "gcp"`

      - `key_name: string`

        Full resource name of the Cloud KMS key.

    - `AzureExternalKeyConfig object`

      - `type: "azure"`

      - `key_name: string`

        Name of the key within the vault.

      - `tenant_id: string`

        Azure AD tenant ID.

      - `vault_uri: string`

        Key Vault data-plane URI: `https://{vault-name}.vault.azure.net` or `https://{hsm-name}.managedhsm.azure.net`.

      - `client_id: optional string or null`

        Azure AD application (client) ID. Omit it to use Anthropic's multitenant app. Provide it only when using a single-tenant app registration in the customer's directory.

  - `updated_at: string`

    format: date-time

  - `user_profile_id: string or null`

    ID of the user profile the key is bound to, or null if the key is not bound to one. A key bound to a user profile can only be attached to a Workspace that has the same user profile. A key that isn't bound can only be attached to a Workspace that has no user profile.
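
The `user_profile_id` and `attachment` rules above reduce to two simple checks. This is a client-side sketch, assuming an empty string stands in for null and that only an `unattached` config is safe to delete. The helper names and profile IDs are hypothetical, and the API may enforce further conditions.

```bash
# Hypothetical helper. args: key_user_profile_id workspace_user_profile_id
# Assumption: an empty string represents null (no user profile).
# Succeeds when both are the same profile, or when both have none.
can_attach() {
  [ "${1:-}" = "${2:-}" ]
}

# Hypothetical helper. args: attachment.type from the ExternalKey object
# Assumption: only an unattached config is safe to delete.
can_delete() {
  [ "$1" = "unattached" ]
}

can_attach uprof_a uprof_a && echo "same profile: allowed"
can_attach "" ""           && echo "no profile on either side: allowed"
can_attach "" uprof_a      || echo "unbound key, Workspace with a profile: not allowed"
can_delete attached        || echo "still in use by a live or archived workspace"
```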

## Errors

Any method can also return the general [HTTP errors](https://platform.claude.com/docs/en/api/errors?sdk=http).

Each code below is the value of `error.details.error_code` in the response body.

- `user_profile_not_found` (HTTP status 400)

  The request depends on a user profile that does not exist in the organization or is no longer active. The request either names this user profile by ID, or names a resource, such as an External Key, that is bound to it.

- `sandbox_egress_restricted` (HTTP status 403)

  The request came from a Claude sandbox with restricted network access, and such a sandbox is not allowed to make this request. Send it from outside the sandbox, or from a sandbox with unrestricted network access.
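
A script can branch on these codes instead of on the HTTP status alone. This minimal sketch pulls out `error_code` with `sed` as a stand-in for a real JSON parser. The helper name and messages are hypothetical, and the sample body contains only the documented `error.details.error_code` path.

```bash
# Hypothetical helper. args: response body of a failed request
explain_error() {
  # Extract the string value of "error_code" (a simple text match, not full JSON parsing).
  code=$(printf '%s\n' "$1" | sed -n 's/.*"error_code"[[:space:]]*:[[:space:]]*"\([^"]*\)".*/\1/p')
  case "$code" in
    user_profile_not_found)
      echo "check that the user profile exists in this organization and is active" ;;
    sandbox_egress_restricted)
      echo "resend from outside the sandbox or from one with unrestricted network access" ;;
    *)
      echo "no method-specific code: see the general HTTP errors" ;;
  esac
}

# Assumed sample body, trimmed to the documented path.
explain_error '{"error":{"details":{"error_code":"user_profile_not_found"}}}'
```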

## Example

```bash
curl https://api.anthropic.com/v1/organizations/external_keys \
    -H 'Content-Type: application/json' \
    -H 'anthropic-version: 2026-10-21' \
    -H "Authorization: Bearer $ANTHROPIC_API_KEY" \
    -d '{
          "provider_config": {
            "kms_arn": "arn:aws:kms:us-east-1:111122223333:key/abcd1234-5678-90ab-cdef-000011112222",
            "type": "aws"
          },
          "user_profile_id": "uprof_01SDCCSbTxrXDpWc1phhtcfK"
        }'
```

### Response (200)

```json
{
  "id": "ekey_01SDCCSbTxrXDpWc1phhtcfK",
  "attachment": {
    "type": "attached"
  },
  "created_at": "2024-10-30T23:58:27.427722Z",
  "display_name": "prod-us-key",
  "geo": "us",
  "provider_config": {
    "kms_arn": "arn:aws:kms:us-east-1:111122223333:key/abcd1234-5678-90ab-cdef-000011112222",
    "type": "aws",
    "region": "us-east-1",
    "role_arn": "arn:aws:iam::111122223333:role/anthropic-cmek"
  },
  "type": "external_key",
  "updated_at": "2024-10-30T23:58:27.427722Z",
  "user_profile_id": "uprof_01SDCCSbTxrXDpWc1phhtcfK"
}
```
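
The same endpoint takes the other `provider_config` variants. As a sketch, the request below registers your organization's own Azure Key Vault key, so it omits `user_profile_id`, and it omits `client_id` to use Anthropic's multitenant app. The URL and headers match the request above; the function name and display name are hypothetical.

```bash
# Hypothetical wrapper. args: key_name tenant_id vault_uri
# The JSON body is read from the heredoc on stdin (-d @-).
create_azure_key() {
  curl https://api.anthropic.com/v1/organizations/external_keys \
      -H 'Content-Type: application/json' \
      -H 'anthropic-version: 2026-10-21' \
      -H "Authorization: Bearer $ANTHROPIC_API_KEY" \
      -d @- <<EOF
{
  "provider_config": {
    "type": "azure",
    "key_name": "$1",
    "tenant_id": "$2",
    "vault_uri": "$3"
  },
  "display_name": "example-azure-key",
  "geo": "us"
}
EOF
}
```

For example, with placeholder values: `create_azure_key my-key "$TENANT_ID" https://example-vault.vault.azure.net`.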

## Example (Claude Platform on AWS)

```bash
curl "https://aws-external-anthropic.$AWS_REGION.api.aws/v1/organizations/external_keys" \
    -H 'Content-Type: application/json' \
    -H 'anthropic-version: 2026-10-21' \
    --aws-sigv4 "aws:amz:$AWS_REGION:aws-external-anthropic" \
    --user "$AWS_ACCESS_KEY_ID:$AWS_SECRET_ACCESS_KEY" \
    -H "x-amz-security-token: $AWS_SESSION_TOKEN" \
    -H "anthropic-workspace-id: $ANTHROPIC_AWS_WORKSPACE_ID" \
    -d '{
          "provider_config": {
            "kms_arn": "arn:aws:kms:us-east-1:111122223333:key/abcd1234-5678-90ab-cdef-000011112222",
            "type": "aws"
          },
          "user_profile_id": "uprof_01SDCCSbTxrXDpWc1phhtcfK"
        }'
```
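
On Claude Platform on AWS, alias ARNs are rejected and your organization's own key must be a single-Region key, so a local check can catch a bad `kms_arn` before the request is sent. This is a minimal sketch: the helper name and its `own`/`customer` argument are hypothetical, and it relies on the AWS convention that multi-Region key IDs start with `mrk-`.

```bash
# Hypothetical helper. args: kms_arn owner ("own" or "customer")
# ARN layout: arn:partition:kms:region:account:resource
check_kms_arn() {
  resource=$(printf '%s\n' "$1" | cut -d: -f6-)
  case "$resource" in
    alias/*)
      echo "rejected: alias ARN"; return 1 ;;
    key/mrk-*)
      # Multi-Region key: not allowed for your organization's own key.
      if [ "$2" = "own" ]; then
        echo "rejected: multi-Region key"; return 1
      fi ;;
    key/*) ;;
    *)
      echo "rejected: not a KMS key ARN"; return 1 ;;
  esac
  # The region is the fourth colon-separated field of the ARN.
  echo "ok: region $(printf '%s\n' "$1" | cut -d: -f4)"
}

check_kms_arn arn:aws:kms:us-east-1:111122223333:key/abcd1234-5678-90ab-cdef-000011112222 own
# prints "ok: region us-east-1"
```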

## Example (Google Cloud, Anthropic managed)

```bash
curl "https://claude.googleapis.com/v1/projects/$ANTHROPIC_GOOGLE_CLOUD_PROJECT/locations/global/claudeOrganization/invoke/v1/organizations/external_keys" \
    -H 'Content-Type: application/json' \
    -H 'anthropic-version: 2026-10-21' \
    -H "Authorization: Bearer $(gcloud auth application-default print-access-token)" \
    -d '{
          "provider_config": {
            "kms_arn": "arn:aws:kms:us-east-1:111122223333:key/abcd1234-5678-90ab-cdef-000011112222",
            "type": "aws"
          },
          "user_profile_id": "uprof_01SDCCSbTxrXDpWc1phhtcfK"
        }'
```
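
The request above registers an AWS KMS key. A Cloud KMS key would use the `gcp` variant instead, with `key_name` set to the key's full resource name. The sketch below assumes this endpoint accepts the `gcp` variant; the function name and its arguments are hypothetical.

```bash
# Hypothetical wrapper. args: kms_project location key_ring key user_profile_id
# Assumption: this endpoint accepts the "gcp" provider_config variant.
create_gcp_key() {
  # Full Cloud KMS resource name of the key.
  key_name="projects/$1/locations/$2/keyRings/$3/cryptoKeys/$4"
  curl "https://claude.googleapis.com/v1/projects/$ANTHROPIC_GOOGLE_CLOUD_PROJECT/locations/global/claudeOrganization/invoke/v1/organizations/external_keys" \
      -H 'Content-Type: application/json' \
      -H 'anthropic-version: 2026-10-21' \
      -H "Authorization: Bearer $(gcloud auth application-default print-access-token)" \
      -d @- <<EOF
{
  "provider_config": {
    "type": "gcp",
    "key_name": "$key_name"
  },
  "user_profile_id": "$5"
}
EOF
}
```

For example, with placeholder values: `create_gcp_key customer-project us my-ring my-key uprof_example`.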