---
title: Create Federation Issuer
url: https://platform.claude.com/docs/en/api/organization/federation/issuers/create
---

# Create Federation Issuer

**POST** `/v1/organizations/federation_issuers`

**Requires an OAuth access token with the `org:admin` scope**, from `ant auth login --scope org:admin` or a workload identity federation rule; Admin API keys are not accepted. See [Manage WIF with the Admin API](https://platform.claude.com/docs/en/manage-claude/wif-admin-api?sdk=http).

Register an OIDC issuer that Anthropic will trust for workload identity
federation in your organization.

The `jwks` field controls how the issuer's signing keys are obtained and
takes one of three shapes selected by `type`: `discovery` (resolve keys
through OIDC discovery), `explicit_url` (fetch keys from a fixed JWKS
URL), or `inline` (provide a static key set). When `jwks.type` is
`discovery` and no `discovery_base` is set, the issuer URL must be
publicly reachable over HTTPS so Anthropic can fetch the discovery
document; for `explicit_url` and `inline` modes the issuer URL is only
matched as the JWT's `iss` claim and is not fetched.
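
As a minimal sketch of the three shapes, the helper below prints a `jwks` object for each `type`. The field names come from this page; the `jwks_json` function, the `example.com` URLs, and the JWK values are hypothetical placeholders.

```bash
# Hypothetical helper: print the `jwks` object for one of the three modes.
# URL arguments are interpolated without JSON escaping, so they must not
# contain quotes or backslashes.
jwks_json() {
  case "$1" in
    discovery)
      # $2 is an optional discovery_base; omit it to discover via issuer_url.
      if [ -n "${2:-}" ]; then
        printf '{"type":"discovery","discovery_base":"%s"}\n' "$2"
      else
        printf '{"type":"discovery"}\n'
      fi
      ;;
    explicit_url)
      # $2 is the fixed JWKS endpoint.
      printf '{"type":"explicit_url","url":"%s"}\n' "$2"
      ;;
    inline)
      # $2 is a JSON array of JWK objects, inserted verbatim.
      printf '{"type":"inline","keys":%s}\n' "$2"
      ;;
    *)
      echo "unknown jwks type: $1" >&2
      return 1
      ;;
  esac
}

# Placeholder URLs and key material (assumptions, not real values).
jwks_json discovery
jwks_json discovery https://discovery.example.com
jwks_json explicit_url https://idp.example.com/keys
jwks_json inline '[{"kty":"RSA","kid":"example-key","e":"AQAB","n":"REPLACE_WITH_MODULUS"}]'
```

Of these four calls, only the first produces a configuration that requires the issuer URL itself to be publicly reachable over HTTPS.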

## Headers

- `"anthropic-version": optional string`

  The version of the Claude API you want to use.

  For details and version history, see [API versioning](https://platform.claude.com/docs/en/api/versioning?sdk=http).

## Body parameters

- `issuer_url: string`

  The `iss` claim value that incoming JWTs must match exactly.

  minLength: 1

- `name: string`

  Slug identifier (lowercase, digits, hyphens). Unique within the organization; a duplicate name returns 409.

  minLength: 1, maxLength: 255

- `check_jti: optional boolean or null`

  Whether the jwt-bearer exchange enforces single use of each `jti` (replay protection) for tokens from this issuer. Defaults to `true`. Applies only to assertions carrying a `jti` claim; tokens without one are accepted without single-use enforcement.

- `jwks: optional JWKSDiscovery or JWKSExplicitURL or JWKSInline`

  How signing keys are obtained. Defaults to OIDC discovery.

  - `JWKSDiscovery object`

    JWKS via the issuer's OIDC discovery document.

    - `type: "discovery"`

    - `ca_cert_pem: optional string or null`

      Optional custom CA (PEM) for TLS verification of the JWKS fetch.

      maxLength: 8192

    - `discovery_base: optional string or null`

      Set when the discovery URL differs from `issuer_url`.

  - `JWKSExplicitURL object`

    JWKS fetched from a fixed endpoint.

    - `type: "explicit_url"`

    - `url: string`

      JWKS endpoint.

      minLength: 1

    - `ca_cert_pem: optional string or null`

      Optional custom CA (PEM) for TLS verification of the JWKS fetch.

      maxLength: 8192

  - `JWKSInline object`

    JWKS supplied directly; no network fetch.

    - `type: "inline"`

    - `keys: array of map[unknown]`

      Inline JWK objects.

      minItems: 1

- `max_jwt_lifetime_seconds: optional number or null`

  Maximum allowed iat→exp spread for assertions from this issuer (1-176400 seconds, i.e. up to 49h). Defaults to 3600 (1h). Assertions must carry both `iat` and `exp`; a missing `iat` is rejected.

  minimum: 1, maximum: 176400
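
The constraints on `name` and `max_jwt_lifetime_seconds` can be approximated locally before sending a request. This is a sketch of the documented limits, not the server's validation logic: the function names are hypothetical, and it assumes whole-second values and that a lifetime exactly equal to the maximum is accepted.

```bash
# Hypothetical check: 1 to 255 characters, only lowercase letters, digits, hyphens.
valid_name() {
  case "$1" in
    '' | *[!abcdefghijklmnopqrstuvwxyz0123456789-]*) return 1 ;;
  esac
  [ "${#1}" -le 255 ]
}

# Hypothetical check: a whole number of seconds between 1 and 176400.
valid_max_lifetime() {
  case "$1" in
    '' | *[!0123456789]*) return 1 ;;
  esac
  [ "$1" -ge 1 ] && [ "$1" -le 176400 ]
}

# Hypothetical check: $1 = iat, $2 = exp, $3 = maximum (default 3600).
# Fails if either claim is empty. Assumption: the bound is inclusive.
within_max_lifetime() {
  [ -n "$1" ] && [ -n "$2" ] && [ $(($2 - $1)) -le "${3:-3600}" ]
}

valid_name github-actions && echo "name ok"
valid_max_lifetime 7200 && echo "max lifetime ok"

# A 2-hour token (7200 s) exceeds the 3600 s default but fits a 7200 s maximum.
within_max_lifetime 1700000000 1700007200 || echo "too long for the default"
within_max_lifetime 1700000000 1700007200 7200 && echo "fits a 7200 s maximum"
```

Name uniqueness cannot be checked this way; a duplicate only shows up as a 409 from the API.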

## Returns

- `FederationIssuer object`

  Registered external OIDC identity provider.

  Records an external IdP the organization trusts for the RFC 7523
  jwt-bearer grant. The `issuer_url` must match the JWT `iss` claim exactly.

  - `type: "federation_issuer"`

    default: federation_issuer

  - `id: string`

    Tagged ID of the federation issuer.

  - `archived_at: string or null`

    If set, all rules referencing this issuer reject token exchange.

    format: date-time

  - `archived_by_actor_id: string or null`

    Tagged ID (`user_`/`svac_`) of the actor that archived this issuer.

  - `check_jti: boolean`

    Whether the jwt-bearer exchange enforces single use of each `jti` (replay protection) for tokens from this issuer. Applies only to assertions carrying a `jti` claim; tokens without one are accepted without single-use enforcement.

  - `created_at: string`

    When this issuer was created.

    format: date-time

  - `created_by_actor_id: string or null`

    Tagged ID (`user_`/`svac_`) of the actor that created this issuer.

  - `issuer_url: string`

    The `iss` claim value. Incoming JWTs must match exactly.

  - `jwks: JWKSDiscovery or JWKSExplicitURL or JWKSInline`

    How signing keys are obtained for signature verification.

    - `JWKSDiscovery object`

      JWKS via the issuer's OIDC discovery document.

      - `type: "discovery"`

      - `ca_cert_pem: optional string or null`

        Optional custom CA (PEM) for TLS verification of the JWKS fetch.

        maxLength: 8192

      - `discovery_base: optional string or null`

        Set when the discovery URL differs from `issuer_url`.

    - `JWKSExplicitURL object`

      JWKS fetched from a fixed endpoint.

      - `type: "explicit_url"`

      - `url: string`

        JWKS endpoint.

        minLength: 1

      - `ca_cert_pem: optional string or null`

        Optional custom CA (PEM) for TLS verification of the JWKS fetch.

        maxLength: 8192

    - `JWKSInline object`

      JWKS supplied directly; no network fetch.

      - `type: "inline"`

      - `keys: array of map[unknown]`

        Inline JWK objects.

        minItems: 1

  - `jwks_polling_disabled_at: string or null`

    If set, Anthropic's JWKS poller has paused polling for this issuer after repeated fetch failures. Re-enable by sending `jwks_polling_disabled: false` via the issuer update endpoint (POST) once the upstream JWKS endpoint is fixed. You may need a Console session for this if the issuer backs a rule with any scope other than `workspace:developer` or `workspace:inference`. See [Permissions and constraints](https://platform.claude.com/docs/en/manage-claude/wif-admin-api?sdk=http#permissions-and-constraints).

    format: date-time

  - `max_jwt_lifetime_seconds: number`

    Maximum allowed iat→exp spread for assertions from this issuer (1-176400 seconds, i.e. up to 49h). Assertions must carry both `iat` and `exp`; a missing `iat` is rejected.

  - `name: string`

    Admin-chosen slug identifier.

  - `poll_status: FederationIssuerPollStatus or null`

    Live state of Anthropic's JWKS polling for this issuer. Populated on both single-issuer retrieval and list responses, including archived issuers. Typically null for inline-key issuers (no polling), or when poll status is temporarily unavailable or polling has not started yet.

    - `consecutive_failures: number`

      Consecutive fetch failures since the last success.

    - `last_fetched_at: string or null`

      When the last successful fetch completed.

      format: date-time

    - `next_poll_at: string or null`

      When the next fetch is scheduled. Null if paused.

      format: date-time

  - `updated_at: string`

    When this issuer was last updated.

    format: date-time

  - `updated_by_actor_id: string or null`

    Tagged ID (`user_`/`svac_`) of the actor that last updated this issuer.
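
One possible way to read these fields together is to reduce `archived_at`, `jwks_polling_disabled_at`, and `poll_status.consecutive_failures` to a single label. The `issuer_status` function, its labels, its precedence order, and the `issuer.json` file name are assumptions for illustration; the API does not return such a label.

```bash
# Hypothetical summary of an issuer's state. JSON null is passed as "null".
# $1 = archived_at, $2 = jwks_polling_disabled_at,
# $3 = poll_status.consecutive_failures ("null" when poll_status is null)
issuer_status() {
  if [ "$1" != null ]; then
    echo archived        # rules referencing this issuer reject token exchange
  elif [ "$2" != null ]; then
    echo polling-paused  # fix the JWKS endpoint, then re-enable polling
  elif [ "$3" = null ]; then
    echo no-poll-status  # inline keys, polling not started, or status unavailable
  elif [ "$3" -gt 0 ]; then
    echo fetch-failing   # at least one failure since the last successful fetch
  else
    echo ok
  fi
}

issuer_status null null 0     # prints "ok"
issuer_status null null 3     # prints "fetch-failing"
issuer_status null null null  # prints "no-poll-status"

# Assuming jq is installed and a response is saved as issuer.json:
#   issuer_status "$(jq -r '.archived_at' issuer.json)" \
#     "$(jq -r '.jwks_polling_disabled_at' issuer.json)" \
#     "$(jq -r '.poll_status.consecutive_failures' issuer.json)"
```

Archival is checked first because `poll_status` is also populated for archived issuers, so a clean poll status alone does not mean token exchange will succeed.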

## Errors

Any method can also return the general [HTTP errors](https://platform.claude.com/docs/en/api/errors?sdk=http).

Each code below is the value of `error.details.error_code` in the response body.

- `sandbox_egress_restricted` (HTTP status 403)

  The request came from a Claude sandbox with restricted network access, which is not allowed to make this request. Send it from outside the sandbox, or from a sandbox with unrestricted network access.
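
A caller might branch on the HTTP status and `error.details.error_code` as in the sketch below. The function names and messages are hypothetical, the sample body is reduced to the one documented path, and the `sed` extraction assumes the `error_code` key and its value sit on the same line; a JSON parser is more robust.

```bash
# Hypothetical helper: read a response body on stdin, print the first error_code.
error_code() {
  sed -n 's/.*"error_code"[[:space:]]*:[[:space:]]*"\([^"]*\)".*/\1/p' | head -n 1
}

# Hypothetical helper: $1 = HTTP status, $2 = response body.
describe_result() {
  code=$(printf '%s\n' "$2" | error_code)
  case "$1:$code" in
    200:*) echo "issuer created" ;;
    403:sandbox_egress_restricted) echo "retry from outside the restricted sandbox" ;;
    409:*) echo "name already in use" ;;
    *) echo "unhandled status $1" ;;
  esac
}

# Assumption: real error bodies contain more fields than this reduced sample.
describe_result 403 '{"error":{"details":{"error_code":"sandbox_egress_restricted"}}}'
```

Matching on both values keeps an unrelated 403 from being mistaken for the sandbox restriction.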

## Example

```bash
curl https://api.anthropic.com/v1/organizations/federation_issuers \
    -H 'Content-Type: application/json' \
    -H 'anthropic-version: 2026-10-21' \
    -H "Authorization: Bearer $ANTHROPIC_API_KEY" \
    -d '{
          "issuer_url": "https://token.actions.githubusercontent.com",
          "name": "github-actions"
        }'
```

### Response (200)

```json
{
  "id": "fdis_01SDCCSbTxrXDpWc1phhtcfK",
  "archived_at": "2019-12-27T18:11:19.117Z",
  "archived_by_actor_id": "archived_by_actor_id",
  "check_jti": true,
  "created_at": "2024-10-30T23:58:27.427722Z",
  "created_by_actor_id": "created_by_actor_id",
  "issuer_url": "https://token.actions.githubusercontent.com",
  "jwks": {
    "type": "discovery",
    "ca_cert_pem": "ca_cert_pem",
    "discovery_base": "discovery_base"
  },
  "jwks_polling_disabled_at": "2019-12-27T18:11:19.117Z",
  "max_jwt_lifetime_seconds": 0,
  "name": "github-actions",
  "poll_status": {
    "consecutive_failures": 0,
    "last_fetched_at": "2019-12-27T18:11:19.117Z",
    "next_poll_at": "2019-12-27T18:11:19.117Z"
  },
  "type": "federation_issuer",
  "updated_at": "2024-10-30T23:58:27.427722Z",
  "updated_by_actor_id": "updated_by_actor_id"
}
```
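
The request above relies on the defaults. As a sketch of the optional fields, the version below registers an `explicit_url` issuer with a custom CA, which means escaping the PEM's newlines for JSON. The function names, the `OAUTH_ACCESS_TOKEN` variable, the `internal-idp` name, the `ca.pem` file, and the `example.com` URLs are hypothetical.

```bash
# Hypothetical helper: read PEM text on stdin and turn each line break into a
# literal \n so the text fits inside a JSON string.
pem_to_json() {
  tr -d '\r' | awk '{ printf "%s%s", $0, "\\n" }'
}

# Hypothetical helper: $1 = path to a PEM CA file (at most 8192 characters).
# The issuer URL, name, JWKS URL, and lifetime are placeholder values.
build_body() {
  ca=$(pem_to_json < "$1")
  printf '{"issuer_url":"%s","name":"%s","max_jwt_lifetime_seconds":%s,' \
    https://idp.example.com internal-idp 7200
  printf '"jwks":{"type":"explicit_url","url":"%s","ca_cert_pem":"%s"}}\n' \
    https://idp.example.com/keys "$ca"
}

# Sends the body on stdin. Assumption: OAUTH_ACCESS_TOKEN holds an OAuth
# access token with the org:admin scope.
create_issuer() {
  build_body "$1" | curl -sS https://api.anthropic.com/v1/organizations/federation_issuers \
    -H 'Content-Type: application/json' \
    -H 'anthropic-version: 2026-10-21' \
    -H "Authorization: Bearer $OAUTH_ACCESS_TOKEN" \
    --data-binary @-
}

# Usage: create_issuer ca.pem
```

In this mode `issuer_url` is only compared with the JWT's `iss` claim; keys are fetched from `jwks.url`, with the supplied CA used for TLS verification.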