---
title: Create Federation Rule
url: https://platform.claude.com/docs/en/api/organization/federation/rules/create
---

# Create Federation Rule

**POST** `/v1/organizations/federation_rules`

**Requires an OAuth access token with the `org:admin` scope**, from `ant auth login --scope org:admin` or a workload identity federation rule; Admin API keys are not accepted. See [Manage WIF with the Admin API](https://platform.claude.com/docs/en/manage-claude/wif-admin-api?sdk=http).

Create a federation rule owned by your organization.

The referenced issuer and the target service account must already exist
in the same organization; invalid references are rejected with a 400
error. The workspace reference is also validated, but the service
account's workspace membership is not checked at rule creation. It is
checked at token exchange, which resolves a single enabled workspace per
call and is rejected unless the target service account is a member of
that workspace (it is implicitly a member of the default workspace).

Rules on well-known shared issuers (GitHub Actions, GitLab, Buildkite,
Terraform Cloud, Google) must constrain tenant identity via an
identity-bearing claim, a tenant-pinning subject prefix (such as
`repo:YOUR_ORG/...`), or a CEL condition referencing one of those
identity claims (e.g. `claims.repository_owner`).

With an OAuth token, you can manage rules whose `oauth_scope` is
`workspace:developer` or `workspace:inference`. For other scopes, you may
need a Console session. See
[Permissions and constraints](https://platform.claude.com/docs/en/manage-claude/wif-admin-api?sdk=http#permissions-and-constraints).
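
As a minimal sketch of the three tenant-pinning options, the `match` fragments below assume a GitHub Actions issuer and a hypothetical organization named `my-org`. The variable names are also hypothetical, and which claims count as identity-bearing for other issuers is not covered here.

```bash
# Assumption: GitHub Actions issuer; "my-org" and the variable names are hypothetical.

# Option 1: exact match on an identity-bearing claim.
match_by_claim='{"claims": {"repository_owner": "my-org"}}'

# Option 2: subject prefix that pins the tenant (trailing * makes it a prefix match).
match_by_prefix='{"subject_prefix": "repo:my-org/*"}'

# Option 3: CEL condition referencing an identity claim (inner quotes are JSON-escaped).
match_by_condition='{"condition": "claims.repository_owner == \"my-org\""}'

printf '%s\n' "$match_by_claim" "$match_by_prefix" "$match_by_condition"
```

Any one of these values could be used as the `match` field of the request body.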

## Headers

- `"anthropic-version": optional string`

  The version of the Claude API you want to use.

  See [versioning and version history](https://platform.claude.com/docs/en/api/versioning?sdk=http) for details.

## Body parameters

- `issuer_id: string`

  Tagged ID of the federation issuer.

- `match: FederationRuleMatch`

  Conditions the verified JWT must satisfy for this rule to apply. At least one of `subject_prefix` (other than a wildcard-only value like `*`), `claims`, or `condition` is required; `audience` alone is not sufficient, and neither is an `iss` entry in `claims` that equals the issuer's own `issuer_url`.

  - `audience: optional string or null`

    Exact match against the `aud` claim (against any element if the claim is an array). When omitted, the JWT's `aud` must still equal Anthropic's expected audience for the issuer; setting this field overrides that default.

    maxLength: 1024

  - `claims: optional map[string] or null`

    Exact-match `{claim: value}` pairs against top-level claims. Only string-valued claims can be matched; use `condition` for non-string claims.

  - `condition: optional string or null`

    CEL expression over claims for logic the structural fields can't express. Must evaluate to a boolean and may reference only the `claims` variable; a constant-true expression (such as `true`) is rejected with 400.

    maxLength: 4096

  - `subject_prefix: optional string or null`

    Matches the verified JWT's `sub` claim. Exact match unless the value ends with `*`, in which case it is a prefix match. Example: `repo:my-org/my-repo:ref:refs/heads/main`.

    maxLength: 1024

- `name: string`

  Slug identifier (lowercase letters, digits, hyphens). Unique within the organization; a duplicate name returns 409.

  minLength: 1, maxLength: 255

- `oauth_scope: string`

  Space-separated OAuth scopes. With an OAuth token, you can set `workspace:developer` or `workspace:inference`. To set other scopes, such as `org:admin`, you may need a Console session. See [Permissions and constraints](https://platform.claude.com/docs/en/manage-claude/wif-admin-api?sdk=http#permissions-and-constraints).

  minLength: 1

- `target: ServiceAccountTarget`

  Identity that tokens minted via this rule act as. Currently always a `service_account` target.

  - `type: "service_account"`

  - `service_account_id: string`

    Tagged ID of the service account to mint tokens for.

  - `service_account_name: optional string or null`

    Service account's display name at read time. Ignored on writes.

- `applies_to_all_workspaces: optional boolean`

  When true, enables this rule for every workspace in the organization (including workspaces created later).

- `attributes: optional map[string] or null`

  CEL expressions `{name: expr}` extracting named values from claims. Not yet supported; any non-empty value is rejected with 400.

- `description: optional string or null`

  Optional free-text description.

  maxLength: 2000

- `token_lifetime_seconds: optional number`

  Lifetime in seconds for access tokens minted via this rule (60-86400). Defaults to 3600 (1h). Minted tokens are capped at `max(60, min(this value, 2 × remaining assertion validity))` seconds.

  minimum: 60, maximum: 86400

- `workspace_id: optional string or null`

  Tagged ID of the workspace to enable this rule for. Required unless `applies_to_all_workspaces` is true. Additional workspaces can be added via the `/federation_rules/{federation_rule_id}/workspaces` sub-resource.
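
The minimum requirements on `match` can be sketched as a client-side pre-check. The helper `match_is_sufficient`, its `name=value` argument format, and the issuer URL are hypothetical. It is a rough approximation: it only catches the literal condition `true`, and it does not check the tenant-pinning requirement for shared issuers.

```bash
# Hypothetical pre-check; the server's validation is authoritative.
# Usage: match_is_sufficient ISSUER_URL SUBJECT_PREFIX CONDITION [CLAIM=VALUE ...]
match_is_sufficient() {
  issuer_url=$1
  prefix=$2
  condition=$3
  shift 3

  # A constant-true condition is rejected; only the literal "true" is detected here.
  if [ "$condition" = "true" ]; then return 1; fi

  # A subject prefix counts unless it consists only of wildcards.
  if [ -n "$(printf '%s' "$prefix" | tr -d '*')" ]; then return 0; fi

  # Any other non-empty condition counts.
  if [ -n "$condition" ]; then return 0; fi

  # A claim counts unless it is an iss entry equal to the issuer's own URL.
  for pair in "$@"; do
    if [ "$pair" != "iss=$issuer_url" ]; then return 0; fi
  done

  # audience is not an input because it is never sufficient on its own.
  return 1
}

issuer='https://issuer.example.com' # hypothetical issuer_url
match_is_sufficient "$issuer" '*' '' "iss=$issuer" || echo "insufficient"
match_is_sufficient "$issuer" '' '' 'ref=refs/heads/main' && echo "sufficient"
```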
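
The exact-versus-prefix behavior of `subject_prefix` can be sketched as follows. The helper `subject_matches` is hypothetical, and it assumes that only a trailing `*` is special and that any other `*` is compared literally.

```bash
# Hypothetical helper. Usage: subject_matches SUBJECT_PREFIX SUB_CLAIM
subject_matches() {
  pattern=$1
  sub=$2
  case $pattern in
    *\*)
      # Trailing *: drop it and compare the rest as a literal prefix.
      prefix=${pattern%\*}
      case $sub in
        "$prefix"*) return 0 ;;
        *) return 1 ;;
      esac
      ;;
    *)
      # No trailing *: require an exact match (assumption: inner * is literal).
      [ "$sub" = "$pattern" ]
      ;;
  esac
}

sub_claim='repo:my-org/my-repo:ref:refs/heads/main'
subject_matches 'repo:my-org/my-repo:*' "$sub_claim" && echo "prefix match"
subject_matches 'repo:my-org/my-repo' "$sub_claim" || echo "no exact match"
```

Under these semantics, ending the prefix at a delimiter matters: `repo:my-org*` would also match a subject starting with `repo:my-org-other/`, while `repo:my-org/*` would not.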
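
The cap described for `token_lifetime_seconds` can be worked through numerically. This is a minimal sketch; the helper `token_lifetime_cap` and the sample inputs are hypothetical, and remaining assertion validity is assumed to be in whole seconds.

```bash
# Hypothetical helper: max(60, min(configured, 2 * remaining)).
# Usage: token_lifetime_cap TOKEN_LIFETIME_SECONDS REMAINING_ASSERTION_SECONDS
token_lifetime_cap() {
  configured=$1
  doubled=$((2 * $2))
  smaller=$((configured < doubled ? configured : doubled))
  echo $((smaller > 60 ? smaller : 60))
}

token_lifetime_cap 3600 7200 # 3600: the configured value is the limit
token_lifetime_cap 3600 300  # 600: twice the remaining validity is the limit
token_lifetime_cap 3600 10   # 60: the floor applies
```

Raising `token_lifetime_seconds` therefore has no effect once twice the assertion's remaining validity is the smaller term.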

## Returns

- `FederationRule object`

  Authorization rule binding an external OIDC identity to Anthropic.

  At token exchange, the rule's match conditions are evaluated and an OAuth
  access token is minted for the resolved target. The token is scoped to a
  single workspace where the rule is enabled; when the rule is enabled for
  more than one, the caller chooses the workspace at exchange time. For
  rules enabled via `workspace_ids` or `applies_to_all_workspaces`, the
  target service account must be a member of that workspace (it is
  implicitly a member of the default workspace). Rules carrying only the
  legacy `workspace_id` binding do not enforce this membership check.

  - `type: "federation_rule"`

    default: federation_rule

  - `id: string`

    Tagged ID of the federation rule.

  - `applies_to_all_workspaces: boolean`

    When true, this rule is enabled for every workspace in the organization (including ones created after the rule), and `workspace_ids` is ignored at exchange time.

  - `archived_at: string or null`

    If set, this rule is archived and rejects token exchange.

    format: date-time

  - `archived_by_actor_id: string or null`

    Tagged ID (`user_`/`svac_`) of the actor that archived this rule.

  - `attributes: map[string] or null`

    CEL expressions extracting named values from claims. Not yet supported; always null.

  - `created_at: string`

    When this rule was created.

    format: date-time

  - `created_by_actor_id: string or null`

    Tagged ID (`user_`/`svac_`) of the actor that created this rule.

  - `description: string or null`

    Optional free-text description.

  - `issuer_id: string`

    Tagged ID of the issuer whose tokens this rule accepts.

  - `issuer_name: string or null`

    Issuer's display name at read time.

  - `match: FederationRuleMatch`

    Conditions the verified JWT must satisfy for this rule to apply. All populated matcher fields must pass.

    - `audience: optional string or null`

      Exact match against the `aud` claim (against any element if the claim is an array). When omitted, the JWT's `aud` must still equal Anthropic's expected audience for the issuer; setting this field overrides that default.

      maxLength: 1024

    - `claims: optional map[string] or null`

      Exact-match `{claim: value}` pairs against top-level claims. Only string-valued claims can be matched; use `condition` for non-string claims.

    - `condition: optional string or null`

      CEL expression over claims for logic the structural fields can't express. Must evaluate to a boolean and may reference only the `claims` variable; a constant-true expression (such as `true`) is rejected with 400.

      maxLength: 4096

    - `subject_prefix: optional string or null`

      Matches the verified JWT's `sub` claim. Exact match unless the value ends with `*`, in which case it is a prefix match. Example: `repo:my-org/my-repo:ref:refs/heads/main`.

      maxLength: 1024

  - `name: string`

    Admin-chosen slug identifier.

  - `oauth_scope: string`

    Space-separated OAuth scopes granted on the minted token.

  - `target: ServiceAccountTarget`

    What this rule targets. Check `type` before reading the other fields. Tokens minted via a rule whose target `type` is `service_account` act as that service account.

    - `type: "service_account"`

    - `service_account_id: string`

      Tagged ID of the service account to mint tokens for.

    - `service_account_name: optional string or null`

      Service account's display name at read time. Ignored on writes.

  - `token_lifetime_seconds: number`

    Lifetime in seconds of access tokens minted via this rule. Minted tokens are capped at `max(60, min(this value, 2 × remaining assertion validity))` seconds.

  - `updated_at: string`

    When this rule was last updated.

    format: date-time

  - `updated_by_actor_id: string or null`

    Tagged ID (`user_`/`svac_`) of the actor that last updated this rule.

  - `workspace_id: string or null`

    Legacy single-workspace binding. Prefer `workspace_ids` and the `/federation_rules/{federation_rule_id}/workspaces` sub-resource for managing workspace enablement.

  - `workspace_ids: array of string`

    Tagged IDs of the workspaces this rule is enabled for. May be empty for older rules that only carry the legacy `workspace_id` binding. Ignored at exchange time when `applies_to_all_workspaces` is true (the list may still be non-empty).
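
The interaction of `archived_at`, `applies_to_all_workspaces`, `workspace_ids`, and the legacy `workspace_id` can be sketched as a single check. The helper `rule_enabled_for` and the workspace IDs are hypothetical. `workspace_ids` may be empty for older rules that only carry the legacy `workspace_id` binding. Match conditions and service account membership are not modeled.

```bash
# Hypothetical helper; pass an empty string for null fields.
# Usage: rule_enabled_for REQUESTED ARCHIVED_AT APPLIES_TO_ALL LEGACY_ID [WORKSPACE_ID ...]
rule_enabled_for() {
  requested=$1
  archived_at=$2
  applies_to_all=$3
  legacy_id=$4
  shift 4

  # Archived rules reject token exchange.
  if [ -n "$archived_at" ]; then return 1; fi

  # workspace_ids is ignored when the rule applies to all workspaces.
  if [ "$applies_to_all" = "true" ]; then return 0; fi

  # Older rules may carry only the legacy binding, with an empty workspace_ids.
  if [ "$#" -eq 0 ]; then
    if [ -n "$legacy_id" ] && [ "$requested" = "$legacy_id" ]; then return 0; fi
    return 1
  fi

  # Otherwise the requested workspace must appear in workspace_ids.
  for id in "$@"; do
    if [ "$id" = "$requested" ]; then return 0; fi
  done
  return 1
}

# Hypothetical workspace IDs.
rule_enabled_for wrkspc_c '' false '' wrkspc_a wrkspc_b || echo "not enabled"
rule_enabled_for wrkspc_b '' false '' wrkspc_a wrkspc_b && echo "enabled"
```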

## Errors

In addition to the codes below, this method can return the general [HTTP errors](https://platform.claude.com/docs/en/api/errors?sdk=http).

Each code below is the value of `error.details.error_code` in the response body.

- `sandbox_egress_restricted` (HTTP status 403)

  The request came from a Claude sandbox with restricted network access, and such sandboxes cannot call this endpoint. Send it from outside the sandbox, or from a sandbox with unrestricted network access.
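
As a minimal sketch, a script could branch on the statuses this page mentions (200, 400, 403, 409). The helper `explain_create_result`, its messages, and the trimmed sample body are hypothetical, and it uses a plain substring check in place of a JSON parser.

```bash
# Hypothetical helper. Usage: explain_create_result HTTP_STATUS RESPONSE_BODY
explain_create_result() {
  case $1 in
    200) echo "created" ;;
    400) echo "invalid request: check references, match, and attributes" ;;
    409) echo "duplicate name: choose another slug" ;;
    403)
      # Substring check stands in for parsing error.details.error_code.
      case $2 in
        *'"sandbox_egress_restricted"'*) echo "blocked: retry outside the restricted sandbox" ;;
        *) echo "forbidden" ;;
      esac
      ;;
    *) echo "see general HTTP errors (status $1)" ;;
  esac
}

# Hypothetical body, trimmed to the field being checked.
body='{"error": {"details": {"error_code": "sandbox_egress_restricted"}}}'
explain_create_result 403 "$body"
```

With curl, `-o response.json -w '%{http_code}'` writes the body to a file and prints the status code, which supplies both arguments.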

## Example

```bash
curl https://api.anthropic.com/v1/organizations/federation_rules \
    -H 'Content-Type: application/json' \
    -H 'anthropic-version: 2026-10-21' \
    -H "Authorization: Bearer $ANTHROPIC_API_KEY" \
    -d '{
          "issuer_id": "fdis_01SDCCSbTxrXDpWc1phhtcfK",
          "match": {
            "claims": {
              "event_name": "push",
              "ref": "refs/heads/main",
              "repository_id": "123456789",
              "repository_owner_id": "987654321"
            }
          },
          "name": "prod-deploy-pipeline",
          "oauth_scope": "workspace:developer",
          "target": {
            "service_account_id": "svac_01SDCCSbTxrXDpWc1phhtcfK",
            "type": "service_account"
          },
          "workspace_id": "wrkspc_01AbCdEfGhJkLmNpQrStUvWx"
        }'
```

### Response (200)

```json
{
  "id": "fdrl_01SDCCSbTxrXDpWc1phhtcfK",
  "applies_to_all_workspaces": true,
  "archived_at": "2019-12-27T18:11:19.117Z",
  "archived_by_actor_id": "archived_by_actor_id",
  "attributes": {
    "foo": "string"
  },
  "created_at": "2024-10-30T23:58:27.427722Z",
  "created_by_actor_id": "created_by_actor_id",
  "description": "description",
  "issuer_id": "issuer_id",
  "issuer_name": "issuer_name",
  "match": {
    "audience": "audience",
    "claims": {
      "foo": "string"
    },
    "condition": "condition",
    "subject_prefix": "subject_prefix"
  },
  "name": "prod-deploy-pipeline",
  "oauth_scope": "oauth_scope",
  "target": {
    "service_account_id": "svac_01SDCCSbTxrXDpWc1phhtcfK",
    "type": "service_account",
    "service_account_name": "service_account_name"
  },
  "token_lifetime_seconds": 0,
  "type": "federation_rule",
  "updated_at": "2024-10-30T23:58:27.427722Z",
  "updated_by_actor_id": "updated_by_actor_id",
  "workspace_id": "workspace_id",
  "workspace_ids": [
    "string"
  ]
}
```
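
As a variant of the request above, this sketch uses a `subject_prefix` match, enables the rule for all workspaces (so `workspace_id` is omitted), and shortens the token lifetime. The helpers `build_rule_body` and `create_rule`, the rule name `ci-inference`, the `my-org/my-repo` prefix, and the 900-second lifetime are hypothetical; the IDs are reused from the example request.

```bash
# Hypothetical helper; arguments are inserted without JSON escaping.
# Usage: build_rule_body NAME SUBJECT_PREFIX LIFETIME_SECONDS
build_rule_body() {
  cat <<EOF
{
  "issuer_id": "fdis_01SDCCSbTxrXDpWc1phhtcfK",
  "match": {"subject_prefix": "$2"},
  "name": "$1",
  "oauth_scope": "workspace:inference",
  "target": {
    "service_account_id": "svac_01SDCCSbTxrXDpWc1phhtcfK",
    "type": "service_account"
  },
  "applies_to_all_workspaces": true,
  "token_lifetime_seconds": $3
}
EOF
}

# Hypothetical helper. Usage: create_rule ORG_ADMIN_OAUTH_TOKEN JSON_BODY
create_rule() {
  curl https://api.anthropic.com/v1/organizations/federation_rules \
    -H 'Content-Type: application/json' \
    -H 'anthropic-version: 2026-10-21' \
    -H "Authorization: Bearer $1" \
    -d "$2"
}

# Build and print the body for review; no request is sent here.
rule_body=$(build_rule_body ci-inference 'repo:my-org/my-repo:*' 900)
printf '%s\n' "$rule_body"
```

To send the request, call `create_rule` with an `org:admin` OAuth access token and `"$rule_body"`.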