---
title: Create Invite
url: https://platform.claude.com/docs/en/api/organization/invites/create
---

# Create Invite

**POST** `/v1/organizations/invites`

Invite a user to join the organization by email.

On plans that draw members from a finite pool of purchased seats, the invite automatically consumes a seat from the lowest tier with availability; there is no seat-tier parameter. When no seat is free, the request fails with a 400 error rather than purchasing a seat.
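
The seat rule can be modeled locally, for example to predict which tier an invite is likely to consume. This is a minimal sketch of the described behavior, not the server's implementation; the `pick_seat_tier` helper, the tier names, and the `tier:free_seats` input format are hypothetical.

```bash
# Hypothetical local model of seat selection; it makes no API call.
# Assumed input: "tier:free_seats" pairs, ordered from lowest tier to highest.
pick_seat_tier() {
  for entry in "$@"; do
    tier=${entry%%:*}
    free=${entry##*:}
    # The first (lowest) tier with a free seat is the one consumed.
    if [ "$free" -gt 0 ]; then
      echo "$tier"
      return 0
    fi
  done
  # No seat is free: fail instead of purchasing one (a 400 from the API).
  echo "no seat available" >&2
  return 1
}

pick_seat_tier tier_low:0 tier_mid:3 tier_high:5  # prints tier_mid
```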

## Headers

- `"anthropic-version": optional string`

  The version of the Claude API you want to use.

  Read more about [versioning and our version history](https://platform.claude.com/docs/en/api/versioning?sdk=http).

## Body parameters

- `email: string`

  Email address of the User to invite.

  format: email

- `role: "billing" or "claude_code_user" or "developer" or 2 more`

  Role for the invited User.

  The accepted values depend on the organization type. Console and API organizations accept `user`, `developer`, `billing`, and `claude_code_user`; `admin` cannot be assigned through the API. Claude Enterprise organizations accept `user` and `managed`; inviting with the `managed` role requires the `write:rbac_groups` scope in addition to `write:members`.

  - `"billing"`

  - `"claude_code_user"`

  - `"developer"`

  - `"managed"`

  - `"user"`

- `rbac_group_ids: optional array of string`

  RBAC group IDs to assign to the User when the Invite is accepted. A non-empty array is accepted only for a Claude Enterprise organization with RBAC groups, and requires the key to carry the `write:rbac_groups` scope.

  maxItems: 100
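
The `role` and `rbac_group_ids` rules above can be checked before a request is sent. This is a minimal client-side sketch: the `check_invite_params` helper and the `console` and `enterprise` labels are hypothetical (`console` stands for both Console and API organizations), and it does not check whether an Enterprise organization actually has RBAC groups.

```bash
# Hypothetical preflight check. Usage: check_invite_params ORG_TYPE ROLE GROUP_COUNT
# ORG_TYPE labels ("console", "enterprise") are assumptions, not API values.
# Prints "write:rbac_groups" when that scope is required, otherwise "none".
check_invite_params() {
  org_type=$1
  role=$2
  group_count=$3

  # Accepted roles depend on the organization type; "admin" is never accepted.
  case "$org_type:$role" in
    console:user | console:developer | console:billing | console:claude_code_user) ;;
    enterprise:user | enterprise:managed) ;;
    *)
      echo "role '$role' is not accepted for '$org_type'" >&2
      return 1
      ;;
  esac

  # rbac_group_ids holds at most 100 items.
  if [ "$group_count" -gt 100 ]; then
    echo "too many RBAC group IDs" >&2
    return 1
  fi

  # A non-empty array is accepted only for Claude Enterprise organizations.
  if [ "$group_count" -gt 0 ] && [ "$org_type" != "enterprise" ]; then
    echo "RBAC groups require a Claude Enterprise organization" >&2
    return 1
  fi

  # Both the managed role and a non-empty group list need write:rbac_groups.
  if [ "$role" = "managed" ] || [ "$group_count" -gt 0 ]; then
    echo "write:rbac_groups"
  else
    echo "none"
  fi
}

check_invite_params console developer 0   # prints none
check_invite_params enterprise managed 0  # prints write:rbac_groups
```

The API remains the authority on these rules; a local check only catches obvious mismatches earlier.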

## Returns

- `OrganizationInvite object`

  - `type: "invite"`

    Object type.

    For Invites, this is always `"invite"`.

    default: invite

  - `id: string`

    ID of the Invite.

  - `accepted_at: string or null`

    RFC 3339 datetime string indicating when the Invite was accepted, or null if it has not been accepted.

    format: date-time

  - `created_by: OrganizationInviteActor or null`

    Who sent the Invite: a User, a service account, an Admin API key, an API key, or Anthropic staff. Null if the sender isn't recorded.

    - `OrganizationInviteUserActor object`

      - `type: "user_actor"`

        Actor type. Always `"user_actor"` for a User.

        default: user_actor

      - `user_id: string`

        ID of the User who sent the Invite.

    - `OrganizationInviteServiceAccountActor object`

      - `type: "service_account_actor"`

        Actor type. Always `"service_account_actor"` for a service account.

        default: service_account_actor

      - `service_account_id: string`

        ID of the service account that sent the Invite.

    - `OrganizationInviteAdminAPIKeyActor object`

      - `type: "admin_api_key_actor"`

        Actor type. Always `"admin_api_key_actor"` for an Admin API key.

        default: admin_api_key_actor

      - `admin_api_key_id: string`

        ID of the Admin API key that sent the Invite.

    - `OrganizationInviteAPIActor object`

      - `type: "api_actor"`

        Actor type. Always `"api_actor"` for an API key.

        default: api_actor

      - `api_key_id: string`

        ID of the API key that sent the Invite.

    - `OrganizationInviteAnthropicActor object`

      - `type: "anthropic_actor"`

        Actor type. Always `"anthropic_actor"` for Anthropic staff.

        default: anthropic_actor

      - `email_address: unknown or null`

        Always null. Anthropic staff aren't named.

  - `email: string`

    Email of the User being invited.

  - `expires_at: string`

    RFC 3339 datetime string indicating when the Invite expires.

    format: date-time

  - `invited_at: string`

    RFC 3339 datetime string indicating when the Invite was created.

    format: date-time

  - `rbac_group_ids: array of string`

    RBAC group IDs recorded on the Invite (Claude Enterprise organizations), to be assigned to the User when the Invite is accepted. `[]` when none.

  - `role: OrganizationRole`

    Organization role of the invited User.

    - `"admin"`

    - `"billing"`

    - `"claude_code_user"`

    - `"developer"`

    - `"managed"`

    - `"membership_admin"`

    - `"owner"`

    - `"primary_owner"`

    - `"user"`

  - `status: "accepted" or "deleted" or "expired" or "pending"`

    Status of the Invite.

    - `"accepted"`

    - `"deleted"`

    - `"expired"`

    - `"pending"`

## Errors

In addition to the codes below, any method can return the general [HTTP errors](https://platform.claude.com/docs/en/api/errors?sdk=http).

Each code below is the value of `error.details.error_code` in the response body.

- `already_member` (HTTP status 400)

  The email address already belongs to a user in the organization. The message names the user.

- `cannot_invite_emails_with_unverified_domains` (HTTP status 400)

  The email address's domain is not one of the verified domains of the organization's parent organization.

- `email_domain_not_allowed` (HTTP status 400)

  The organization restricts invites to an allowed list of email domains, and the list is empty or does not include the email address's domain.

- `invite_already_exists` (HTTP status 400)

  A pending invite already exists for the email address. The message names the invite.

- `org_member_limit_exceeded` (HTTP status 400)

  The organization has reached the member limit that Anthropic set for it. Pending invites count toward the limit.

- `rbac_group_grants_owner_access` (HTTP status 400)

  A role attached to an RBAC Group in the request grants owner access, so this API does not add members to that group (directly or through an invite), remove its members, or delete it. Make the change in the organization's admin settings in Claude.

- `rbac_group_owner_access_unconfirmed` (HTTP status 400)

  The API could not finish checking whether an RBAC Group in the request grants owner access, so it made no change. Retrying the same request will not help. Make the change in the organization's admin settings in Claude.

- `sandbox_egress_restricted` (HTTP status 403)

  The request came from a Claude sandbox with restricted network access, and such sandboxes are not allowed to make this request. Send it from outside the sandbox, or from a sandbox with unrestricted network access.
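
A client can branch on `error.details.error_code` instead of matching message text. This is a minimal sketch of one possible policy; the helper names and the action labels are hypothetical, treating `already_member` and `invite_already_exists` as skippable is an assumption, and `error_code_of` assumes `jq` is installed.

```bash
# Hypothetical helper (assumes jq): reads an error body on stdin and prints
# error.details.error_code, or nothing when the field is absent.
error_code_of() {
  jq -r '.error.details.error_code // empty'
}

# Hypothetical helper: maps an error code to a made-up action label.
invite_next_step() {
  case "$1" in
    # Assumption: the user is already covered, so there is nothing to do.
    already_member | invite_already_exists)
      echo "skip" ;;
    cannot_invite_emails_with_unverified_domains | email_domain_not_allowed)
      echo "check-email-domain" ;;
    # Pending invites count toward the member limit.
    org_member_limit_exceeded)
      echo "check-member-limit" ;;
    # These changes belong in the organization's admin settings in Claude.
    rbac_group_grants_owner_access | rbac_group_owner_access_unconfirmed)
      echo "use-admin-settings" ;;
    sandbox_egress_restricted)
      echo "resend-outside-restricted-sandbox" ;;
    # Any other value, including an empty one, falls back to general handling.
    *)
      echo "see-general-http-errors" ;;
  esac
}

invite_next_step invite_already_exists  # prints skip
```

With a saved error body (here a hypothetical `error.json`), the two helpers combine as `invite_next_step "$(error_code_of < error.json)"`.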

## Example

```bash
curl https://api.anthropic.com/v1/organizations/invites \
    -H 'Content-Type: application/json' \
    -H 'anthropic-version: 2026-10-21' \
    -H "Authorization: Bearer $ANTHROPIC_API_KEY" \
    -d '{
          "email": "user@example.com",
          "role": "user"
        }'
```

### Response (200)

```json
{
  "id": "invite_015gWxCN9Hfg2QhZwTK7Mdeu",
  "accepted_at": "2019-12-27T18:11:19.117Z",
  "created_by": {
    "type": "user_actor",
    "user_id": "user_01WxYzAbCdEfGhJkMnPqRsTu"
  },
  "email": "user@example.com",
  "expires_at": "2024-11-20T23:58:27.427722Z",
  "invited_at": "2024-10-30T23:58:27.427722Z",
  "rbac_group_ids": [
    "string"
  ],
  "role": "admin",
  "status": "pending",
  "type": "invite"
}
```
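
For a Claude Enterprise organization with RBAC groups, the same request can carry the `managed` role and a group assignment. This is a minimal sketch that reuses the URL and headers from the example request; the helper names and `example-group-id` are hypothetical, and it assumes the key carries both `write:members` and `write:rbac_groups`.

```bash
# Hypothetical helper. Usage: build_managed_invite EMAIL GROUP_ID
# Assumption: inputs contain no characters that need JSON escaping.
build_managed_invite() {
  printf '{"email": "%s", "role": "managed", "rbac_group_ids": ["%s"]}\n' "$1" "$2"
}

# Hypothetical helper: sends the invite. Assumes ANTHROPIC_API_KEY is set and
# the key carries write:members and write:rbac_groups.
send_managed_invite() {
  curl https://api.anthropic.com/v1/organizations/invites \
      -H 'Content-Type: application/json' \
      -H 'anthropic-version: 2026-10-21' \
      -H "Authorization: Bearer $ANTHROPIC_API_KEY" \
      -d "$(build_managed_invite "$1" "$2")"
}

# Preview the request body without sending it (placeholder group ID).
build_managed_invite user@example.com example-group-id
```

Call `send_managed_invite` with a real email address and RBAC group ID to create the Invite. The groups are assigned only when the Invite is accepted.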