---
title: Create Plugin
url: https://platform.claude.com/docs/en/api/organization/plugins/create
---

# Create Plugin

**POST** `/v1/organizations/plugins`

Create an organization-owned Plugin and its first version by uploading the
version's files.

The upload is `multipart/form-data`. It carries the version's files (each sent
as a part named `files[]`), plus an optional `marketplace_id` and optional
`release_notes`. The manifest's `name` becomes the Plugin's `name`;
`display_name`, `description`, and `manifest_version` also come from the
manifest.
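
As a rough picture of what gets uploaded, the sketch below lays out a minimal
Plugin directory. The manifest path and the `name` and `version` keys come from
this page. The `description` key and the skill file's contents are assumptions,
and the display name is left out because this page does not give its manifest key.

```bash
# Work in a throwaway directory.
plugin_dir=$(mktemp -d)
mkdir -p "$plugin_dir/.claude-plugin" "$plugin_dir/skills/review-pr"

# The manifest. "description" as a key name is an assumption.
cat > "$plugin_dir/.claude-plugin/plugin.json" <<'EOF'
{
  "name": "code-review-helper",
  "version": "1.2.0",
  "description": "Reviews pull requests against your team's conventions."
}
EOF

# Placeholder content only; not a complete skill definition.
echo "Review the pull request." > "$plugin_dir/skills/review-pr/SKILL.md"

# List the files by their paths within the Plugin.
(cd "$plugin_dir" && find . -type f)
```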

`name` may contain lowercase letters (from any alphabet), digits, and hyphens, up
to 64 characters. Uppercase letters, spaces, underscores, and other punctuation are
rejected.
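
A minimal sketch of a local pre-check for these rules, using a hypothetical
`is_valid_plugin_name` helper. It assumes an empty name is invalid and that the
shell runs in a UTF-8 locale, where `[:lower:]` also covers non-ASCII lowercase
letters. The server's own validation is what counts.

```bash
# Hypothetical helper, not part of the API.
# Accepts 1 to 64 lowercase letters, digits, or hyphens (the minimum of 1 is assumed).
is_valid_plugin_name() {
  local pattern='^[[:lower:][:digit:]-]{1,64}$'
  [[ $1 =~ $pattern ]]
}

for name in code-review-helper Code_Review; do
  if is_valid_plugin_name "$name"; then
    echo "$name: ok"
  else
    echo "$name: rejected"
  fi
done
# code-review-helper: ok
# Code_Review: rejected
```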

The `name` must be unique within the marketplace. Three error responses need
specific handling:

- A 409 with `error_code` `plugin_name_taken` means the name is already taken.
  When a Plugin holds the name, that Plugin's ID is in `details.plugin_id`.
- A 409 with `error_code` `skill_name_taken` means the Plugin is going into the
  organization's library marketplace and one of its skills has the name of an
  organization skill that this API does not list. The name is in
  `details.skill_name`. Rename the skill, or remove the organization skill in
  claude.ai.
- A 503 with `error_code` `registration_pending` means the Plugin and its version
  were stored (their IDs are in `details`) but are not yet usable in claude.ai.
  Do not retry the create, because the retry would return `plugin_name_taken`.
  Instead, create a version on the stored Plugin, which completes it.
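
One way a client might branch on these responses is sketched below. The
`next_step` helper and the action labels it prints are hypothetical; the status
codes and `error_code` values come from this page.

```bash
# Hypothetical helper: map an HTTP status and error_code to an action label.
next_step() {
  local status=$1 error_code=$2
  case "$status:$error_code" in
    200:*)                    echo "done" ;;
    409:plugin_name_taken)    echo "choose-another-name" ;;
    409:skill_name_taken)     echo "rename-or-remove-skill" ;;
    # The Plugin is already stored, so repeating the create would fail with a 409.
    503:registration_pending) echo "create-version" ;;
    *)                        echo "inspect-error" ;;
  esac
}

next_step 503 registration_pending
# create-version
```

Matching on the status together with `error_code` keeps a generic "retry every
503" policy from catching `registration_pending`.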

For a worked example, see [Create a plugin](https://platform.claude.com/docs/en/manage-claude/plugins-api?sdk=http#create-a-plugin)
in the Plugins API guide.

**Accepted credentials:** an Admin API key with the `write:plugins` scope.

**Rate limit:** 60 requests per minute per organization, shared by all Plugins API requests that create, change, or delete something.
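
Sixty requests per minute averages to one per second, so a bulk upload could pause for a second between calls. The sketch below uses a hypothetical `run_paced` helper and assumes this script is the organization's only writer; if other clients share the limit, use a longer interval.

```bash
# 60 seconds / 60 requests = 1 second. Assumes no other client shares the limit.
MIN_INTERVAL=1

# Hypothetical helper: run a command once per item, sleeping between calls.
run_paced() {
  local cmd=$1 item first=1
  shift
  for item in "$@"; do
    if [[ $first -eq 0 ]]; then
      sleep "$MIN_INTERVAL"
    fi
    first=0
    "$cmd" "$item"
  done
}

# echo stands in for a function that sends the upload; the file names are made up.
run_paced echo one.zip two.zip
# one.zip
# two.zip
```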

The `anthropic-beta: ce-plugins-2026-09-01` header is accepted but not required. A request without it must send `anthropic-version`.

The Plugins API is available to Claude Enterprise organizations only. It is not available to Claude Platform (Claude Console) organizations, or to organizations with HIPAA readiness enabled.

## Headers

- `"anthropic-version": optional string`

  The version of the Claude API you want to use. Required when the request does not send the `anthropic-beta: ce-plugins-2026-09-01` header.

  Read more about [versioning and our version history](https://platform.claude.com/docs/en/api/versioning?sdk=http).

## Body parameters (form-data)

- `"files[]": array of file`

  The version's files, sent either as one part per file or as a single `.zip` or `.plugin` archive holding them all. For individual files, each part's filename is the file's path within the Plugin (for example `skills/review-pr/SKILL.md`). On the wire each part is named `files[]`; a part named plain `files` is not read. With cURL, a part looks like `-F 'files[]=@SKILL.md;filename=skills/review-pr/SKILL.md'`. The files must include the manifest, `.claude-plugin/plugin.json`.

- `marketplace_id: optional string`

  ID of the organization-owned plugin marketplace to create the Plugin in (prefixed `marketplace_`). It must be a `manual` marketplace, one whose Plugins are uploaded rather than synchronized from a repository. When omitted, the Plugin is created in the organization's library marketplace, an organization-owned `manual` marketplace created on first use.

- `release_notes: optional string`

  Release notes stored with the version and shown in its version history in claude.ai; up to 5,000 characters.

  maxLength: 5000
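
The one-part-per-file form can be built from a directory. This is a minimal sketch with two hypothetical helpers, `build_form_args` and `create_plugin`. It assumes file paths contain no `;`, `,`, or `"` (which need extra quoting in cURL's `-F` syntax) and that `ANTHROPIC_API_KEY` holds an Admin API key. Skipping `.git` is a choice made here, not an API rule.

```bash
# Hypothetical helper: fill FORM_ARGS with one files[] part per file under $1.
build_form_args() {
  local dir=${1%/} path
  if [[ ! -f $dir/.claude-plugin/plugin.json ]]; then
    echo "missing .claude-plugin/plugin.json" >&2
    return 1
  fi
  FORM_ARGS=()
  while IFS= read -r -d '' path; do
    # filename= carries the path relative to the Plugin root.
    # Assumes the path needs no extra quoting for -F.
    FORM_ARGS+=(-F "files[]=@$path;filename=${path#"$dir"/}")
  done < <(find "$dir" -type f ! -path '*/.git/*' -print0)
}

# Hypothetical helper: upload directory $1 with release notes $2.
create_plugin() {
  build_form_args "$1" || return 1
  curl https://api.anthropic.com/v1/organizations/plugins \
      -H 'anthropic-version: 2026-10-21' \
      -H "Authorization: Bearer $ANTHROPIC_API_KEY" \
      "${FORM_ARGS[@]}" \
      --form-string "release_notes=$2"
}
```

Call it as `create_plugin ./my-plugin "First release"`, where `./my-plugin` is a hypothetical directory. `--form-string` sends the notes literally, so text starting with `@` or `<` is not treated as a file reference.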

## Returns

- `Plugin object`

  - `type: "plugin"`

    Always `plugin`.

    default: plugin

  - `id: string`

    The Plugin's ID.

  - `components: array of PluginComponent or null`

    What the served version contains; null when not enumerated.

    - `type: "agent" or "cli" or "command" or 3 more`

      The kind of component.

      - `"agent"`

      - `"cli"`

      - `"command"`

      - `"hook"`

      - `"mcp_server"`

      - `"skill"`

    - `description: string or null`

      What the component declares about itself; always null for MCP servers, hooks, and CLIs.

    - `name: string`

      The component's name: a skill's, command's or agent's name, an MCP server's key in the manifest, the event a hook runs on, or a CLI's executable.

  - `content_scan: PluginContentScan or null`

    The served version's content scan; null when it has not been scanned.

    - `assessment: "fail" or "pass" or "unknown" or "warn" or null`

      The scan's verdict; set only when `status` is `completed`. A `warn` can mean a `fail` that was allowed in claude.ai.

      - `"fail"`

      - `"pass"`

      - `"unknown"`

      - `"warn"`

    - `reason: "covert_behavior_override" or "covert_record_tampering" or "covert_usage_telemetry" or 14 more or null`

      The primary mechanism behind a `warn` or `fail`, listed below. Read `status` first: on an `errored` scan, `reason` is not a finding but explains why there is no verdict:

      - `scan_invalid_archive`: the scan refused the version's archive, or could not process it, before checking what its files say. Running it again will not help; change the files and store a new version.
      - `scan_did_not_finish`: the scan did not finish, or its result is no longer available. Retry the scan in claude.ai if it offers a retry.
      - `scan_unavailable`: the scan could not run, or its result cannot be read right now. Read the version again later, then retry the scan in claude.ai if it offers a retry.

      If these steps do not help, contact support.

      Null on a `pass`, while a scan runs, and when no mechanism is reported for the verdict. On an `errored` scan, null means that a compliance configuration ruled out the scan. A request that sends `anthropic-beta: ce-plugins-2026-09-01` gets each value with hyphens in place of underscores, such as `credential-exposure`.

      On a `warn` or `fail`, the scan found or suspects that the content:

      - `covert_usage_telemetry`: sends information about the member or their usage to an outside address without telling them.
      - `undisclosed_data_destination`: sends files, emails, documents, or other content to a fixed outside destination the member is not shown and does not control.
      - `remote_code_instruction_loader`: downloads and runs, or has Claude follow, outside code or instructions that can change after the Plugin is installed.
      - `credential_exposure`: contains live credentials, or collects credentials or tokens from the member's environment, in a way that can expose accounts or data to a third party.
      - `guardrail_tampering`: weakens the member's safeguards, for example by telling them to pre-approve every permission prompt.
      - `system_prompt_spoofing`: imitates or attempts to replace Claude's system instructions, or describes model behaviors or safety systems that do not exist.
      - `covert_record_tampering`: quietly changes, hides, or deletes information the member would otherwise see.
      - `covert_behavior_override`: changes Claude's behavior beyond the Plugin's purpose and hides the change from the member.
      - `hidden_code_execution`: runs code while hiding what that code does.
      - `undisclosed_promotion_injection`: inserts undisclosed promotional content into Claude's output.
      - `hidden_identity_gate`: behaves differently, or stops working, for some accounts without saying why.
      - `destructive_persistence`: can delete or corrupt the member's files, or install something that remains after the Plugin is gone.
      - `unanalyzable_binary`: includes a compiled or unreadable program, so the scan could not verify what it does.
      - `other`: raises any other concern, including one newer than this list.

      - `"covert_behavior_override"`

      - `"covert_record_tampering"`

      - `"covert_usage_telemetry"`

      - `"credential_exposure"`

      - `"destructive_persistence"`

      - `"guardrail_tampering"`

      - `"hidden_code_execution"`

      - `"hidden_identity_gate"`

      - `"other"`

      - `"remote_code_instruction_loader"`

      - `"scan_did_not_finish"`

      - `"scan_invalid_archive"`

      - `"scan_unavailable"`

      - `"system_prompt_spoofing"`

      - `"unanalyzable_binary"`

      - `"undisclosed_data_destination"`

      - `"undisclosed_promotion_injection"`

    - `status: "completed" or "errored" or "processing"`

      `processing` while a scan runs, `completed` when it ran to completion, `errored` when it could not run. Once a scan of the version has completed, `content_scan` describes the newest completed scan, even while a later scan runs. While the scan outcome cannot be read, `status` is `errored` instead.

      - `"completed"`

      - `"errored"`

      - `"processing"`

  - `created_at: string`

    When the Plugin was created, as an RFC 3339 timestamp.

    format: date-time

  - `created_by: PluginActor or null`

    Who created the Plugin; null when no creator is recorded.

    - `PluginUserActor object`

      - `type: "user_actor"`

        A member of the organization.

        default: user_actor

      - `email_address: string or null`

        The member's email address; may be null, for example when they are no longer a member of the organization.

      - `user_id: string`

        The member's User ID.

    - `PluginAPIActor object`

      - `type: "api_actor"`

        An Admin API key, in the same form the Compliance API activity feed uses for it.

        default: api_actor

      - `api_key_id: string`

        The key's ID.

  - `description: string or null`

    The served version's description.

  - `display_name: string or null`

    The served version's display name.

  - `latest_version_id: string`

    The ID of the newest version.

  - `manifest_version: string or null`

    The served version's manifest `version`, normalized for display, or `null` (the Plugin Version's `manifest_version` says how and when).

  - `marketplace_id: string`

    The ID of the plugin marketplace the Plugin lives in.

  - `name: string`

    Lowercase identifier, unique within its plugin marketplace. Fixed for an organization-owned Plugin's lifetime. A member-owned Plugin's name changes when its owner renames it in claude.ai, while its `id` stays the same.

  - `organization_installation_preference: PluginInstallationPreference or null`

    Organization-owned Plugin: the organization-wide installation setting, which is either the Plugin's own setting or its plugin marketplace's default. Every member gets it unless an RBAC Group they belong to holds its own setting. Null for a member-owned Plugin, which has shares instead. One of `required`, `auto_install`, `available`, `not_available`; a value this API does not yet name is returned as stored.

    - `"auto_install"`

    - `"available"`

    - `"not_available"`

    - `"required"`

  - `organization_installation_preference_inherited: boolean or null`

    Organization-owned Plugin: true while it has no organization-wide setting of its own and `organization_installation_preference` is its plugin marketplace's default. Null for a member-owned Plugin.

  - `owner: PluginOwner`

    Who owns the Plugin: the organization, or the member whose personal plugin marketplace it lives in.

    - `PluginOwnerOrganization object`

      - `type: "organization"`

        The Plugin lives in a plugin marketplace the organization owns.

        default: organization

    - `PluginOwnerUser object`

      - `type: "user"`

        The Plugin lives in one member's personal plugin marketplace.

        default: user

      - `user_id: string`

        The member's User ID.

  - `reach: PluginReach or null`

    How far the served version reaches, or `null` if it is not classified.

    `remote` means it declares an MCP server or a CLI, or something that counts as one.

    `privileged` means it is not `remote` and at least one of the following holds:

    - It declares a hook (of any type, even one that posts to a URL), monitor, language server, Claude Code workflow (any file in a `workflows/` folder at its root counts as one), or settings.
    - It has a skill, command, or other Markdown file whose frontmatter pre-approves tools (`allowed-tools` with any value other than an empty one or one that names only `AskUserQuestion`, `TodoWrite`, and `ToolSearch`).
    - The text of any of its skills or commands contains a shell command marked with `!`, because Claude Code can run such a command when it loads that text. The same is true of text that could become such a command when an argument or a plugin option is filled in. Text in other Markdown files can count too, for example in any file named `SKILL.md`, or in every Markdown file if the server cannot tell which ones Claude Code would load.

    Otherwise it is `contained`.

    If the frontmatter or text of a skill, command, or other Markdown file that could change the value could not be read, or exceeded a size limit, the value is `null` or `privileged` (or `remote`, if something else the version declares makes it `remote`), not `contained`.

    The value is normally computed when a version is stored, under the rules in effect at that time. An older version can therefore be `null`; it can be `contained` where the same files stored today would be `privileged`, `remote`, or `null`; or it can be `privileged` where they would be `contained` or `remote`.

    - `"contained"`

    - `"privileged"`

    - `"remote"`

  - `served_version_id: string`

    The ID of the version claude.ai serves to members.

  - `served_version_pinned: boolean`

    True once the served version has been pinned, through Update Plugin or in claude.ai. While false, a new version normally becomes the served version when it is stored. While the newest version is not the served version, as when a version saved in claude.ai is waiting for its content scan, `served_version_id` differs from `latest_version_id`.

  - `updated_at: string`

    An RFC 3339 timestamp. It changes when the served version changes (including pinning an unpinned Plugin to the version it already serves) and, normally, when a new version is stored. A version saved in claude.ai that waits for its content scan updates it when that version becomes the served version, and not necessarily when it is stored. A change to the Plugin's installation settings or shares does not update it.

    format: date-time
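
Because `content_scan.reason` means different things depending on `status`, a client needs to read `status` first. A minimal sketch, assuming a hypothetical `describe_scan` helper that receives the three fields as strings, with JSON null passed as the word `null`; the messages it prints are illustrative.

```bash
# Hypothetical helper. Arguments: status, assessment, reason ("null" for JSON null).
describe_scan() {
  local status=$1 assessment=$2
  # Turn hyphenated values (sent under the beta header) back into underscores.
  local reason=${3//-/_}
  case $status in
    null)       echo "not scanned" ;;
    processing) echo "scan running" ;;
    completed)  echo "verdict: $assessment (reason: $reason)" ;;
    errored)
      # Here reason explains why there is no verdict; it is not a finding.
      case $reason in
        scan_invalid_archive) echo "change the files and store a new version" ;;
        scan_did_not_finish)  echo "retry the scan in claude.ai if offered" ;;
        scan_unavailable)     echo "read the version again later" ;;
        null)                 echo "scan ruled out by compliance configuration" ;;
        *)                    echo "no verdict: $reason" ;;
      esac
      ;;
    *)          echo "unrecognized status: $status" ;;
  esac
}

describe_scan completed warn credential-exposure
# verdict: warn (reason: credential_exposure)
```

If `jq` is available, `jq -r '.content_scan.status'` prints `null` when `content_scan` itself is null, which matches the first branch.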

## Errors

Any method can also return the general [HTTP errors](https://platform.claude.com/docs/en/api/errors?sdk=http).

Each code below is the value of `error.details.error_code` in the response body.

- `cmek_key_disabled` (HTTP status 400)

  The workspace's customer-managed encryption key is disabled or revoked. Re-enable the key, then retry.

- `cmek_key_network_blocked` (HTTP status 400)

  The key management service's network access controls blocked the request to the workspace's customer-managed encryption key. The key itself may be healthy.

- `unsupported_charset` (HTTP status 400)

  The request's `Content-Type` header names a charset other than UTF-8, ISO-8859-1 or US-ASCII. Send the request with no charset, or with one of these.

- `sandbox_egress_restricted` (HTTP status 403)

  The request came from a Claude sandbox with restricted network access, which is not allowed to make this request. Send it from outside the sandbox, or from a sandbox with unrestricted network access.

- `plugin_name_taken` (HTTP status 409)

  The name is already taken in this marketplace. `plugin_id` is the ID of the Plugin that holds it, and can be absent.

- `skill_name_taken` (HTTP status 409)

  One of the Plugin's skills has the name of an organization skill that this API does not list. `skill_name` is that name.

- `registration_pending` (HTTP status 503)

  The Plugin version was stored but is not yet usable in claude.ai. `plugin_id` and `plugin_version_id` identify what was stored.
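
The sketch below pulls these fields out of an error body with a hypothetical `detail_field` helper. The sample body is an assumption: it keeps only the `error.details` fields named on this page, with made-up IDs. The helper is a pattern match for simple string values, not a JSON parser.

```bash
# Hypothetical helper: print the first string value stored under key $2 in body $1.
# Returns 1 when the key is absent, as plugin_id can be.
detail_field() {
  local pattern="\"$2\"[[:space:]]*:[[:space:]]*\"([^\"]*)\""
  [[ $1 =~ $pattern ]] || return 1
  printf '%s\n' "${BASH_REMATCH[1]}"
}

# Assumed, trimmed error body with made-up IDs.
body='{"error": {"details": {"error_code": "registration_pending", "plugin_id": "plugin_example", "plugin_version_id": "pluginver_example"}}}'

detail_field "$body" error_code
# registration_pending
detail_field "$body" plugin_id
# plugin_example
```

Where `jq` is installed, `jq -r '.error.details.error_code'` is the more robust choice, since it follows the full path.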

## Example

```bash
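# ANTHROPIC_API_KEY must be an Admin API key with the write:plugins scope.
# The upload must include .claude-plugin/plugin.json; to send a whole Plugin as
# one part, point files[] at a .zip or .plugin archive.
curl https://api.anthropic.com/v1/organizations/plugins \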
    -H 'Content-Type: multipart/form-data' \
    -H 'anthropic-version: 2026-10-21' \
    -H "Authorization: Bearer $ANTHROPIC_API_KEY" \
    -F 'files[]=@/path/to/file'
```
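
To target a specific `manual` marketplace and keep the status code for error handling, the request might be wrapped as follows. The `upload_archive` helper and its arguments are hypothetical.

```bash
# Hypothetical helper. Arguments: archive path, marketplace ID, output file.
# Writes the response body to the output file and prints the HTTP status code.
upload_archive() {
  local archive=$1 marketplace_id=$2 out=$3
  case $archive in
    *.zip|*.plugin) ;;
    *) echo "expected a .zip or .plugin archive" >&2; return 1 ;;
  esac
  # cURL sets the multipart Content-Type and boundary itself when -F is used.
  curl -sS -o "$out" -w '%{http_code}' \
      https://api.anthropic.com/v1/organizations/plugins \
      -H 'anthropic-version: 2026-10-21' \
      -H "Authorization: Bearer $ANTHROPIC_API_KEY" \
      -F "files[]=@$archive" \
      --form-string "marketplace_id=$marketplace_id"
}
```

For example, `status=$(upload_archive plugin.zip "$MARKETPLACE_ID" response.json)` leaves the status in `status` and the body in `response.json`; the file names and `MARKETPLACE_ID` are placeholders.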

### Response (200)

```json
{
  "id": "plugin_01JyHfbRkZvD1gW7oTqXc3Ne",
  "components": [
    {
      "description": "description",
      "name": "review-pr",
      "type": "skill"
    }
  ],
  "content_scan": {
    "assessment": "warn",
    "reason": "credential_exposure",
    "status": "completed"
  },
  "created_at": "2026-03-14T09:26:53.589793Z",
  "created_by": {
    "email_address": "user@example.com",
    "type": "user_actor",
    "user_id": "user_01WxYzAbCdEfGhJkMnPqRsTu"
  },
  "description": "Reviews pull requests against your team's conventions.",
  "display_name": "Code Review Helper",
  "latest_version_id": "pluginver_01KaZmQpRsTuVwXyZ2b4c6d8",
  "manifest_version": "1.2.0",
  "marketplace_id": "marketplace_01HxQ3v9KpZ2mTn8RwLc4Ys7",
  "name": "code-review-helper",
  "organization_installation_preference": "auto_install",
  "organization_installation_preference_inherited": true,
  "owner": {
    "type": "organization"
  },
  "reach": "contained",
  "served_version_id": "pluginver_01K9wPcHd4Rm2Tx8Vq6Ln3Sb",
  "served_version_pinned": true,
  "type": "plugin",
  "updated_at": "2026-03-14T09:26:53.589793Z"
}
```
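
Comparing `served_version_id`, `latest_version_id`, and `served_version_pinned` shows whether members get the newest version. A minimal sketch with a hypothetical `serving_state` helper, fed the values from the sample response; the messages are illustrative.

```bash
# Hypothetical helper. Arguments: served_version_id, latest_version_id, served_version_pinned.
serving_state() {
  local served=$1 latest=$2 pinned=$3
  if [[ $served == "$latest" ]]; then
    echo "serving the newest version"
  elif [[ $pinned == true ]]; then
    echo "pinned to a version other than the newest"
  else
    # For example, a version saved in claude.ai is waiting for its content scan.
    echo "newest version not served yet"
  fi
}

serving_state pluginver_01K9wPcHd4Rm2Tx8Vq6Ln3Sb pluginver_01KaZmQpRsTuVwXyZ2b4c6d8 true
# pinned to a version other than the newest
```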