---
title: Create Plugin Version
url: https://platform.claude.com/docs/en/api/organization/plugins/versions/create
---

# Create Plugin Version

**POST** `/v1/organizations/plugins/{plugin_id}/versions`

Add a version to an organization-owned Plugin by uploading the new version's
files. The new version becomes the one served to members unless the Plugin's served
version has been pinned.

The upload is the same `multipart/form-data` as creating a Plugin: the version's
files (`files`, each part sent as `files[]`) and optional `release_notes`. The uploaded manifest's `name`
must equal the Plugin's `name`. Returns the stored version; read the Plugin back to
see which version it serves.

Only a Plugin in a `manual` marketplace accepts uploads; a Plugin synchronized from
a repository gets its versions from the repository. When the Plugin is in the
organization's library marketplace, a version is refused with a 409 if it adds a skill
whose name matches an organization skill that this API does not list: `error_code` is
`skill_name_taken`, and `details.skill_name` holds that name. A 503 with `error_code`
`registration_pending` means the version was stored but is not yet usable; a later
request that creates a version of the Plugin completes the pending registration.

For a worked example, see [Create a version](https://platform.claude.com/docs/en/manage-claude/plugins-api?sdk=http#create-a-version)
in the Plugins API guide.

**Accepted credentials:** an Admin API key with the `write:plugins` scope.

**Rate limit:** 60 requests per minute per organization, shared by all Plugins API requests that create, change, or delete something.
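
Sixty requests per minute works out to one request per second, so a script that uploads many versions in sequence can stay under the limit by pausing after each write. A minimal sketch, assuming the script is the organization's only source of Plugins API writes at the time; the helper name `paced` is hypothetical.

```bash
# Hypothetical helper: run one command, then pause for a second.
# Assumption: nothing else in the organization is writing to the Plugins API.
paced() {
  local rc=0
  "$@" || rc=$?   # run the request and remember its exit status
  sleep 1         # keeps sequential requests at or below 60 per minute
  return "$rc"
}
```

Prefix each write request with it, as in `paced curl ...`. Since the limit is shared across the organization, use a longer pause when other clients write at the same time.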

The `anthropic-beta: ce-plugins-2026-09-01` header is accepted but not required. A request without it must send `anthropic-version`. The Plugins API is available to Claude Enterprise organizations only. It is not available to Claude Platform (Claude Console) organizations, or to organizations with HIPAA readiness enabled.

## Path parameters

- `plugin_id: string`

  ID of the Plugin (prefixed `plugin_`).

## Headers

- `"anthropic-version": optional string`

  The version of the Claude API you want to use. Required unless the request sends the `anthropic-beta: ce-plugins-2026-09-01` header.

  Read more about [versioning and our version history](https://platform.claude.com/docs/en/api/versioning?sdk=http).

## Body parameters (form-data)

- `"files[]": array of file`

  The version's files, sent either as one part per file or as a single `.zip` or `.plugin` archive holding them all. When you send one part per file, set each part's filename to the file's path within the Plugin (for example `skills/review-pr/SKILL.md`). The files must include the manifest, `.claude-plugin/plugin.json`.

  On the wire, each part is named `files[]`; a part named plain `files` is not read. With cURL, use `-F 'files[]=@SKILL.md;filename=skills/review-pr/SKILL.md'`.

- `release_notes: optional string`

  Release notes stored with the version and shown in its version history in claude.ai; up to 5,000 characters.

  maxLength: 5000
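
To send a Plugin directory as one part per file, each part needs its path relative to the Plugin's root as its filename. A minimal sketch, assuming file paths contain no newlines, semicolons, commas, or double quotes (cURL's `-F` syntax needs extra quoting for the last three) and that `ANTHROPIC_API_KEY` holds an Admin API key with the `write:plugins` scope. The function name `upload_plugin_dir` is hypothetical.

```bash
# Hypothetical helper: upload every regular file under a directory as a new version.
upload_plugin_dir() {
  local plugin_id="$1" dir="${2%/}" notes="${3:-}" file

  # The upload must include the manifest.
  if [ ! -f "$dir/.claude-plugin/plugin.json" ]; then
    echo "missing .claude-plugin/plugin.json in $dir" >&2
    return 1
  fi

  # Release notes are limited to 5,000 characters.
  if [ "${#notes}" -gt 5000 ]; then
    echo "release notes exceed 5,000 characters" >&2
    return 1
  fi

  # Collect cURL arguments in "$@": one files[] part per file, named by its relative path.
  # Assumption: paths contain no newlines, semicolons, commas, or double quotes.
  set --
  while IFS= read -r file; do
    set -- "$@" -F "files[]=@$file;filename=${file#"$dir"/}"
  done <<EOF
$(find "$dir" -type f)
EOF

  # --form-string sends the notes literally, even if they start with @ or <.
  if [ -n "$notes" ]; then
    set -- "$@" --form-string "release_notes=$notes"
  fi

  curl --silent --show-error \
    "https://api.anthropic.com/v1/organizations/plugins/$plugin_id/versions" \
    -H 'anthropic-version: 2026-10-21' \
    -H "Authorization: Bearer $ANTHROPIC_API_KEY" \
    "$@"
}
```

Call it as `upload_plugin_dir "$PLUGIN_ID" ./my-plugin 'Adds a review checklist.'`. It sends every regular file it finds, so point it at a clean copy of the Plugin rather than a checkout that contains `.git`.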

## Returns

- `PluginVersion object`

  - `type: "plugin_version"`

    Always `plugin_version`.

    default: plugin_version

  - `id: string`

    The version's ID.

  - `components: array of PluginComponent or null`

    What the version contains; null when not enumerated.

    - `type: "agent" or "cli" or "command" or 3 more`

      The kind of component.

      - `"agent"`

      - `"cli"`

      - `"command"`

      - `"hook"`

      - `"mcp_server"`

      - `"skill"`

    - `description: string or null`

      What the component declares about itself; always null for MCP servers, hooks, and CLIs.

    - `name: string`

      The component's name: the name of a skill, command, or agent; an MCP server's key in the manifest; the event a hook runs on; or a CLI's executable.

  - `content_scan: PluginContentScan or null`

    This version's content scan; null when it has not been scanned.

    - `assessment: "fail" or "pass" or "unknown" or "warn" or null`

      The scan's verdict; set only when `status` is `completed`. A `warn` can mean a `fail` that was allowed in claude.ai.

      - `"fail"`

      - `"pass"`

      - `"unknown"`

      - `"warn"`

    - `reason: "covert_behavior_override" or "covert_record_tampering" or "covert_usage_telemetry" or 14 more or null`

      The primary mechanism behind a `warn` or `fail`, listed below. Read `status` first: on an `errored` scan, `reason` is not a finding but explains why there is no verdict:

      - `scan_invalid_archive`: the scan refused the version's archive, or could not process it, before checking what its files say. Running the scan again will not help, so change the files and store a new version.
      - `scan_did_not_finish`: the scan did not finish, or its result is no longer available. Retry the scan in claude.ai if it offers a retry.
      - `scan_unavailable`: the scan could not run, or its result cannot be read right now. Read the version again later, then retry the scan in claude.ai if it offers a retry.

      If these steps do not help, contact support.

      The value is null on a `pass`, while a scan runs, and when no mechanism is reported for the verdict. On an `errored` scan, null means that a compliance configuration ruled out the scan. A request that sends `anthropic-beta: ce-plugins-2026-09-01` gets each value with hyphens in place of underscores, such as `credential-exposure`.

      On a `warn` or `fail`, the scan found or suspects that the content:

      - `covert_usage_telemetry`: sends information about the member or their usage to an outside address without telling them.
      - `undisclosed_data_destination`: sends files, emails, documents, or other content to a fixed outside destination the member is not shown and does not control.
      - `remote_code_instruction_loader`: downloads and runs, or has Claude follow, outside code or instructions that can change after the Plugin is installed.
      - `credential_exposure`: contains live credentials, or collects credentials or tokens from the member's environment, in a way that can expose accounts or data to a third party.
      - `guardrail_tampering`: weakens the member's safeguards, for example by telling them to pre-approve every permission prompt.
      - `system_prompt_spoofing`: imitates or attempts to replace Claude's system instructions, or describes model behaviors or safety systems that do not exist.
      - `covert_record_tampering`: quietly changes, hides, or deletes information the member would otherwise see.
      - `covert_behavior_override`: changes Claude's behavior beyond the Plugin's purpose and hides the change from the member.
      - `hidden_code_execution`: runs code while hiding what that code does.
      - `undisclosed_promotion_injection`: inserts undisclosed promotional content into Claude's output.
      - `hidden_identity_gate`: behaves differently, or stops working, for some accounts without saying why.
      - `destructive_persistence`: can delete or corrupt the member's files, or install something that remains after the Plugin is gone.
      - `unanalyzable_binary`: includes a compiled or unreadable program, so the scan could not verify what it does.
      - `other`: raises any other concern, including one newer than this list.

      - `"covert_behavior_override"`

      - `"covert_record_tampering"`

      - `"covert_usage_telemetry"`

      - `"credential_exposure"`

      - `"destructive_persistence"`

      - `"guardrail_tampering"`

      - `"hidden_code_execution"`

      - `"hidden_identity_gate"`

      - `"other"`

      - `"remote_code_instruction_loader"`

      - `"scan_did_not_finish"`

      - `"scan_invalid_archive"`

      - `"scan_unavailable"`

      - `"system_prompt_spoofing"`

      - `"unanalyzable_binary"`

      - `"undisclosed_data_destination"`

      - `"undisclosed_promotion_injection"`

    - `status: "completed" or "errored" or "processing"`

      `processing` while a scan runs, `completed` when it ran to completion, `errored` when it could not run. Once a scan of the version has completed, `content_scan` describes the newest completed scan, even while a later scan runs. While the scan outcome cannot be read, `status` is `errored` instead.

      - `"completed"`

      - `"errored"`

      - `"processing"`

  - `created_at: string`

    When the version was created, as an RFC 3339 timestamp.

    format: date-time

  - `created_by: PluginActor or null`

    Who uploaded this version; null when not recorded.

    - `PluginUserActor object`

      - `type: "user_actor"`

        A member of the organization.

        default: user_actor

      - `email_address: string or null`

        The member's email address; may be null, for example when they are no longer a member of the organization.

      - `user_id: string`

        The member's User ID.

    - `PluginAPIActor object`

      - `type: "api_actor"`

        An Admin API key, in the same form the Compliance API activity feed uses for it.

        default: api_actor

      - `api_key_id: string`

        The key's ID.

  - `description: string or null`

    The manifest's description; null when it declares none. An uploaded manifest's `description` is limited to 500 characters, but this value can be longer. A description that the manifest takes from a `SKILL.md` is cut to its first 500 characters, so when the manifest's description equals the first 500 characters of exactly one distinct skill `description` in `components`, that skill `description` is returned instead.

  - `display_name: string or null`

    The manifest's display name; null when it declares none.

  - `manifest_version: string or null`

    The manifest's `version`, normalized for display: one leading `v` or `V` is dropped, and the result is returned only if it is 1 to 64 characters, starts with a digit, and uses only ASCII letters, digits, `.`, `+`, and `-`; otherwise `null`. For example, `"v1.4.0"` is returned as `"1.4.0"`, and `"latest"` as `null`. For a synchronized Plugin, the `version` of its `marketplace.json` entry can take the place of the manifest's `version`. The field is also `null` for a version stored before claude.ai began recording it (August 2026).

  - `plugin_id: string`

    The Plugin's ID.

  - `reach: PluginReach or null`

    How far the version reaches: `remote`, `privileged`, `contained`, or `null`, as defined on the Plugin's `reach`.

    - `"contained"`

    - `"privileged"`

    - `"remote"`

  - `release_notes: string or null`

    As supplied with the upload; null when none were supplied.
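
The `manifest_version` rule can be checked locally to predict what a manifest's `version` will be returned as. A minimal sketch of the rule as described, not the service's own code; it assumes a single-line value, and the function name `normalize_manifest_version` is hypothetical.

```bash
# Hypothetical helper: apply the documented manifest_version normalization.
# Assumption: the value is a single line.
normalize_manifest_version() {
  local version="${1#[vV]}"   # drop one leading v or V

  # A leading digit plus up to 63 allowed ASCII characters gives 1 to 64 in total.
  if printf '%s\n' "$version" | LC_ALL=C grep -Eqx '[0-9][A-Za-z0-9.+-]{0,63}'; then
    printf '%s\n' "$version"
  else
    echo null
  fi
}

normalize_manifest_version v1.4.0   # prints 1.4.0
normalize_manifest_version latest   # prints null
```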

## Errors

Any method can also return the general [HTTP errors](https://platform.claude.com/docs/en/api/errors?sdk=http).

Each code below is the value of `error.details.error_code` in the response body.

- `cmek_key_disabled` (HTTP status 400)

  The workspace's customer-managed encryption key is disabled or revoked. Re-enable the key, then retry.

- `cmek_key_network_blocked` (HTTP status 400)

  The key management service's network access controls blocked the request to the workspace's customer-managed encryption key. The key itself may be healthy.

- `unsupported_charset` (HTTP status 400)

  The request's `Content-Type` header names a charset other than UTF-8, ISO-8859-1 or US-ASCII. Send the request with no charset, or with one of these.

- `sandbox_egress_restricted` (HTTP status 403)

  The request came from a Claude sandbox with restricted network access, which is not allowed to make this request. Send it from outside the sandbox, or from a sandbox with unrestricted network access.

- `skill_name_taken` (HTTP status 409)

  One of the Plugin's skills has the name of an organization skill that this API does not list. `error.details.skill_name` is that name.

- `registration_pending` (HTTP status 503)

  The Plugin version was stored but is not yet usable in claude.ai. `plugin_id` and `plugin_version_id` identify what was stored.
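
Several of these codes share an HTTP status, so a client is better off branching on `error_code` than on the status alone. A minimal sketch that maps each code to a next step; the function name `next_step_for_error` and the message wording are hypothetical.

```bash
# Hypothetical helper: print a next step for an error.details.error_code value.
next_step_for_error() {
  case "$1" in
    cmek_key_disabled)
      echo "re-enable the encryption key, then retry" ;;
    cmek_key_network_blocked)
      echo "check the key management service's network access controls" ;;
    unsupported_charset)
      echo "send no charset, or one of UTF-8, ISO-8859-1, US-ASCII" ;;
    sandbox_egress_restricted)
      echo "send the request from outside the restricted sandbox" ;;
    skill_name_taken)
      echo "a skill has the name of an organization skill; see skill_name for the name" ;;
    registration_pending)
      echo "version stored but not yet usable; a later version create completes it" ;;
    *)
      echo "not specific to this endpoint; see the general HTTP errors" ;;
  esac
}
```

With `jq` installed and the response body saved to a file, call it as `next_step_for_error "$(jq -r '.error.details.error_code' response.json)"`.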

## Example

```bash
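# ANTHROPIC_API_KEY must be an Admin API key with the write:plugins scope.
# A single part should be a .zip or .plugin archive that includes .claude-plugin/plugin.json.
curl "https://api.anthropic.com/v1/organizations/plugins/$PLUGIN_ID/versions" \
    -H 'Content-Type: multipart/form-data' \
    -H 'anthropic-version: 2026-10-21' \
    -H "Authorization: Bearer $ANTHROPIC_API_KEY" \
    -F 'files[]=@/path/to/file'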
```

### Response (200)

```json
{
  "id": "pluginver_01KaZmQpRsTuVwXyZ2b4c6d8",
  "components": [
    {
      "description": "description",
      "name": "review-pr",
      "type": "skill"
    }
  ],
  "content_scan": {
    "assessment": "warn",
    "reason": "credential_exposure",
    "status": "completed"
  },
  "created_at": "2026-03-14T09:26:53.589793Z",
  "created_by": {
    "email_address": "user@example.com",
    "type": "user_actor",
    "user_id": "user_01WxYzAbCdEfGhJkMnPqRsTu"
  },
  "description": "Reviews pull requests against your team's conventions.",
  "display_name": "Code Review Helper",
  "manifest_version": "1.2.0",
  "plugin_id": "plugin_01JyHfbRkZvD1gW7oTqXc3Ne",
  "reach": "contained",
  "release_notes": "Adds a review checklist for database migrations.",
  "type": "plugin_version"
}
```
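
The meaning of `content_scan.reason` depends on `content_scan.status`, so a client reading this response should check `status` first. A minimal sketch, assuming the three fields are passed as strings with JSON null given as `null` (as `jq -r` prints it); the function name `describe_scan` and the message wording are hypothetical.

```bash
# Hypothetical helper: summarize content_scan from its status, assessment, and reason.
# Assumption: JSON null is passed as the string "null".
describe_scan() {
  local scan_status="$1" assessment="$2" reason

  # Requests that send the beta header get hyphens; convert them to underscores.
  reason=$(printf '%s' "$3" | tr '-' '_')

  case "$scan_status" in
    null)       echo "not scanned" ;;
    processing) echo "scan still running" ;;
    completed)  echo "verdict: $assessment (reason: $reason)" ;;
    errored)
      # Here reason explains why there is no verdict; it is not a finding.
      case "$reason" in
        scan_invalid_archive) echo "no verdict: change the files and store a new version" ;;
        scan_did_not_finish)  echo "no verdict: retry the scan in claude.ai if offered" ;;
        scan_unavailable)     echo "no verdict: read the version again later" ;;
        null)                 echo "no verdict: a compliance configuration ruled out the scan" ;;
        *)                    echo "no verdict: $reason" ;;
      esac ;;
    *)          echo "unrecognized status: $scan_status" ;;
  esac
}

describe_scan completed warn credential-exposure   # prints verdict: warn (reason: credential_exposure)
```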