---
title: Create RBAC Group
url: https://platform.claude.com/docs/en/api/organization/rbac_groups/create
---

# Create RBAC Group

**POST** `/v1/organizations/rbac_groups`

Create an RBAC Group in the Claude Enterprise tenant. Groups created via the API have source type `"direct"`.

The RBAC Groups API is available to Claude Enterprise organizations only.

## Headers

- `"anthropic-version": optional string`

  The version of the Claude API you want to use.

  Read more in the [versioning and version history documentation](https://platform.claude.com/docs/en/api/versioning?sdk=http).

## Body parameters

- `name: string`

  Name of the RBAC Group. Names are not required to be unique.

  minLength: 1, maxLength: 255
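
You can check the length limits locally before sending a request. This is a minimal sketch: `build_group_body` is a hypothetical helper, not part of the API. It assumes the limits count characters, that your shell runs in a locale where `${#name}` counts characters, and that the name contains no control characters such as newlines or tabs.

```bash
# Hypothetical helper: print a JSON request body for a group name,
# or fail if the name is outside the 1 to 255 length range.
build_group_body() {
  name=$1
  # Assumption: minLength and maxLength are measured in characters.
  if [ "${#name}" -lt 1 ] || [ "${#name}" -gt 255 ]; then
    echo "name must be 1 to 255 characters long" >&2
    return 1
  fi
  # Escape backslashes first, then double quotes.
  # Assumption: the name has no control characters to escape.
  escaped=$(printf '%s' "$name" | sed -e 's/\\/\\\\/g' -e 's/"/\\"/g')
  printf '{"name": "%s"}\n' "$escaped"
}

build_group_body "Engineering"  # prints {"name": "Engineering"}
```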

## Returns

- `RBACGroup object`

  - `type: "rbac_group"`

    Object type.

    For RBAC Groups, this is always `"rbac_group"`.

    default: rbac_group

  - `id: string`

    ID of the RBAC Group.

  - `created_at: string`

    RFC 3339 timestamp of when the RBAC Group was created.

    format: date-time

  - `name: string`

    Name of the RBAC Group. Names are not required to be unique.

  - `role_ids: array of string or null`

    RBAC Role IDs attached to this RBAC Group. Role attachment is managed in the admin settings and is read-only on this API. `null` means role data was temporarily unavailable, not that the group has no roles; retry to distinguish it from an empty list.

  - `source_type: "direct" or "scim"`

    How the RBAC Group was created: `"direct"` for groups created directly (for example, in the organization's admin settings), `"scim"` for groups provisioned by the identity provider.

    - `"direct"`

    - `"scim"`

  - `updated_at: string`

    RFC 3339 timestamp of when the RBAC Group was last updated.

    format: date-time
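
Because `role_ids` can be `null`, an empty list, or a populated list, a client should treat the three cases separately. This is a minimal sketch: `role_ids_state` and the labels it prints are hypothetical, and it matches text rather than parsing JSON, so it assumes the input is a single `RBACGroup` object.

```bash
# Hypothetical helper: read one RBACGroup JSON object on stdin and
# print a label describing its role_ids field.
role_ids_state() {
  # Remove whitespace so compact and pretty-printed JSON look the same.
  compact=$(tr -d ' \t\r\n')
  case $compact in
    *'"role_ids":null'*) echo "unavailable" ;;  # role data could not be loaded
    *'"role_ids":[]'*)   echo "empty" ;;        # no roles attached
    *'"role_ids":['*)    echo "present" ;;      # at least one role attached
    *)                   echo "missing"; return 1 ;;
  esac
}

# Illustrative, abbreviated input.
echo '{"name": "Engineering", "role_ids": null}' | role_ids_state  # prints unavailable
```

Since names are not unique, repeating the create request would likely produce a second group, so re-reading the existing group is probably the safer way to retry.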

## Errors

This endpoint, like any other, can also return the general [HTTP errors](https://platform.claude.com/docs/en/api/errors?sdk=http).

Each code below is the value of `error.details.error_code` in the response body.

- `sandbox_egress_restricted` (HTTP status 403)

  The request came from a Claude sandbox with restricted network access, which is not allowed to make this request. Send it from outside the sandbox, or from a sandbox with unrestricted network access.
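
A client can branch on the error code instead of on the HTTP status alone. This is a minimal sketch: `explain_error` and its messages are hypothetical, the sample body includes only the documented `error.details.error_code` path, and the text match assumes `error_code` appears at most once in the body.

```bash
# Hypothetical helper: $1 is the HTTP status, the response body is on stdin.
explain_error() {
  http_status=$1
  # Assumption: "error_code" appears at most once, with its value on the same line.
  code=$(sed -n 's/.*"error_code"[[:space:]]*:[[:space:]]*"\([^"]*\)".*/\1/p')
  case $code in
    sandbox_egress_restricted)
      echo "send the request from outside the restricted sandbox" ;;
    *)
      # No code, or an unrecognized one: fall back to the HTTP status.
      echo "HTTP $http_status: see the general HTTP errors" ;;
  esac
}

# Illustrative body; real responses may contain additional fields.
echo '{"error": {"details": {"error_code": "sandbox_egress_restricted"}}}' \
  | explain_error 403
```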

## Example

```bash
curl https://api.anthropic.com/v1/organizations/rbac_groups \
    -H 'Content-Type: application/json' \
    -H 'anthropic-version: 2026-10-21' \
    -H "Authorization: Bearer $ANTHROPIC_API_KEY" \
    -d '{
          "name": "Engineering"
        }'
```

### Response (200)

```json
{
  "id": "rbac_group_012rppKaSVsmTo6NqRDXQXNF",
  "created_at": "2024-10-30T23:58:27.427722Z",
  "name": "Engineering",
  "role_ids": [
    "rbac_role_016J8xVtKpDq3Wy9ZmN2hR4s"
  ],
  "source_type": "direct",
  "type": "rbac_group",
  "updated_at": "2024-10-30T23:58:27.427722Z"
}
```
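
In a script, you usually want the new group's `id` and a failure when the status is not 200. This is a minimal sketch that reuses the URL and headers from the curl example: `create_rbac_group` is a hypothetical wrapper, and the text match assumes the response has a single `"id"` key, as in the sample response.

```bash
# Hypothetical wrapper: $1 is the JSON request body.
# Prints the new group's ID on success; prints the error body to stderr otherwise.
create_rbac_group() {
  # -w appends the HTTP status code on its own final line.
  response=$(curl -sS -w '\n%{http_code}' \
    https://api.anthropic.com/v1/organizations/rbac_groups \
    -H 'Content-Type: application/json' \
    -H 'anthropic-version: 2026-10-21' \
    -H "Authorization: Bearer $ANTHROPIC_API_KEY" \
    -d "$1") || return 1

  http_status=$(printf '%s\n' "$response" | tail -n 1)  # last line
  body=$(printf '%s\n' "$response" | sed '$d')          # everything before it

  if [ "$http_status" != "200" ]; then
    printf 'HTTP %s: %s\n' "$http_status" "$body" >&2
    return 1
  fi

  # Assumption: the body has exactly one "id" key.
  printf '%s\n' "$body" \
    | sed -n 's/.*"id"[[:space:]]*:[[:space:]]*"\([^"]*\)".*/\1/p'
}
```

For example, `group_id=$(create_rbac_group '{"name": "Engineering"}')` stores the ID. Keeping the ID matters because names do not uniquely identify a group.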