---
title: Create Service Account
url: https://platform.claude.com/docs/en/api/organization/service_accounts/create
---

# Create Service Account

**POST** `/v1/organizations/service_accounts`

**Requires an OAuth access token with the `org:admin` scope**, obtained from `ant auth login --scope org:admin` or through a workload identity federation (WIF) rule; Admin API keys are not accepted. See [Manage WIF with the Admin API](https://platform.claude.com/docs/en/manage-claude/wif-admin-api?sdk=http).

Create a service account.

A service account is a named workload identity that federation rules
target. `organization_role` is `developer` (default) or `admin`. A token
with `org:admin` scope can do only what the service account's roles allow.
To create an `admin`-role service account, you may need an interactive
credential (a user OAuth token or a Console session). See [Permissions and
constraints](https://platform.claude.com/docs/en/manage-claude/wif-admin-api?sdk=http#permissions-and-constraints).
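
A minimal sketch of choosing the role explicitly instead of relying on the `developer` default. The function name `create_service_account` and the variable `ORG_ADMIN_TOKEN` are hypothetical; the URL and `anthropic-version` value are taken from this page's curl example.

```bash
# Hypothetical helper. Usage: create_service_account NAME ROLE
# Assumption: ORG_ADMIN_TOKEN holds an OAuth access token with the org:admin scope.
# Assumption: NAME and ROLE contain no characters that need JSON escaping.
create_service_account() {
  # -d makes curl send a POST; -sS hides the progress meter but keeps errors.
  curl -sS https://api.anthropic.com/v1/organizations/service_accounts \
    -H 'Content-Type: application/json' \
    -H 'anthropic-version: 2026-10-21' \
    -H "Authorization: Bearer $ORG_ADMIN_TOKEN" \
    -d "$(printf '{"name": "%s", "organization_role": "%s"}' "$1" "$2")"
}
```

For example, `create_service_account ci-admin-bot admin` (an illustrative name) requests the `admin` role, which is the case where `ORG_ADMIN_TOKEN` may need to come from an interactive credential.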

## Headers

- `"anthropic-version": optional string`

  The version of the Claude API you want to use.

  See [versioning and version history](https://platform.claude.com/docs/en/api/versioning?sdk=http) for details.

## Body parameters

- `name: string`

  Slug identifier (lowercase, digits, hyphens). Unique within the organization; a duplicate name returns 409.

  minLength: 1, maxLength: 255

- `description: optional string or null`

  Optional free-text description.

  maxLength: 2000

- `organization_role: optional "admin" or "developer"`

  Org-level role. Defaults to `developer`.

  - `"admin"`

  - `"developer"`
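
These constraints can be checked before a request is sent. The sketch below uses a hypothetical `build_body` helper, assumes "lowercase" means ASCII `a` through `z`, and omits `description` to avoid JSON escaping. The server may enforce rules beyond those listed here, and only the server can check uniqueness.

```bash
# Hypothetical helper. Usage: build_body NAME [ROLE]
# Prints a JSON request body, or returns 1 if an input breaks a documented rule.
build_body() {
  local name="$1" role="${2:-developer}"  # developer is the documented default

  # Reject an empty name or any character outside the slug set.
  # Assumption: "lowercase" means ASCII letters only.
  case "$name" in
    '' | *[!abcdefghijklmnopqrstuvwxyz0123456789-]*)
      echo "name must use lowercase letters, digits, and hyphens" >&2
      return 1 ;;
  esac

  # Enforce maxLength: 255.
  if [ "${#name}" -gt 255 ]; then
    echo "name must be at most 255 characters" >&2
    return 1
  fi

  # Only two roles are documented.
  case "$role" in
    admin | developer) ;;
    *) echo "role must be admin or developer" >&2; return 1 ;;
  esac

  printf '{"name": "%s", "organization_role": "%s"}\n' "$name" "$role"
}

build_body ci-deploy-bot
# prints {"name": "ci-deploy-bot", "organization_role": "developer"}
```

Because both values are restricted to safe characters first, they can be placed in the JSON string without escaping.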

## Returns

- `ServiceAccount object`

  Named non-human identity within the caller's organization.

  A service account is a pure identity: a name plus an organization.
  Authorization is defined on whatever references it (federation rules).

  - `type: "service_account"`

    default: service_account

  - `id: string`

    Tagged ID of the service account.

  - `archived_at: string or null`

    When this service account was archived. If set, the account is archived.

    format: date-time

  - `archived_by_actor_id: string or null`

    Tagged ID (`user_`/`svac_`) of the actor that archived this service account.

  - `created_at: string`

    When this service account was created.

    format: date-time

  - `created_by_actor_id: string or null`

    Tagged ID (`user_`/`svac_`) of the actor that created this service account.

  - `description: string or null`

    Optional free-text description.

  - `name: string`

    Admin-chosen slug identifier.

  - `organization_role: "admin" or "developer"`

    Org-level role. A token with `org:admin` scope can do only what the service account's roles allow. Rules granting `org:admin` are managed in the Console.

    - `"admin"`

    - `"developer"`

  - `updated_at: string`

    When this service account was last updated.

    format: date-time

  - `updated_by_actor_id: string or null`

    Tagged ID (`user_`/`svac_`) of the actor that last updated this service account.
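
A rough sketch of reading these fields: it derives the archived state from `archived_at` and the kind of creator from the ID prefix. The helpers `string_field` and `summarize_account` and the actor ID `user_example` are hypothetical, and the sketch assumes `user_` marks a user and `svac_` a service account.

```bash
# Hypothetical helper. Usage: string_field KEY JSON
# Prints the string value of KEY, or nothing when the value is null or absent.
string_field() {
  printf '%s\n' "$2" |
    sed -n "s/.*\"$1\"[[:space:]]*:[[:space:]]*\"\([^\"]*\)\".*/\1/p"
}

# Hypothetical helper. Usage: summarize_account JSON
summarize_account() {
  local json="$1" state=active creator

  # A non-null archived_at means the account is archived.
  if [ -n "$(string_field archived_at "$json")" ]; then
    state=archived
  fi

  # Assumption: the prefix of the tagged ID identifies the kind of actor.
  case "$(string_field created_by_actor_id "$json")" in
    user_*) creator=user ;;
    svac_*) creator=service_account ;;
    *) creator=unknown ;;
  esac

  echo "$(string_field id "$json") $state $creator"
}

# Trimmed, illustrative response; user_example is a hypothetical ID.
summarize_account '{"id": "svac_01SDCCSbTxrXDpWc1phhtcfK", "archived_at": null, "created_by_actor_id": "user_example"}'
# prints svac_01SDCCSbTxrXDpWc1phhtcfK active user
```

The `sed` match stops at the first quote, so it suits IDs and timestamps but not free text such as `description`; a real JSON parser is the safer choice there.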

## Errors

Any method can also return the general [HTTP errors](https://platform.claude.com/docs/en/api/errors?sdk=http).

Each code below is the value of `error.details.error_code` in the response body.

- `sandbox_egress_restricted` (HTTP status 403)

  The request came from a Claude sandbox with restricted network access, which is not allowed to make this request. Send it from outside the sandbox, or from a sandbox with unrestricted network access.
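
One way a script might tell the documented failures apart is sketched below. The `explain_failure` helper and its messages are hypothetical. It reports a 409, the status a duplicate `name` returns, as a duplicate name, and it uses a text match on `error_code` in place of parsing the full `error.details.error_code` path.

```bash
# Hypothetical helper. Usage: explain_failure HTTP_STATUS RESPONSE_BODY
explain_failure() {
  local code="$1" body="$2"
  case "$code" in
    409)
      # A duplicate name returns 409.
      echo "duplicate name" ;;
    403)
      # Text match on the key; a 403 without this code has some other cause.
      if printf '%s\n' "$body" |
        grep -Eq '"error_code"[[:space:]]*:[[:space:]]*"sandbox_egress_restricted"'; then
        echo "sandbox egress restricted"
      else
        echo "forbidden"
      fi ;;
    *)
      echo "general HTTP error $code" ;;
  esac
}

# Trimmed, illustrative body containing only the documented path.
explain_failure 403 '{"error": {"details": {"error_code": "sandbox_egress_restricted"}}}'
# prints sandbox egress restricted
```

To supply both arguments, run curl with `-o` to save the body to a file and `-w '%{http_code}'` to print the status.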

## Example

```bash
curl https://api.anthropic.com/v1/organizations/service_accounts \
    -H 'Content-Type: application/json' \
    -H 'anthropic-version: 2026-10-21' \
    -H "Authorization: Bearer $ANTHROPIC_API_KEY" \
    -d '{
          "name": "ci-deploy-bot"
        }'
```

### Response (200)

```json
{
  "id": "svac_01SDCCSbTxrXDpWc1phhtcfK",
  "archived_at": "2019-12-27T18:11:19.117Z",
  "archived_by_actor_id": "archived_by_actor_id",
  "created_at": "2024-10-30T23:58:27.427722Z",
  "created_by_actor_id": "created_by_actor_id",
  "description": "description",
  "name": "ci-deploy-bot",
  "organization_role": "admin",
  "type": "service_account",
  "updated_at": "2024-10-30T23:58:27.427722Z",
  "updated_by_actor_id": "updated_by_actor_id"
}
```