---
title: Create Service Account Workspace Member
url: https://platform.claude.com/docs/en/api/organization/workspaces/service_accounts/add
---

# Create Service Account Workspace Member

**POST** `/v1/organizations/workspaces/{workspace_id}/service_accounts`

**Requires an OAuth access token with the `org:admin` scope**, obtained from `ant auth login --scope org:admin` or through a workload identity federation (WIF) rule. Admin API keys are not accepted. See [Manage WIF with the Admin API](https://platform.claude.com/docs/en/manage-claude/wif-admin-api?sdk=http).

Add a service account to a workspace with the given `workspace_role`.

The role determines what the service account can do in the workspace and
which workspace-scoped permissions it can be granted when authenticating
through federation. Every service account is already an implicit
`workspace_user` member of the default workspace; adding it to that
workspace explicitly assigns it the role you choose. If the service
account is already an explicit member of the workspace, its
`workspace_role` is replaced with the value supplied here. Requests that
target an archived workspace return 400, and requests to add an archived
service account are rejected.
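
These membership rules can be sketched as a small local model for one service account in the default workspace. It is an illustration only and makes no API calls. The names `add_member`, `current_role`, and `EXPLICIT_ROLE`, the `active`/`archived` state words, and the message text are all hypothetical.

```bash
# Hypothetical local model of one service account in the default workspace.
# An empty value means no explicit membership exists yet.
EXPLICIT_ROLE=""

# Usage: add_member <workspace_state> <account_state> <role>
add_member() {
  if [ "$1" = "archived" ]; then
    echo "400: workspace is archived" >&2
    return 1
  fi
  if [ "$2" = "archived" ]; then
    echo "rejected: service account is archived" >&2
    return 1
  fi
  # Adding creates the explicit membership or overwrites the previous role.
  EXPLICIT_ROLE=$3
}

# Falls back to the implicit workspace_user role when nothing is explicit.
current_role() {
  echo "${EXPLICIT_ROLE:-workspace_user}"
}

current_role                                  # workspace_user
add_member active active workspace_developer
current_role                                  # workspace_developer
add_member active active workspace_admin
current_role                                  # workspace_admin
```

In this model the second call replaces the role rather than adding another one, so repeating a call with the same role leaves the role unchanged.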

## Path parameters

- `workspace_id: string`

  ID of the workspace to add the service account to.

## Headers

- `"anthropic-version": optional string`

  The version of the Claude API you want to use.

  Read more about [versioning and our version history](https://platform.claude.com/docs/en/api/versioning?sdk=http).

## Body parameters

- `service_account_id: string`

  Tagged ID (`svac_...`) of the service account to add.

- `workspace_role: NoBillingWorkspaceRole`

  Role to assign to the service account in this workspace.

  - `"workspace_admin"`

  - `"workspace_developer"`

  - `"workspace_restricted_developer"`

  - `"workspace_user"`
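
A minimal sketch of checking both parameters locally before building the JSON body. The `build_body` helper is hypothetical.

```bash
# Hypothetical helper. Usage: build_body <service_account_id> <workspace_role>
build_body() {
  # Service account IDs are tagged with the svac_ prefix.
  case $1 in
    svac_?*) ;;
    *) echo "ID must start with svac_: $1" >&2; return 1 ;;
  esac

  # Only the four roles listed for this parameter pass the check.
  case $2 in
    workspace_admin|workspace_developer|workspace_restricted_developer|workspace_user) ;;
    *) echo "role not assignable: $2" >&2; return 1 ;;
  esac

  printf '{"service_account_id": "%s", "workspace_role": "%s"}\n' "$1" "$2"
}

build_body svac_01SDCCSbTxrXDpWc1phhtcfK workspace_developer
```

Because `workspace_billing` is not in the list, the helper rejects it before any request is sent.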

## Returns

- `ServiceAccountWorkspaceMember object`

  - `type: "service_account_workspace_member"`

    default: `service_account_workspace_member`

  - `created_by_actor_id: string or null`

    Tagged ID (`user_...`/`svac_...`) of the actor who created this membership.

  - `implicit: boolean or null`

    True when this is the implicit default-workspace membership that every service account has when no explicit membership exists. Implicit memberships have the role `workspace_user` and cannot be removed.

  - `service_account_id: string`

    Tagged service account ID (`svac_...`).

  - `workspace_id: string`

    Tagged workspace ID (`wrkspc_...`).

  - `workspace_role: WorkspaceRole`

    Role of the service account in this workspace. Service accounts cannot hold the `workspace_billing` role.

    - `"workspace_admin"`

    - `"workspace_billing"`

    - `"workspace_developer"`

    - `"workspace_restricted_developer"`

    - `"workspace_user"`
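
One possible way to read this object in a script is sketched here, with `implicit` handled as a three-state field (`true`, `false`, or `null`). The helpers `json_field` and `describe_member` and the sample IDs are hypothetical. The `sed` extraction assumes a flat object whose values contain no spaces, commas, or escaped quotes; a real JSON parser is the safer choice in production.

```bash
# Hypothetical helper: prints one scalar field from a flat JSON object on stdin.
# Assumption: values contain no spaces, commas, braces, or escaped quotes.
json_field() {
  sed -n "s/.*\"$1\": *\"\{0,1\}\([^\", }]*\).*/\1/p"
}

# Hypothetical helper. Usage: describe_member <member_json>
describe_member() {
  role=$(printf '%s\n' "$1" | json_field workspace_role)
  implicit=$(printf '%s\n' "$1" | json_field implicit)
  case $implicit in
    true)  echo "$role (implicit, cannot be removed)" ;;
    false) echo "$role (explicit)" ;;
    *)     echo "$role (implicit flag not set)" ;;
  esac
}

# Sample object with made-up IDs.
member='{"type": "service_account_workspace_member", "implicit": false, "service_account_id": "svac_example", "workspace_id": "wrkspc_example", "workspace_role": "workspace_developer"}'

describe_member "$member"   # workspace_developer (explicit)
```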

## Errors

In addition to the errors listed here, any method can return the general [HTTP errors](https://platform.claude.com/docs/en/api/errors?sdk=http).

Each code below is the value of `error.details.error_code` in the response body.

- `sandbox_egress_restricted` (HTTP status 403)

  The request came from a Claude sandbox with restricted network access, and such sandboxes are not allowed to make this request. Send it from outside the sandbox, or from a sandbox with unrestricted network access.
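
A rough sketch of telling this error apart from other failures, using the HTTP status together with `error.details.error_code`. The `explain_failure` helper and its messages are hypothetical, and the sample body is reduced to the `error.details.error_code` path; real error bodies may carry more fields.

```bash
# Hypothetical helper. Usage: explain_failure <http_status> <response_body>
explain_failure() {
  # Pull out error_code with a simple pattern; empty if the body has none.
  code=$(printf '%s\n' "$2" | sed -n 's/.*"error_code": *"\([^"]*\)".*/\1/p')

  case "$1:$code" in
    403:sandbox_egress_restricted)
      echo "resend from outside the sandbox or from an unrestricted sandbox" ;;
    400:*)
      # An archived workspace is one documented cause of a 400.
      echo "bad request: check whether the workspace is archived" ;;
    *)
      echo "see the general HTTP errors (status $1)" ;;
  esac
}

# Assumption: sample body trimmed to the documented error_code path.
explain_failure 403 '{"error": {"details": {"error_code": "sandbox_egress_restricted"}}}'
```

Matching on the code as well as the status keeps other 403 responses from being mistaken for the sandbox restriction.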

## Example

```bash
curl https://api.anthropic.com/v1/organizations/workspaces/$WORKSPACE_ID/service_accounts \
    -H 'Content-Type: application/json' \
    -H 'anthropic-version: 2026-10-21' \
    -H "Authorization: Bearer $ANTHROPIC_API_KEY" \
    -d '{
          "service_account_id": "svac_01SDCCSbTxrXDpWc1phhtcfK",
          "workspace_role": "workspace_admin"
        }'
```

### Response (200)

```json
{
  "created_by_actor_id": "created_by_actor_id",
  "implicit": true,
  "service_account_id": "service_account_id",
  "type": "service_account_workspace_member",
  "workspace_id": "workspace_id",
  "workspace_role": "workspace_admin"
}
```
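
For use in scripts, the request can be wrapped so that the caller gets the response body on success and a nonzero exit status otherwise. This is a sketch: `add_service_account` is a hypothetical function name, `ANTHROPIC_API_KEY` (the variable in the example above) must hold an `org:admin` OAuth access token, and the arguments are inserted without JSON or URL escaping.

```bash
# Hypothetical wrapper.
# Usage: add_service_account <workspace_id> <service_account_id> <workspace_role>
# ANTHROPIC_API_KEY must hold an org:admin OAuth access token.
add_service_account() {
  # The ID and role are inserted without JSON escaping.
  payload=$(printf '{"service_account_id": "%s", "workspace_role": "%s"}' "$2" "$3")

  # -w appends the HTTP status code on its own line after the body.
  response=$(curl -sS -w '\n%{http_code}' \
    "https://api.anthropic.com/v1/organizations/workspaces/$1/service_accounts" \
    -H 'Content-Type: application/json' \
    -H 'anthropic-version: 2026-10-21' \
    -H "Authorization: Bearer $ANTHROPIC_API_KEY" \
    -d "$payload") || return 1

  # Split the last line (status) from the rest (body).
  http_status=$(printf '%s\n' "$response" | tail -n 1)
  body=$(printf '%s\n' "$response" | sed '$d')

  if [ "$http_status" = "200" ]; then
    printf '%s\n' "$body"
  else
    printf 'request failed with %s: %s\n' "$http_status" "$body" >&2
    return 1
  fi
}
```

For example, `add_service_account "$WORKSPACE_ID" svac_01SDCCSbTxrXDpWc1phhtcfK workspace_developer` adds the account, and calling it again with a different role replaces the existing one.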