---
title: Create Workspace
url: https://platform.claude.com/docs/en/api/organization/workspaces/create
---

# Create Workspace

**POST** `/v1/organizations/workspaces`

Creates a Workspace in your organization.

## Headers

- `"anthropic-version": optional string`

  The version of the Claude API you want to use.

  For details, see [versioning and version history](https://platform.claude.com/docs/en/api/versioning?sdk=http).

## Body parameters

- `name: string`

  Name of the Workspace.

  minLength: 1, maxLength: 255

- `data_residency: optional DataResidencyCreateConfig or null`

  Data residency configuration for the workspace. If omitted, defaults to `workspace_geo: "us"`, `allowed_inference_geos: "unrestricted"`, and `default_inference_geo: "global"`.

  - `allowed_inference_geos: optional array of AllowedInferenceGeo or "unrestricted" or null`

    Permitted inference geo values. Pass a list of specific geos, or the string `"unrestricted"` to allow all geos. Defaults to `"unrestricted"` if omitted.

    - `Geos = array of AllowedInferenceGeo`

      - `"global"`

      - `"us"`

    - `"unrestricted"`

  - `default_inference_geo: optional "global" or "us" or null`

    Default inference geo applied when requests omit the parameter. Defaults to `"global"` if omitted. Must be a member of `allowed_inference_geos` unless `allowed_inference_geos` is `"unrestricted"`.

    - `"global"`

    - `"us"`

  - `workspace_geo: optional "us" or null`

    Geographic region for workspace data storage. Immutable after creation. Defaults to `"us"` if omitted.

- `display_color: optional string or null`

  Hex color code representing the Workspace in the Anthropic Console.

  maxLength: 7, pattern: ^#[0-9A-Fa-f]{6}$

- `external_key_id: optional string or null`

  ID of the customer-managed encryption key (CMEK) configuration to use for this
  Workspace. Setting this field requires CMEK to be enabled for your
  organization. When set, data stored for this Workspace is encrypted with the
  referenced key. Create key configurations with the External Keys API.

  On Claude Platform on AWS, the value for an AWS KMS key is the key's ARN, and
  your organization's own key must be a single-Region key in the same Region as
  the Workspace. If that key is outside the Workspace's AWS account, it can be
  attached only by updating an active Workspace. On that platform, the key is
  validated against this Workspace when it is attached, so a key-policy problem
  is reported as an error on this request.

  This field is write-once: after a key is attached to a Workspace, it cannot be
  detached or replaced. To rotate key material, rotate the underlying key in your
  cloud KMS; the `external_key_id` stays the same.

- `tags: optional map[string] or null`

  User-defined tags as string key-value pairs. Keys may not begin with `anthropic`.

- `user_profile_id: optional string or null`

  ID of a user profile to attach to the Workspace. Every inference request through the Workspace must then name this user profile; the API rejects a request that names none or a different one. The user profile can't be replaced or removed later, and it can't be deleted until every Workspace that has it is archived.
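
Several of these constraints can be checked locally before a request is sent. The following is a minimal sketch, not part of the API: the function names are hypothetical, and the server remains the source of truth.

```bash
# All function names are hypothetical. Each returns 0 when the value passes.

# name: between 1 and 255 characters.
valid_name() {
  [ "${#1}" -ge 1 ] && [ "${#1}" -le 255 ]
}

# display_color: "#" followed by exactly six hex digits.
valid_color() {
  printf '%s\n' "$1" | grep -Eq '^#[0-9A-Fa-f]{6}$'
}

# tags: keys may not begin with "anthropic".
valid_tag_key() {
  case $1 in
    anthropic*) return 1 ;;
    *) return 0 ;;
  esac
}

# default_inference_geo must be in the allowed list, unless the allowed value
# is "unrestricted". Usage: valid_default_geo DEFAULT ALLOWED...
valid_default_geo() {
  local default=$1 geo
  shift
  [ "$*" = unrestricted ] && return 0
  for geo in "$@"; do
    [ "$geo" = "$default" ] && return 0
  done
  return 1
}

valid_default_geo global us || echo 'global is not allowed'  # prints: global is not allowed
```

The last line illustrates a combination to watch for: `default_inference_geo` defaults to `"global"`, so a request that sets `allowed_inference_geos` to `["us"]` likely needs to set `default_inference_geo` to `"us"` as well.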

## Returns

- `Workspace object`

  - `type: "workspace"`

    Object type.

    For Workspaces, this is always `"workspace"`.

    default: workspace

  - `id: string`

    ID of the Workspace.

  - `archived_at: string or null`

    RFC 3339 datetime string indicating when the Workspace was archived, or `null` if the Workspace is not archived.

    format: date-time

  - `compartment_id: string`

    Identifier for this Workspace's encryption compartment. When you configure an
    AWS KMS customer-managed encryption key (CMEK) that isn't bound to a user
    profile, reference this value in your KMS key-policy condition so the key is
    scoped to this compartment. On GCP and Azure, Anthropic enforces the compartment
    binding automatically; you do not need to reference this value in your key
    configuration.

    See the CMEK integration guide for the required key configuration. Unless your
    organization is on Claude Platform on AWS, that configuration includes a
    separate value used during key validation. Claude Platform on AWS has no
    separate validation value: your organization's own key is validated against
    this Workspace's `compartment_id` when it is attached. If the key policy uses
    the compartment condition, add this value to the policy before attaching the key.

  - `created_at: string`

    RFC 3339 datetime string indicating when the Workspace was created.

    format: date-time

  - `data_residency: DataResidency`

    Data residency configuration.

    - `allowed_inference_geos: array of AllowedInferenceGeo or "unrestricted"`

      Permitted inference geo values. `"unrestricted"` means all geos are allowed.

      - `Geos = array of AllowedInferenceGeo`

        - `"global"`

        - `"us"`

      - `"unrestricted"`

    - `default_inference_geo: "global" or "us"`

      Default inference geo applied when requests omit the parameter.

      - `"global"`

      - `"us"`

    - `workspace_geo: "us"`

      Geographic region for workspace data storage. Immutable after creation.

  - `display_color: string`

    Hex color code representing the Workspace in the Anthropic Console.

  - `external_key_id: string or null`

    ID of the customer-managed encryption key (CMEK) configuration to use for this
    Workspace. Setting this field requires CMEK to be enabled for your
    organization. When set, data stored for this Workspace is encrypted with the
    referenced key. Create key configurations with the External Keys API.

    On Claude Platform on AWS, the value for an AWS KMS key is the key's ARN, and
    your organization's own key must be a single-Region key in the same Region as
    the Workspace. If that key is outside the Workspace's AWS account, it can be
    attached only by updating an active Workspace. On that platform, the key is
    validated against this Workspace when it is attached, so a key-policy problem
    is reported as an error on this request.

    This field is write-once: after a key is attached to a Workspace, it cannot be
    detached or replaced. To rotate key material, rotate the underlying key in your
    cloud KMS; the `external_key_id` stays the same.

  - `name: string`

    Name of the Workspace.

  - `tags: map[string]`

    User-defined tags as string key-value pairs. Keys may not begin with `anthropic`.

  - `user_profile_id: string or null`

    ID of the user profile attached to the Workspace, or `null` if it has none. Every inference request through a Workspace that has a user profile must name that profile.
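
A script that goes on to configure a key policy for an AWS KMS key that isn't bound to a user profile needs `compartment_id` from the returned object. This is a minimal sketch of reading it along with `id`: the `json_string` helper is hypothetical, the response is abbreviated sample data, and text matching stands in for a real JSON parser.

```bash
# Hypothetical helper: print the string value of field $2 in JSON text $1.
# Assumes the field name is unique in the text and its value has no escaped
# quotes. Prints nothing when the field is missing or null.
json_string() {
  printf '%s' "$1" | tr -d '\n' |
    sed -n 's/.*"'"$2"'"[[:space:]]*:[[:space:]]*"\([^"]*\)".*/\1/p'
}

# Abbreviated sample response.
response='{
  "id": "wrkspc_01AbCdEfGhJkLmNpQrStUvWx",
  "archived_at": null,
  "compartment_id": "f8a7b6c5-4d3e-4f1a-8b9c-0d1e2f3a4b5c",
  "type": "workspace"
}'

workspace_id=$(json_string "$response" id)
compartment_id=$(json_string "$response" compartment_id)
echo "$workspace_id $compartment_id"
```

A tag whose key matches a field name (such as `id`) would confuse this helper, so a JSON parser such as `jq` is the safer choice outside of quick experiments.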

## Errors

Any method can also return the general [HTTP errors](https://platform.claude.com/docs/en/api/errors?sdk=http).

Each code below is the value of `error.details.error_code` in the response body.

- `access_transparency_required` (HTTP status 400)

  The request requires Access Transparency, which is off, and the request can't turn it on. The error's `message` says what to do next.

- `external_key_validation_failed` (HTTP status 400)

  The External Key failed Anthropic's validation, so the request was refused. The error's `message` gives the reason, if one is available.

- `external_key_validation_timed_out` (HTTP status 400)

  Anthropic's validation of the External Key did not finish in time, so the request was refused. Wait a moment, then send the request again.

- `key_profile_mismatch` (HTTP status 400)

  The request would leave the External Key and the Workspace with different user profiles. A key and its Workspace must either have the same user profile or both have none.

- `user_profile_not_found` (HTTP status 400)

  The request depends on a user profile that does not exist in the organization or is no longer active. The request either names this user profile by ID, or names a resource, such as an External Key, that is bound to it.

- `workspace_policy_violation` (HTTP status 400)

  The request breaks the organization's Workspace Policy. The error's `message` says which rule it broke; an organization admin can view and change the policy in the Console.

- `sandbox_egress_restricted` (HTTP status 403)

  The request came from a Claude sandbox with restricted network access, which is not allowed to make this request. Send it from outside the sandbox, or from a sandbox with unrestricted network access.

- `external_key_changed` (HTTP status 409)

  The External Key changed while the request was validating it. Send the request again.

- `workspace_created_incomplete` (HTTP status 503)

  The Workspace was created, but part of the request did not take effect or may not have taken effect. Don't resend the create request. The error's `message` says what to do with the Workspace at `workspace_id`.
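
These codes call for different handling, and the HTTP status alone does not say whether a retry is safe. The following minimal sketch maps each `error_code` to a next step; the `next_action` function and the action labels it prints are hypothetical.

```bash
# Hypothetical helper: print a suggested action for an error_code value.
# The labels (wait-and-retry, retry, do-not-retry, fix-request, unknown) are
# illustrative and are not returned by the API.
next_action() {
  case $1 in
    external_key_validation_timed_out)
      echo wait-and-retry ;;   # validation did not finish in time
    external_key_changed)
      echo retry ;;            # the key changed during validation
    workspace_created_incomplete)
      echo do-not-retry ;;     # the Workspace already exists
    access_transparency_required | external_key_validation_failed | \
    key_profile_mismatch | user_profile_not_found | \
    workspace_policy_violation | sandbox_egress_restricted)
      echo fix-request ;;      # the request or its environment must change
    *)
      echo unknown ;;          # fall back to general HTTP error handling
  esac
}

next_action workspace_created_incomplete  # prints: do-not-retry
```

Branching on the code matters most for `workspace_created_incomplete`: a generic rule that retries every 503 response would resend a create request for a Workspace that already exists.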

## Example

```bash
curl https://api.anthropic.com/v1/organizations/workspaces \
    -H 'Content-Type: application/json' \
    -H 'anthropic-version: 2026-10-21' \
    -H "Authorization: Bearer $ANTHROPIC_API_KEY" \
    -d '{
          "name": "Workspace Name",
          "display_color": "#6C5BB9",
          "external_key_id": "ekey_01SDCCSbTxrXDpWc1phhtcfK",
          "tags": {
            "env": "prod",
            "team": "platform"
          },
          "user_profile_id": "uprof_01SDCCSbTxrXDpWc1phhtcfK"
        }'
```

### Response (200)

```json
{
  "id": "wrkspc_01AbCdEfGhJkLmNpQrStUvWx",
  "archived_at": "2024-11-01T23:59:27.427722Z",
  "compartment_id": "f8a7b6c5-4d3e-4f1a-8b9c-0d1e2f3a4b5c",
  "created_at": "2024-10-30T23:58:27.427722Z",
  "data_residency": {
    "allowed_inference_geos": "unrestricted",
    "default_inference_geo": "global",
    "workspace_geo": "us"
  },
  "display_color": "#6C5BB9",
  "external_key_id": "ekey_01SDCCSbTxrXDpWc1phhtcfK",
  "name": "Workspace Name",
  "tags": {
    "env": "prod",
    "team": "platform"
  },
  "type": "workspace",
  "user_profile_id": "uprof_01SDCCSbTxrXDpWc1phhtcfK"
}
```
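
The example request omits `data_residency`, so the response shows the defaults. A minimal sketch of a request that limits inference to the `"us"` geo might look like the following. The two function names are hypothetical, and the name is assumed to contain no characters that need JSON escaping.

```bash
# Hypothetical helper: print a request body that restricts inference to "us".
# Assumes $1 contains no double quotes, backslashes, or control characters.
us_only_body() {
  printf '{
    "name": "%s",
    "data_residency": {
      "workspace_geo": "us",
      "allowed_inference_geos": ["us"],
      "default_inference_geo": "us"
    }
  }' "$1"
}

# Hypothetical helper: send the create request with that body.
create_us_workspace() {
  curl https://api.anthropic.com/v1/organizations/workspaces \
      -H 'Content-Type: application/json' \
      -H 'anthropic-version: 2026-10-21' \
      -H "Authorization: Bearer $ANTHROPIC_API_KEY" \
      -d "$(us_only_body "$1")"
}
```

Run it as `create_us_workspace "Workspace Name"`. The body sets `default_inference_geo` explicitly because the default, `"global"`, is not a member of `["us"]`.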

## Example (Claude Platform on AWS)

```bash
curl "https://aws-external-anthropic.$AWS_REGION.api.aws/v1/organizations/workspaces" \
    -H 'Content-Type: application/json' \
    -H 'anthropic-version: 2026-10-21' \
    --aws-sigv4 "aws:amz:$AWS_REGION:aws-external-anthropic" \
    --user "$AWS_ACCESS_KEY_ID:$AWS_SECRET_ACCESS_KEY" \
    -H "x-amz-security-token: $AWS_SESSION_TOKEN" \
    -H "anthropic-workspace-id: $ANTHROPIC_AWS_WORKSPACE_ID" \
    -d '{
          "name": "Workspace Name",
          "display_color": "#6C5BB9",
          "external_key_id": "ekey_01SDCCSbTxrXDpWc1phhtcfK",
          "tags": {
            "env": "prod",
            "team": "platform"
          },
          "user_profile_id": "uprof_01SDCCSbTxrXDpWc1phhtcfK"
        }'
```
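
On this platform, `external_key_id` for an AWS KMS key is the key's ARN, and the ARN carries enough information to check the Region and account rules for your organization's own key. This is a minimal sketch: the `attach_path` function and its labels are hypothetical, and the ARN, Region, and account ID are placeholders.

```bash
# Hypothetical helper. Usage: attach_path KEY_ARN WORKSPACE_REGION WORKSPACE_ACCOUNT
# A key ARN has the form arn:PARTITION:kms:REGION:ACCOUNT:key/KEY_ID.
attach_path() {
  local key_region key_account resource
  key_region=$(printf '%s' "$1" | cut -d: -f4)
  key_account=$(printf '%s' "$1" | cut -d: -f5)
  resource=$(printf '%s' "$1" | cut -d: -f6)

  case $resource in
    key/mrk-*) echo reject; return ;;  # multi-Region key IDs start with "mrk-"
    key/*) ;;                          # single-Region key, keep checking
    *) echo reject; return ;;          # not a key ARN
  esac

  if [ "$key_region" != "$2" ]; then
    echo reject   # the key must be in the Workspace's Region
  elif [ "$key_account" != "$3" ]; then
    echo update   # attach later by updating an active Workspace
  else
    echo create   # the ARN passes these checks for a create request
  fi
}

# Placeholder values.
arn='arn:aws:kms:us-east-1:111122223333:key/1234abcd-12ab-34cd-56ef-1234567890ab'
attach_path "$arn" us-east-1 111122223333  # prints: create
```

This inspects only the ARN. The key policy is still validated by the API when the key is attached.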

## Example (Google Cloud, Anthropic managed)

```bash
curl "https://claude.googleapis.com/v1/projects/$ANTHROPIC_GOOGLE_CLOUD_PROJECT/locations/global/claudeOrganization/invoke/v1/organizations/workspaces" \
    -H 'Content-Type: application/json' \
    -H 'anthropic-version: 2026-10-21' \
    -H "Authorization: Bearer $(gcloud auth application-default print-access-token)" \
    -d '{
          "name": "Workspace Name",
          "display_color": "#6C5BB9",
          "external_key_id": "ekey_01SDCCSbTxrXDpWc1phhtcfK",
          "tags": {
            "env": "prod",
            "team": "platform"
          },
          "user_profile_id": "uprof_01SDCCSbTxrXDpWc1phhtcfK"
        }'
```