---
title: Create Workspace Member
url: https://platform.claude.com/docs/en/api/organization/workspaces/members/add
---

# Create Workspace Member

**POST** `/v1/organizations/workspaces/{workspace_id}/members`

Adds a User to a Workspace with the specified role.

## Path parameters

- `workspace_id: string`

  ID of the Workspace.

## Headers

- `"anthropic-version": optional string`

  The version of the Claude API you want to use.

  For details, see [versioning and version history](https://platform.claude.com/docs/en/api/versioning?sdk=http).

## Body parameters

- `user_id: string`

  ID of the User.

- `workspace_role: NoBillingWorkspaceRole`

  Role of the new Workspace Member. Cannot be `workspace_billing`.

  - `"workspace_admin"`

  - `"workspace_developer"`

  - `"workspace_restricted_developer"`

  - `"workspace_user"`
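
The body parameters can be checked locally before a request is sent. The following is a minimal sketch that prints the JSON body and rejects any role outside the four allowed values, including `workspace_billing`. The helper name `build_member_body` is hypothetical, and the sketch assumes the user ID contains no characters that need JSON escaping.

```bash
# Hypothetical helper: prints the JSON request body.
# Arguments: $1 = user_id, $2 = workspace_role
# Assumption: user_id contains no characters that need JSON escaping.
build_member_body() {
  case "$2" in
    workspace_admin|workspace_developer|workspace_restricted_developer|workspace_user)
      printf '{"user_id": "%s", "workspace_role": "%s"}\n' "$1" "$2"
      ;;
    *)
      # Any other value, including workspace_billing, is rejected.
      echo "unsupported workspace_role: $2" >&2
      return 1
      ;;
  esac
}

build_member_body user_01WxYzAbCdEfGhJkMnPqRsTu workspace_developer
# prints {"user_id": "user_01WxYzAbCdEfGhJkMnPqRsTu", "workspace_role": "workspace_developer"}
```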

## Returns

- `WorkspaceMember object`

  - `type: "workspace_member"`

    Object type.

    For Workspace Members, this is always `"workspace_member"`.

    default: `"workspace_member"`

  - `user_id: string`

    ID of the User.

  - `workspace_id: string`

    ID of the Workspace.

  - `workspace_role: WorkspaceRole`

    Role of the Workspace Member.

    - `"workspace_admin"`

    - `"workspace_billing"`

    - `"workspace_developer"`

    - `"workspace_restricted_developer"`

    - `"workspace_user"`
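
A caller may want to confirm that the returned object matches what it requested. This sketch reads the string fields of a `WorkspaceMember` object and compares them with the expected user and role. The helpers `member_field` and `is_expected_member` are hypothetical, and the `sed` extraction assumes flat JSON with no escaped quotes in the values; a real JSON parser is safer for anything more complex.

```bash
# Hypothetical helper: prints the string value of key $2 in JSON text $1.
# Assumption: flat JSON, each key on the same line as its value, no escaped quotes.
member_field() {
  printf '%s\n' "$1" |
    sed -n "s/.*\"$2\"[[:space:]]*:[[:space:]]*\"\([^\"]*\)\".*/\1/p" |
    head -n 1
}

# Hypothetical helper: succeeds if JSON $1 is a Workspace Member
# whose user_id is $2 and whose workspace_role is $3.
is_expected_member() {
  [ "$(member_field "$1" type)" = "workspace_member" ] &&
    [ "$(member_field "$1" user_id)" = "$2" ] &&
    [ "$(member_field "$1" workspace_role)" = "$3" ]
}

member='{
  "type": "workspace_member",
  "user_id": "user_01WxYzAbCdEfGhJkMnPqRsTu",
  "workspace_id": "wrkspc_01AbCdEfGhJkLmNpQrStUvWx",
  "workspace_role": "workspace_admin"
}'

member_field "$member" workspace_id
# prints wrkspc_01AbCdEfGhJkLmNpQrStUvWx
```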

## Errors

Each code below is the value of `error.details.error_code` in the response body.

In addition to these codes, any method can return the general [HTTP errors](https://platform.claude.com/docs/en/api/errors?sdk=http).

- `workspace_member_limit_exceeded` (HTTP status 400)

  The workspace has reached the member limit that Anthropic set for it.

- `sandbox_egress_restricted` (HTTP status 403)

  The request came from a Claude sandbox with restricted network access, and such sandboxes are not allowed to make this request. Send it from outside the sandbox, or from a sandbox with unrestricted network access.
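
One way to handle these errors is to branch on the HTTP status together with the error code. In this sketch, the helper `explain_add_member_error` and its messages are hypothetical, the sample body shows only the `error.details.error_code` path (a real body may contain other fields), and the `sed` extraction assumes `error_code` appears as a key only once.

```bash
# Hypothetical helper: prints a short message for a failed request.
# Arguments: $1 = HTTP status, $2 = response body
# Assumption: the "error_code" key appears once, on the same line as its value.
explain_add_member_error() {
  code=$(printf '%s\n' "$2" |
    sed -n 's/.*"error_code"[[:space:]]*:[[:space:]]*"\([^"]*\)".*/\1/p' |
    head -n 1)
  case "$1:$code" in
    400:workspace_member_limit_exceeded)
      echo "Workspace member limit reached" ;;
    403:sandbox_egress_restricted)
      echo "Send the request from outside the restricted sandbox" ;;
    *)
      # Anything else is treated as one of the general HTTP errors.
      echo "General HTTP error $1" ;;
  esac
}

# Assumed minimal body containing only the documented error_code path.
explain_add_member_error 400 '{"error": {"details": {"error_code": "workspace_member_limit_exceeded"}}}'
# prints Workspace member limit reached
```

Matching on both values keeps an unrelated 400 or 403 response from being reported as one of the two endpoint-specific errors.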

## Example

```bash
# Requires WORKSPACE_ID and ANTHROPIC_API_KEY to be set; -d makes curl send a POST.
curl "https://api.anthropic.com/v1/organizations/workspaces/$WORKSPACE_ID/members" \
    -H 'Content-Type: application/json' \
    -H 'anthropic-version: 2026-10-21' \
    -H "Authorization: Bearer $ANTHROPIC_API_KEY" \
    -d '{
          "user_id": "user_01WxYzAbCdEfGhJkMnPqRsTu",
          "workspace_role": "workspace_admin"
        }'
```

### Response (200)

```json
{
  "type": "workspace_member",
  "user_id": "user_01WxYzAbCdEfGhJkMnPqRsTu",
  "workspace_id": "wrkspc_01AbCdEfGhJkLmNpQrStUvWx",
  "workspace_role": "workspace_admin"
}
```
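
In a script, it can help to separate the response body from the HTTP status so that failures are not mistaken for success. The sketch below wraps the same `curl` request in a hypothetical function, `add_workspace_member`. It assumes `ANTHROPIC_API_KEY` is set and that the arguments need no URL or JSON escaping.

```bash
# Hypothetical wrapper around the example request.
# Arguments: $1 = workspace_id, $2 = user_id, $3 = workspace_role
# Assumptions: ANTHROPIC_API_KEY is set; arguments need no URL or JSON escaping.
add_workspace_member() {
  # -w appends the HTTP status code on its own final line.
  response=$(curl -sS -w '\n%{http_code}' \
    "https://api.anthropic.com/v1/organizations/workspaces/$1/members" \
    -H 'Content-Type: application/json' \
    -H 'anthropic-version: 2026-10-21' \
    -H "Authorization: Bearer $ANTHROPIC_API_KEY" \
    -d "{\"user_id\": \"$2\", \"workspace_role\": \"$3\"}") || return 1

  http_status=$(printf '%s\n' "$response" | tail -n 1)
  body=$(printf '%s\n' "$response" | sed '$d')

  if [ "$http_status" = "200" ]; then
    printf '%s\n' "$body"
  else
    # Non-200 responses go to stderr and the function reports failure.
    printf 'HTTP %s: %s\n' "$http_status" "$body" >&2
    return 1
  fi
}
```

For example, `add_workspace_member "$WORKSPACE_ID" user_01WxYzAbCdEfGhJkMnPqRsTu workspace_admin` prints the response body on a 200 status and returns a nonzero exit status otherwise.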