---
title: Delete a Telemetry Destination
url: https://platform.claude.com/docs/en/api/organization/telemetry_destinations/delete
---

# Delete a Telemetry Destination

**DELETE** `/v1/organizations/telemetry_destinations/{destination_id}`

Delete a destination and its workspace list.

After deletion, the API stops sending spans to the destination. Spans from the workspaces it covered still go to any other destinations that cover those workspaces. A deleted destination can't be read, listed, or restored.
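
Because a delete can't be undone, it may help to check first which workspaces no other destination covers. This is a minimal local sketch, assuming you already have your coverage as `destination workspace` pairs, one per line. The input format, the helper name `uncovered_after_delete`, and the sample IDs are hypothetical and are not part of the API.

```bash
# Hypothetical helper. Reads "destination workspace" pairs on stdin (assumed format)
# and prints the workspaces that only the destination in $1 covers.
uncovered_after_delete() {
  awk -v target="$1" '
    $1 == target { by_target[$2] = 1; next }  # covered by the destination to delete
    { by_others[$2] = 1 }                     # covered by some other destination
    END { for (w in by_target) if (!(w in by_others)) print w }
  ' | sort
}

# Hypothetical IDs: tdst_b also covers ws_2, so only ws_1 is left uncovered.
printf '%s\n' 'tdst_a ws_1' 'tdst_a ws_2' 'tdst_b ws_2' | uncovered_after_delete tdst_a
# prints ws_1
```

Empty output means every workspace the destination covers also appears under another destination in your input.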

See the [OpenTelemetry export guide](https://platform.claude.com/docs/en/manage-claude/opentelemetry/api?sdk=http#delivery-and-health) to learn more about managing a destination.

## Path parameters

- `destination_id: string`

  ID of the destination (`tdst_...`).
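
In scripts, an unset or mistyped variable can produce a URL with no destination ID in it. One possible guard is sketched here: it checks for the `tdst_` prefix before building the request URL. The helper name `destination_url` and the ID `tdst_example` are hypothetical, and the check assumes nothing about the ID beyond its prefix.

```bash
# Hypothetical helper. Prints the request URL for the destination ID in $1,
# or fails if the ID is not "tdst_" followed by at least one character.
destination_url() {
  case "$1" in
    tdst_?*)
      printf 'https://api.anthropic.com/v1/organizations/telemetry_destinations/%s\n' "$1"
      ;;
    *)
      echo "not a destination ID: '$1'" >&2
      return 1
      ;;
  esac
}

destination_url tdst_example  # hypothetical ID
# prints https://api.anthropic.com/v1/organizations/telemetry_destinations/tdst_example
```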

## Headers

- `"anthropic-version": optional string`

  The version of the Claude API you want to use.

  See [versioning and version history](https://platform.claude.com/docs/en/api/versioning?sdk=http) for details.

## Returns

- `DeletedTelemetryDestination object`

  Confirmation that a destination was deleted.

  - `type: "telemetry_destination_deleted"`

  - `telemetry_destination_id: string`

    ID of the deleted destination (`tdst_...`).
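
A script can use these two fields to confirm that the intended destination was deleted. This is a rough sketch using plain string matching rather than a JSON parser, assuming the ID contains no whitespace. The helper name `confirms_deletion` and the ID `tdst_example` are hypothetical.

```bash
# Hypothetical helper. Reads a response body on stdin and succeeds only if it
# confirms deletion of the destination ID in $1.
confirms_deletion() {
  # Drop all whitespace so compact and pretty-printed JSON match alike
  # (assumes the ID itself contains no whitespace).
  body=$(tr -d '[:space:]')
  case "$body" in
    *'"type":"telemetry_destination_deleted"'*) ;;
    *) return 1 ;;
  esac
  case "$body" in
    *"\"telemetry_destination_id\":\"$1\""*) ;;
    *) return 1 ;;
  esac
  return 0
}

# Sample body with a hypothetical ID.
response='{"telemetry_destination_id": "tdst_example", "type": "telemetry_destination_deleted"}'
if printf '%s' "$response" | confirms_deletion tdst_example; then
  echo "deleted"
fi
# prints deleted
```

In practice you would pipe the output of the `curl` request into the helper. A JSON parser such as `jq` is likely the sturdier choice where one is available.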

## Example

```bash
# Requires DESTINATION_ID and ANTHROPIC_API_KEY to be set.
curl "https://api.anthropic.com/v1/organizations/telemetry_destinations/$DESTINATION_ID" \
    -X DELETE \
    -H 'anthropic-version: 2026-10-21' \
    -H "Authorization: Bearer $ANTHROPIC_API_KEY"
```

### Response (200)

```json
{
  "telemetry_destination_id": "telemetry_destination_id",
  "type": "telemetry_destination_deleted"
}
```

## Example (Claude Platform on AWS)

```bash
# Signs the request with AWS Signature Version 4 (--aws-sigv4 needs curl 7.75.0 or later).
curl "https://aws-external-anthropic.$AWS_REGION.api.aws/v1/organizations/telemetry_destinations/$DESTINATION_ID" \
    -X DELETE \
    -H 'anthropic-version: 2026-10-21' \
    --aws-sigv4 "aws:amz:$AWS_REGION:aws-external-anthropic" \
    --user "$AWS_ACCESS_KEY_ID:$AWS_SECRET_ACCESS_KEY" \
    -H "x-amz-security-token: $AWS_SESSION_TOKEN" \
    -H "anthropic-workspace-id: $ANTHROPIC_AWS_WORKSPACE_ID"
```

## Example (Google Cloud, Anthropic managed)

```bash
# Authenticates with an access token from gcloud Application Default Credentials.
curl "https://claude.googleapis.com/v1/projects/$ANTHROPIC_GOOGLE_CLOUD_PROJECT/locations/global/claudeOrganization/invoke/v1/organizations/telemetry_destinations/$DESTINATION_ID" \
    -X DELETE \
    -H 'anthropic-version: 2026-10-21' \
    -H "Authorization: Bearer $(gcloud auth application-default print-access-token)"
```