---
title: Delete External Key
url: https://platform.claude.com/docs/en/api/organization/external_keys/delete
---

# Delete External Key

**DELETE** `/v1/organizations/external_keys/{external_key_id}`

Delete an External Key configuration.

The request is rejected if any workspace still references the configuration.

## Path parameters

- `external_key_id: string`

  ID of the External Key.

  maxLength: 2048
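
A client can check the length limit locally before sending a request. This is a minimal sketch: the `external_key_url` helper is hypothetical, rejecting an empty ID is an added assumption, and the ID is assumed to contain only URL-safe characters, so no percent-encoding is applied.

```bash
# Hypothetical helper: validate the ID length, then print the request URL.
# Assumption: the ID is URL-safe, so it is inserted without percent-encoding.
external_key_url() {
  key_id=$1
  # 2048 is the documented maxLength; the empty check is an added assumption.
  if [ -z "$key_id" ] || [ "${#key_id}" -gt 2048 ]; then
    echo "external_key_id must be 1 to 2048 characters long" >&2
    return 1
  fi
  printf 'https://api.anthropic.com/v1/organizations/external_keys/%s\n' "$key_id"
}

external_key_url "ekey_01AbCdEfGhIjKlMnOpQrStUv"
```

The empty check catches an unset variable, which would otherwise produce a URL with no ID at the end.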

## Headers

- `"anthropic-version": optional string`

  The version of the Claude API you want to use.

  See [versioning and version history](https://platform.claude.com/docs/en/api/versioning?sdk=http) for details.

## Returns

- `type: "external_key_deleted"`

  default: external_key_deleted

- `external_key_id: string`

  ID of the deleted External Key.

- `id: string`

  **Deprecated**: Use `external_key_id` instead; `id` always has the same value.

  ID of the deleted External Key.
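
One way to confirm a deletion is to check `type` and compare `external_key_id`, rather than the deprecated `id`, with the ID you sent. In this sketch, `json_string_field` and `confirm_deleted` are hypothetical helpers, and the `sed` extraction assumes a flat JSON object whose string values contain no escaped quotes.

```bash
# Hypothetical helper: print the string value of the named key from JSON on stdin.
# Assumption: flat object, no escaped quotes inside values.
json_string_field() {
  sed -n "s/.*\"$1\"[[:space:]]*:[[:space:]]*\"\([^\"]*\)\".*/\1/p"
}

# Hypothetical helper: succeed only if the body reports deletion of the expected ID.
confirm_deleted() {
  expected_id=$1
  body=$2
  result_type=$(printf '%s\n' "$body" | json_string_field type)
  deleted_id=$(printf '%s\n' "$body" | json_string_field external_key_id)
  [ "$result_type" = "external_key_deleted" ] && [ "$deleted_id" = "$expected_id" ]
}

response='{
  "id": "ekey_01AbCdEfGhIjKlMnOpQrStUv",
  "external_key_id": "ekey_01AbCdEfGhIjKlMnOpQrStUv",
  "type": "external_key_deleted"
}'

if confirm_deleted "ekey_01AbCdEfGhIjKlMnOpQrStUv" "$response"; then
  echo "deleted"
fi
```

The `sed` pattern keeps the sketch free of extra dependencies; a JSON parser such as `jq` is more robust for production scripts.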

## Errors

In addition to the codes below, this method, like any other, can return the general [HTTP errors](https://platform.claude.com/docs/en/api/errors?sdk=http).

Each code below is the value of `error.details.error_code` in the response body.

- `external_key_in_workspace_policy` (HTTP status 400)

  The External Key can't be deleted or reconfigured while the organization's Workspace Policy lists it as an allowed key.

- `sandbox_egress_restricted` (HTTP status 403)

  The request came from a Claude sandbox with restricted network access, which is not allowed to call this endpoint. Send the request from outside the sandbox, or from a sandbox with unrestricted network access.
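
These codes can be mapped to a next step by matching on the HTTP status and `error_code` together. The following is a minimal sketch: `explain_delete_error` and its messages are hypothetical, the sample body is trimmed to the `error.details.error_code` path, and the `sed` extraction assumes `error_code` appears only once in the body.

```bash
# Hypothetical helper: suggest a next step from the HTTP status and response body.
explain_delete_error() {
  http_status=$1
  body=$2
  # Assumption: "error_code" appears once, under error.details.
  code=$(printf '%s\n' "$body" |
    sed -n 's/.*"error_code"[[:space:]]*:[[:space:]]*"\([^"]*\)".*/\1/p')

  case "$http_status:$code" in
    400:external_key_in_workspace_policy)
      echo "Remove the key from the Workspace Policy's allowed keys, then retry."
      ;;
    403:sandbox_egress_restricted)
      echo "Retry from outside the sandbox or from an unrestricted sandbox."
      ;;
    *)
      # Any other failure, including the general HTTP errors.
      echo "Unhandled error: HTTP $http_status"
      ;;
  esac
}

# Hypothetical sample body, trimmed to the documented path.
explain_delete_error 400 \
  '{"error": {"details": {"error_code": "external_key_in_workspace_policy"}}}'
```

Matching on `error_code` distinguishes these cases from other responses that share the same 400 or 403 status.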

## Example

```bash
# Requires EXTERNAL_KEY_ID and ANTHROPIC_API_KEY to be set.
curl "https://api.anthropic.com/v1/organizations/external_keys/$EXTERNAL_KEY_ID" \
    -X DELETE \
    -H 'anthropic-version: 2026-10-21' \
    -H "Authorization: Bearer $ANTHROPIC_API_KEY"
```

### Response (200)

```json
{
  "id": "ekey_01AbCdEfGhIjKlMnOpQrStUv",
  "external_key_id": "ekey_01AbCdEfGhIjKlMnOpQrStUv",
  "type": "external_key_deleted"
}
```
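
By default, `curl` exits with status 0 even when the server returns an HTTP error, so a script has to check the status code itself. A sketch of one approach follows; the `delete_external_key` wrapper is hypothetical, and it assumes 200 is the only success status.

```bash
# Hypothetical wrapper: delete a key and return nonzero unless the status is 200.
delete_external_key() {
  body_file=$(mktemp) || return 1

  # -o stores the response body; -w prints the HTTP status code to stdout.
  http_status=$(curl -sS -o "$body_file" -w '%{http_code}' \
      "https://api.anthropic.com/v1/organizations/external_keys/$1" \
      -X DELETE \
      -H 'anthropic-version: 2026-10-21' \
      -H "Authorization: Bearer $ANTHROPIC_API_KEY") || http_status=000

  # Assumption: 200 is the only success status.
  if [ "$http_status" = "200" ]; then
    cat "$body_file"
    result=0
  else
    echo "Delete failed with HTTP status $http_status" >&2
    cat "$body_file" >&2
    result=1
  fi

  rm -f "$body_file"
  return "$result"
}
```

Call it as `delete_external_key "$EXTERNAL_KEY_ID"`. The response body goes to stdout on success and to stderr on failure.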

## Example (Claude Platform on AWS)

```bash
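# --aws-sigv4 requires curl 7.75.0 or later.
# The x-amz-security-token header applies to temporary AWS credentials.
curl "https://aws-external-anthropic.${AWS_REGION}.api.aws/v1/organizations/external_keys/$EXTERNAL_KEY_ID" \
    -X DELETE \
    -H 'anthropic-version: 2026-10-21' \
    --aws-sigv4 "aws:amz:${AWS_REGION}:aws-external-anthropic" \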
    --user "$AWS_ACCESS_KEY_ID:$AWS_SECRET_ACCESS_KEY" \
    -H "x-amz-security-token: $AWS_SESSION_TOKEN" \
    -H "anthropic-workspace-id: $ANTHROPIC_AWS_WORKSPACE_ID"
```

## Example (Google Cloud, Anthropic managed)

```bash
# Authenticates with an access token from Application Default Credentials.
curl "https://claude.googleapis.com/v1/projects/$ANTHROPIC_GOOGLE_CLOUD_PROJECT/locations/global/claudeOrganization/invoke/v1/organizations/external_keys/$EXTERNAL_KEY_ID" \
    -X DELETE \
    -H 'anthropic-version: 2026-10-21' \
    -H "Authorization: Bearer $(gcloud auth application-default print-access-token)"
```