---
title: Delete Invite
url: https://platform.claude.com/docs/en/api/organization/invites/delete
---

# Delete Invite

**DELETE** `/v1/organizations/invites/{invite_id}`

Delete a pending invite.

## Path parameters

- `invite_id: string`

  ID of the Invite to delete.

## Headers

- `"anthropic-version": optional string`

  The version of the Claude API you want to use.

  Read more in our guide to [versioning and version history](https://platform.claude.com/docs/en/api/versioning?sdk=http).

## Returns

- `type: "invite_deleted"`

  Deleted object type.

  For Invites, this is always `"invite_deleted"`.

  default: `"invite_deleted"`

- `invite_id: string`

  ID of the Invite.

- `id: string`

  **Deprecated**: Use `invite_id` instead; `id` always has the same value.

  ID of the Invite.
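
One way to consume these fields is to confirm that `type` is `"invite_deleted"` and then read `invite_id` rather than the deprecated `id`. This is a minimal sketch: `json_string_field` and `deleted_invite_id` are hypothetical helper names, and the `sed` matching assumes a flat JSON object whose string values contain no escaped quotes.

```bash
# Hypothetical helper: print the string value of key $2 in the JSON text $1.
# Assumption: flat JSON object, no escaped quotes inside values.
json_string_field() {
  printf '%s' "$1" | tr -d '\n' |
    sed -n "s/.*\"$2\"[[:space:]]*:[[:space:]]*\"\([^\"]*\)\".*/\1/p"
}

# Hypothetical helper: print the deleted invite's ID, or return 1 if the
# body does not describe a deleted invite.
deleted_invite_id() {
  [ "$(json_string_field "$1" type)" = "invite_deleted" ] || return 1
  # Read invite_id, since id is deprecated.
  json_string_field "$1" invite_id
}

response='{
  "id": "invite_015gWxCN9Hfg2QhZwTK7Mdeu",
  "invite_id": "invite_015gWxCN9Hfg2QhZwTK7Mdeu",
  "type": "invite_deleted"
}'
deleted_invite_id "$response"
```

A dedicated JSON parser such as `jq` is more robust than `sed` when one is available.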

## Errors

Like any method, this one can return the general [HTTP errors](https://platform.claude.com/docs/en/api/errors?sdk=http) in addition to the codes listed below.

Each code below is returned as the value of `error.details.error_code` in the response body.

- `sandbox_egress_restricted` (HTTP status 403)

  The request came from a Claude sandbox with restricted network access, and such sandboxes are not allowed to make this request. Send it from outside the sandbox, or from a sandbox with unrestricted network access.
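
A client can tell this error apart from other failures by checking both the HTTP status and `error.details.error_code`. This is a minimal sketch: `describe_error` and its messages are hypothetical, the sample body is illustrative and shows only the documented path, and the `sed` match assumes `error_code` appears at most once in the body.

```bash
# Hypothetical helper: print a hint for HTTP status $1 and response body $2.
describe_error() {
  # Assumption: "error_code" appears at most once (under error.details).
  error_code=$(printf '%s' "$2" | tr -d '\n' |
    sed -n 's/.*"error_code"[[:space:]]*:[[:space:]]*"\([^"]*\)".*/\1/p')

  if [ "$1" = "403" ] && [ "$error_code" = "sandbox_egress_restricted" ]; then
    echo "Restricted sandbox: resend from outside it or from an unrestricted one."
  else
    # Anything else is treated as one of the general HTTP errors.
    echo "Request failed with HTTP status $1."
  fi
}

# Illustrative body containing only the error.details.error_code path.
describe_error 403 '{"error":{"details":{"error_code":"sandbox_egress_restricted"}}}'
```

Retrying from the same restricted sandbox is unlikely to help, since the cause is where the request originates.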

## Example

```bash
# Set INVITE_ID and ANTHROPIC_API_KEY in the environment before running.
curl "https://api.anthropic.com/v1/organizations/invites/$INVITE_ID" \
    -X DELETE \
    -H 'anthropic-version: 2026-10-21' \
    -H "Authorization: Bearer $ANTHROPIC_API_KEY"
```

### Response (200)

```json
{
  "id": "invite_015gWxCN9Hfg2QhZwTK7Mdeu",
  "invite_id": "invite_015gWxCN9Hfg2QhZwTK7Mdeu",
  "type": "invite_deleted"
}
```
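
In a script, it can help to separate the HTTP status from the body so that only a 200 response counts as success. This is a minimal sketch that reuses the URL and headers from the `curl` example; `delete_invite` is a hypothetical wrapper name, and it assumes `ANTHROPIC_API_KEY` is already set.

```bash
# Hypothetical wrapper: delete the invite whose ID is $1.
# Assumption: ANTHROPIC_API_KEY is set in the environment.
delete_invite() {
  # -w appends the HTTP status code on its own line after the body.
  response=$(curl -sS "https://api.anthropic.com/v1/organizations/invites/$1" \
    -X DELETE \
    -H 'anthropic-version: 2026-10-21' \
    -H "Authorization: Bearer $ANTHROPIC_API_KEY" \
    -w '\n%{http_code}') || return 1

  http_status=$(printf '%s\n' "$response" | tail -n 1) # last line
  body=$(printf '%s\n' "$response" | sed '$d')         # everything before it

  if [ "$http_status" = "200" ]; then
    printf '%s\n' "$body"
  else
    # Send the status and error body to stderr and signal failure.
    printf 'HTTP %s: %s\n' "$http_status" "$body" >&2
    return 1
  fi
}
```

Call it as `delete_invite "$INVITE_ID"`. The explicit status check matters because `curl` exits with 0 on HTTP error responses unless it is given an option such as `--fail`.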