---
title: Delete Plugin
url: https://platform.claude.com/docs/en/api/organization/plugins/delete
---

# Delete Plugin

**DELETE** `/v1/organizations/plugins/{plugin_id}`

Permanently delete a Plugin and every version it holds, exactly as when an
administrator deletes it in claude.ai. The Plugin may belong to the organization or
to a member, including a member who has since left the organization. Do not delete a
Plugin only because your pipeline did not create it: a member or an administrator
might have added it in claude.ai.
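
One way for a pipeline to respect this is to delete only Plugins it has a record of creating. A minimal sketch, assuming the pipeline keeps two plain-text files with one Plugin ID per line; the file names and the `plugins_to_delete` helper are hypothetical and not part of the API.

```bash
# Hypothetical inputs, one Plugin ID per line:
#   $1  IDs this pipeline recorded when it created a Plugin (e.g. created.txt)
#   $2  IDs the pipeline now wants to retire (e.g. retired.txt)
plugins_to_delete() {
  # Print only the lines of $2 that exactly match a whole line of $1.
  # grep exits 1 when nothing matches; treat that as success, but keep real errors.
  grep -Fx -f "$1" "$2" || [ $? -eq 1 ]
}
```

With `plugins_to_delete created.txt retired.txt`, an ID that appears only in `retired.txt` is left out, so a Plugin added in claude.ai is not selected for deletion.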

Deleting an organization-owned Plugin also deletes its installation settings. Deleting
a member-owned Plugin withdraws its shares, and its owner no longer has it.

To take an organization-owned Plugin out of use reversibly, set its
organization-wide installation setting to `not_available` instead, and remove or
change any group settings, which override that setting for the group's members. Only
a Plugin in a `manual` marketplace can be deleted here. A request to delete a Plugin
synchronized from a repository returns 400; remove it from the repository instead.
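
These rules can be sketched as a small decision helper. The `removal_action` function, its argument values (other than `manual`), and the labels it prints are hypothetical; how you look up a Plugin's owner and marketplace is left out.

```bash
# Hypothetical helper: pick a removal route for one Plugin.
#   $1  owner:       organization | member
#   $2  marketplace: manual | repository   ("repository" is an illustrative label)
#   $3  reversible:  yes | no
removal_action() {
  if [ "$3" = yes ]; then
    if [ "$1" = organization ]; then
      echo set-not-available       # also remove or change group settings
    else
      echo review                  # no reversible route is described for member-owned Plugins
    fi
    return
  fi
  case $2 in
    manual)     echo delete ;;                 # the only case this endpoint accepts
    repository) echo remove-from-repository ;; # DELETE would return 400
    *)          echo review ;;                 # unknown kind: do not guess
  esac
}
```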

**Accepted credentials:** an Admin API key with the `write:plugins` scope.

**Rate limit:** 60 requests per minute per organization, shared by all Plugins API requests that create, change, or delete something.
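
A limit of 60 requests per minute works out to one request per second, so a batch of deletions can stay under it with a fixed pause. A minimal sketch, assuming no other client is using the shared limit at the same time; the `delete_paced` helper is hypothetical, and the headers are taken from this page's example request.

```bash
# Hypothetical helper: read Plugin IDs from stdin, delete each one,
# and print "<id> <HTTP status>". $1 is the pause in seconds (default 1).
delete_paced() {
  delay=${1:-1}
  while IFS= read -r plugin_id; do
    [ -n "$plugin_id" ] || continue   # skip blank lines
    http_status=$(curl -sS -o /dev/null -w '%{http_code}' -X DELETE \
      -H 'anthropic-version: 2026-10-21' \
      -H "Authorization: Bearer $ANTHROPIC_API_KEY" \
      "https://api.anthropic.com/v1/organizations/plugins/$plugin_id")
    echo "$plugin_id $http_status"
    # Assumption: this loop is the only writer using the organization's limit.
    sleep "$delay"
  done
}
```

If other jobs also create, change, or delete Plugins, pass a longer pause, for example `delete_paced 2 < ids.txt` (a hypothetical file) to use about half of the limit.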

The `anthropic-beta: ce-plugins-2026-09-01` header is accepted but not required. A request without it must send `anthropic-version`. The Plugins API is available to Claude Enterprise organizations only. It is not available to Claude Platform (Claude Console) organizations, or to organizations with HIPAA readiness enabled.
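
The two header choices can be sketched in one function. The `delete_plugin` helper and its `beta` argument are hypothetical, the version value comes from this page's example request, and the sketch sends `anthropic-version` with or without the beta header.

```bash
# Hypothetical helper: delete_plugin PLUGIN_ID [beta]
delete_plugin() {
  # Without the beta header, anthropic-version must be sent.
  headers=(-H 'anthropic-version: 2026-10-21')
  if [ "${2:-}" = beta ]; then
    # The beta header is accepted but not required.
    headers+=(-H 'anthropic-beta: ce-plugins-2026-09-01')
  fi
  curl -sS -X DELETE \
    "${headers[@]}" \
    -H "Authorization: Bearer $ANTHROPIC_API_KEY" \
    "https://api.anthropic.com/v1/organizations/plugins/$1"
}
```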

## Path parameters

- `plugin_id: string`

  ID of the Plugin (prefixed `plugin_`).

## Headers

- `"anthropic-version": optional string`

  The version of the Claude API you want to use. Required when the request omits the `anthropic-beta` header.

  Read more about versioning and our version history [here](https://platform.claude.com/docs/en/api/versioning?sdk=http).

## Returns

- `DeletedPlugin object`

  - `type: "plugin_deleted"`

    Always `plugin_deleted`.

    default: `plugin_deleted`

  - `plugin_id: string`

    The deleted Plugin's ID.

  - `id: string`

    **Deprecated**: Use `plugin_id` instead; `id` always has the same value.

    The deleted Plugin's ID.
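
A caller can confirm the result by checking `type` and the non-deprecated `plugin_id` field. A minimal sketch with hypothetical helpers `field` and `confirm_deleted`; it uses `sed` pattern matching rather than a JSON parser, which assumes a flat response with no escaped quotes.

```bash
# Hypothetical helper: print the string value of key $1 from JSON on stdin.
# Assumption: flat object, no escaped quotes inside values.
field() {
  sed -n "s/.*\"$1\"[[:space:]]*:[[:space:]]*\"\([^\"]*\)\".*/\1/p"
}

# Hypothetical helper: succeed if body $2 reports that Plugin $1 was deleted.
# Reads plugin_id, not the deprecated id field.
confirm_deleted() {
  [ "$(printf '%s\n' "$2" | field type)" = plugin_deleted ] &&
    [ "$(printf '%s\n' "$2" | field plugin_id)" = "$1" ]
}
```

Where `jq` is installed, `jq -r .plugin_id` is a sturdier way to read the same field.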

## Errors

Any method can also return the general [HTTP errors](https://platform.claude.com/docs/en/api/errors?sdk=http).

Each code below is the value of `error.details.error_code` in the response body.

- `cmek_key_disabled` (HTTP status 400)

  The workspace's customer-managed encryption key is disabled or revoked. Re-enable the key, then retry.

- `sandbox_egress_restricted` (HTTP status 403)

  The request came from a Claude sandbox with restricted network access, which is not allowed to make this request. Send it from outside the sandbox, or from a sandbox with unrestricted network access.
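
A client can map these codes to a next step. A minimal sketch; the `explain_error` helper and its messages are hypothetical, and it extracts `error_code` with `sed`, assuming the key appears at most once in the body.

```bash
# Hypothetical helper: explain_error HTTP_STATUS RESPONSE_BODY
explain_error() {
  # Assumption: "error_code" appears at most once (under error.details).
  code=$(printf '%s\n' "$2" |
    sed -n 's/.*"error_code"[[:space:]]*:[[:space:]]*"\([^"]*\)".*/\1/p')
  case $code in
    cmek_key_disabled)
      echo "Re-enable the encryption key, then retry." ;;
    sandbox_egress_restricted)
      echo "Retry from outside the restricted sandbox." ;;
    *)
      echo "HTTP $1: see the general HTTP errors." ;;
  esac
}
```

The sketch branches on the code rather than the status because a 400 can also mean the Plugin is synchronized from a repository.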

## Example

```bash
curl "https://api.anthropic.com/v1/organizations/plugins/$PLUGIN_ID" \
    -X DELETE \
    -H 'anthropic-version: 2026-10-21' \
    -H "Authorization: Bearer $ANTHROPIC_API_KEY"
```

### Response (200)

```json
{
  "id": "plugin_01JyHfbRkZvD1gW7oTqXc3Ne",
  "plugin_id": "plugin_01JyHfbRkZvD1gW7oTqXc3Ne",
  "type": "plugin_deleted"
}
```