---
title: Delete RBAC Group
url: https://platform.claude.com/docs/en/api/organization/rbac_groups/delete
---

# Delete RBAC Group

**DELETE** `/v1/organizations/rbac_groups/{rbac_group_id}`

Delete an RBAC Group. Groups provisioned by an identity provider (source type `"scim"`) cannot be deleted via the API while a directory is connected.

The RBAC Groups API is available to Claude Enterprise organizations only.

## Path parameters

- `rbac_group_id: string`

  ID of the RBAC Group to delete.

## Headers

- `"anthropic-version": optional string`

  The version of the Claude API you want to use.

  Read more about [versioning and our version history](https://platform.claude.com/docs/en/api/versioning?sdk=http).

## Returns

- `DeletedRBACGroup object`

  - `type: "rbac_group_deleted"`

    Deleted object type.

    For RBAC Groups, this is always `"rbac_group_deleted"`.

    Default: `"rbac_group_deleted"`

  - `rbac_group_id: string`

    ID of the deleted RBAC Group.

  - `id: string`

    **Deprecated**: Use `rbac_group_id` instead; `id` always has the same value.

    ID of the RBAC Group.
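
A minimal sketch of reading this object in a shell script: confirm that `type` is `"rbac_group_deleted"`, then read `rbac_group_id` rather than the deprecated `id`. The helpers `json_field` and `deleted_group_id` are hypothetical, and the `sed` extraction assumes a flat JSON object whose string values contain no escaped quotes.

```bash
# Hypothetical helper: print the string value of key $1 from JSON on stdin.
# Assumes each key and its value are on the same line, with no escaped quotes.
json_field() {
  sed -n "s/.*\"$1\"[[:space:]]*:[[:space:]]*\"\([^\"]*\)\".*/\1/p"
}

# Hypothetical helper: print the deleted group's ID from a response on stdin,
# or return 1 if the object is not a deletion confirmation.
deleted_group_id() {
  local body object_type
  body=$(cat)
  object_type=$(printf '%s\n' "$body" | json_field type)
  [ "$object_type" = "rbac_group_deleted" ] || return 1
  # Read rbac_group_id, not the deprecated id field.
  printf '%s\n' "$body" | json_field rbac_group_id
}

response='{"id":"rbac_group_012rppKaSVsmTo6NqRDXQXNF","rbac_group_id":"rbac_group_012rppKaSVsmTo6NqRDXQXNF","type":"rbac_group_deleted"}'
printf '%s\n' "$response" | deleted_group_id
# prints rbac_group_012rppKaSVsmTo6NqRDXQXNF
```

For anything beyond a quick script, a real JSON parser is safer than pattern matching.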

## Errors

In addition to the error codes listed below, any method can return the general [HTTP errors](https://platform.claude.com/docs/en/api/errors?sdk=http).

Each code below is the value of `error.details.error_code` in the response body.

- `rbac_group_grants_owner_access` (HTTP status 400)

  A role attached to an RBAC Group in the request grants owner access. For such a group, this API does not add members (directly or through an invite), remove members, or delete the group. Make the change in the organization's admin settings in Claude.

- `rbac_group_owner_access_unconfirmed` (HTTP status 400)

  The API could not finish checking whether an RBAC Group in the request grants owner access, so it made no change. Retrying the same request will not help. Make the change in the organization's admin settings in Claude.

- `sandbox_egress_restricted` (HTTP status 403)

  The request came from a Claude sandbox with restricted network access, and such sandboxes are not allowed to make this request. Send it from outside the sandbox, or from a sandbox with unrestricted network access.
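
One way a script might branch on these codes is sketched here. The function `next_step_for_error` and the labels it prints are hypothetical. The sample body is an assumption that shows only the `error.details.error_code` path; real error responses may contain other fields.

```bash
# Hypothetical helper: read an error body on stdin and print a suggested next step.
# The printed labels are illustrative and are not part of the API.
next_step_for_error() {
  local code
  # Assumes "error_code" appears once, on the same line as its string value.
  code=$(sed -n 's/.*"error_code"[[:space:]]*:[[:space:]]*"\([^"]*\)".*/\1/p')
  case "$code" in
    rbac_group_grants_owner_access|rbac_group_owner_access_unconfirmed)
      # Both 400 codes direct you to the organization's admin settings.
      echo "use-admin-settings" ;;
    sandbox_egress_restricted)
      # The 403 code depends on where the request was sent from.
      echo "resend-from-unrestricted-network" ;;
    *)
      # No recognized code: fall back to the general HTTP error handling.
      echo "see-general-http-errors" ;;
  esac
}

# Assumed minimal error body, trimmed to the documented path.
echo '{"error":{"details":{"error_code":"sandbox_egress_restricted"}}}' | next_step_for_error
# prints resend-from-unrestricted-network
```

None of the three branches resends the request unchanged: each documented code calls for a different tool or a different network environment.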

## Example

```bash
# Requires RBAC_GROUP_ID and ANTHROPIC_API_KEY to be set in the shell.
curl "https://api.anthropic.com/v1/organizations/rbac_groups/$RBAC_GROUP_ID" \
    -X DELETE \
    -H 'anthropic-version: 2026-10-21' \
    -H "Authorization: Bearer $ANTHROPIC_API_KEY"
```
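
By default, `curl` exits with status 0 even when the server returns a 400 or 403, so a script has to check the HTTP status itself. A minimal sketch, assuming only a 200 response counts as success; the wrapper `delete_rbac_group` and its return codes are hypothetical.

```bash
# Hypothetical wrapper: delete the group whose ID is $1.
# Returns 0 on HTTP 200, 1 on any other HTTP status, 2 if curl itself fails.
delete_rbac_group() {
  local out http_code body
  # -w appends the HTTP status code on its own line after the response body.
  out=$(curl -sS -X DELETE -w '\n%{http_code}' \
    "https://api.anthropic.com/v1/organizations/rbac_groups/$1" \
    -H 'anthropic-version: 2026-10-21' \
    -H "Authorization: Bearer $ANTHROPIC_API_KEY") || return 2

  http_code=$(printf '%s\n' "$out" | tail -n 1)  # last line: status code
  body=$(printf '%s\n' "$out" | sed '$d')        # everything before it: body

  if [ "$http_code" = "200" ]; then
    printf '%s\n' "$body"
  else
    printf 'HTTP %s: %s\n' "$http_code" "$body" >&2
    return 1
  fi
}
```

Call it as `delete_rbac_group "$RBAC_GROUP_ID"`. The error body is written to stderr rather than discarded, so `error.details.error_code` stays available for inspection.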

### Response (200)

```json
{
  "id": "rbac_group_012rppKaSVsmTo6NqRDXQXNF",
  "rbac_group_id": "rbac_group_012rppKaSVsmTo6NqRDXQXNF",
  "type": "rbac_group_deleted"
}
```