---
title: Delete Service Account Workspace Member
url: https://platform.claude.com/docs/en/api/organization/workspaces/service_accounts/remove
---

# Delete Service Account Workspace Member

**DELETE** `/v1/organizations/workspaces/{workspace_id}/service_accounts/{service_account_id}`

**Requires an OAuth access token with the `org:admin` scope**, from `ant auth login --scope org:admin` or a workload identity federation rule; Admin API keys are not accepted. See [Manage WIF with the Admin API](https://platform.claude.com/docs/en/manage-claude/wif-admin-api?sdk=http).

Remove a service account from a workspace.

Removal is idempotent: the request returns 200 even if the membership was already removed. The default workspace and archived workspaces are special cases:

- Deleting the implicit default-workspace membership returns 200 but is a no-op; the membership persists.
- Deleting an explicit default-workspace membership reverts the service account to the implicit `workspace_user` membership.
- Deleting a membership in an archived workspace returns 400.
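
These rules can be summarized as a lookup from the starting state to the expected status and remaining membership. The following is a minimal local sketch that makes no API call. The function `expected_delete_outcome` and its labels (`default`, `archived`, `other`, `implicit`, `explicit`, `none`) are hypothetical, and it assumes that deleting an explicit default-workspace membership returns 200.

```bash
# Hypothetical helper: models the documented rules locally, with no API call.
# Usage: expected_delete_outcome <default|archived|other> <implicit|explicit|none>
# Prints the expected HTTP status and the membership left afterward.
expected_delete_outcome() {
  case "$1:$2" in
    archived:*)       echo "400 rejected" ;;  # archived workspaces return 400
    default:implicit) echo "200 implicit" ;;  # no-op: the membership persists
    default:explicit) echo "200 implicit" ;;  # reverts to workspace_user (200 is assumed)
    other:explicit)   echo "200 none" ;;      # the membership is removed
    other:none)       echo "200 none" ;;      # idempotent: already removed
    *) echo "unsupported state: $1:$2" >&2; return 2 ;;
  esac
}

expected_delete_outcome default explicit  # prints "200 implicit"
expected_delete_outcome other none        # prints "200 none"
```

Because the default-workspace cases leave an implicit membership in place, a 200 status alone does not confirm that the service account has lost access.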

## Path parameters

- `workspace_id: string`

  Tagged ID (`wrkspc_...`) of the workspace to remove the service account from.

- `service_account_id: string`

  Tagged ID (`svac_...`) of the service account to remove.

## Headers

- `"anthropic-version": optional string`

  The version of the Claude API you want to use.

  See [versioning and version history](https://platform.claude.com/docs/en/api/versioning?sdk=http) for details.

## Returns

- `type: "service_account_workspace_member_deleted"`

  default: `service_account_workspace_member_deleted`

- `service_account_id: string`

  Tagged service account ID (`svac_...`) named in the delete request. Removal is idempotent; see the endpoint description for the implicit-membership no-op.

- `workspace_id: string`

  Tagged workspace ID (`wrkspc_...`) named in the delete request.

## Errors

Any method can also return the general [HTTP errors](https://platform.claude.com/docs/en/api/errors?sdk=http).

Each code below is the value of `error.details.error_code` in the response body.

- `sandbox_egress_restricted` (HTTP status 403)

  The request came from a Claude sandbox with restricted network access, which is not allowed to make this request. Send it from outside the sandbox, or from a sandbox with unrestricted network access.
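
A client can tell this error apart from other 403 responses by checking `error.details.error_code`. The following is a minimal sketch: the helpers `error_code` and `describe_failure` are hypothetical, and the sample body is an assumed shape that shows only the `error.details.error_code` path.

```bash
# Hypothetical helper: prints the "error_code" string value from a JSON body.
# A text match keeps the sketch dependency-free; it assumes the key appears once.
error_code() {
  printf '%s\n' "$1" |
    sed -n 's/.*"error_code"[[:space:]]*:[[:space:]]*"\([^"]*\)".*/\1/p'
}

# Hypothetical helper: maps an HTTP status and response body to a next step.
describe_failure() {
  if [ "$1" = 403 ] && [ "$(error_code "$2")" = sandbox_egress_restricted ]; then
    echo "resend from outside the restricted sandbox"
  else
    echo "general HTTP error $1"
  fi
}

# Assumed sample body: real responses may carry additional fields.
sample='{"error":{"details":{"error_code":"sandbox_egress_restricted"}}}'
describe_failure 403 "$sample"  # prints "resend from outside the restricted sandbox"
```

In production scripts, a JSON parser is more robust than a text match.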

## Example

```bash
curl https://api.anthropic.com/v1/organizations/workspaces/$WORKSPACE_ID/service_accounts/$SERVICE_ACCOUNT_ID \
    -X DELETE \
    -H 'anthropic-version: 2026-10-21' \
    -H "Authorization: Bearer $ANTHROPIC_API_KEY"
```

### Response (200)

```json
{
  "service_account_id": "service_account_id",
  "type": "service_account_workspace_member_deleted",
  "workspace_id": "workspace_id"
}
```
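
In a script, it helps to separate the status code from the body so that a 400 or 403 is not mistaken for success. The following is a minimal sketch that wraps the same request. The function `remove_service_account` is hypothetical, and `OAUTH_ACCESS_TOKEN` is a placeholder name for an OAuth access token with the `org:admin` scope.

```bash
# Hypothetical wrapper. Usage: remove_service_account <workspace_id> <service_account_id>
# OAUTH_ACCESS_TOKEN (placeholder name) must hold an org:admin OAuth access token.
# Returns 0 on HTTP 200, 1 on any other status, and 2 if curl itself fails.
remove_service_account() {
  url="https://api.anthropic.com/v1/organizations/workspaces/$1/service_accounts/$2"

  # -w appends the HTTP status on its own line after the response body.
  response=$(curl -sS -X DELETE -w '\n%{http_code}' \
    -H 'anthropic-version: 2026-10-21' \
    -H "Authorization: Bearer $OAUTH_ACCESS_TOKEN" \
    "$url") || return 2

  http_status=$(printf '%s\n' "$response" | tail -n 1)  # last line: status
  body=$(printf '%s\n' "$response" | sed '$d')          # everything else: body

  if [ "$http_status" = 200 ]; then
    printf '%s\n' "$body"
  else
    printf 'HTTP %s: %s\n' "$http_status" "$body" >&2
    return 1
  fi
}
```

Call it as `remove_service_account "$WORKSPACE_ID" "$SERVICE_ACCOUNT_ID"`. Because removal is idempotent, repeating the call after a network failure (return code 2) should be safe.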