---
title: Delete Workspace Member
url: https://platform.claude.com/docs/en/api/organization/workspaces/members/remove
---

# Delete Workspace Member

**DELETE** `/v1/organizations/workspaces/{workspace_id}/members/{user_id}`

Removes a User from a Workspace.

## Path parameters

- `workspace_id: string`

  ID of the Workspace.

- `user_id: string`

  ID of the User.
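
Both IDs are substituted into the URL path, so an empty value produces a malformed path. Below is a minimal sketch of a guard against that. It assumes the IDs contain only URL-safe characters, as the sample IDs on this page do. The `member_url` helper is hypothetical and not part of the API.

```bash
# Hypothetical helper: print the request URL for a workspace ID and a user ID.
# Assumption: both IDs are URL-safe, so no percent-encoding is applied.
member_url() {
  workspace_id=${1:-}
  user_id=${2:-}

  # Refuse to build a path with an empty segment.
  if [ -z "$workspace_id" ] || [ -z "$user_id" ]; then
    echo "workspace_id and user_id are both required" >&2
    return 1
  fi

  printf 'https://api.anthropic.com/v1/organizations/workspaces/%s/members/%s\n' \
    "$workspace_id" "$user_id"
}

member_url wrkspc_01AbCdEfGhJkLmNpQrStUvWx user_01WxYzAbCdEfGhJkMnPqRsTu
```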

## Headers

- `"anthropic-version": optional string`

  The version of the Claude API you want to use.

  For the versioning policy and version history, see [API versioning](https://platform.claude.com/docs/en/api/versioning?sdk=http).

## Returns

- `type: "workspace_member_deleted"`

  Deleted object type.

  For Workspace Members, this is always `"workspace_member_deleted"`.

  default: `"workspace_member_deleted"`

- `user_id: string`

  ID of the User.

- `workspace_id: string`

  ID of the Workspace.

## Errors

In addition to the codes listed in this section, any method can return the general [HTTP errors](https://platform.claude.com/docs/en/api/errors?sdk=http).

Each code below is the value of `error.details.error_code` in the response body.

- `sandbox_egress_restricted` (HTTP status 403)

  The request came from a Claude sandbox with restricted network access, and such a sandbox is not allowed to make this request. Send it from outside the sandbox, or from a sandbox with unrestricted network access.
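
The status code alone may not identify the cause of a 403, so a client can branch on the error code as well. The sketch below shows one way to do that. The `describe_error` helper and its messages are hypothetical, and the sample body is an assumption that contains only the documented `error.details.error_code` path (real error bodies may carry other fields).

```bash
# Hypothetical helper: summarize a failed response from its status and body.
describe_error() {
  http_status=$1
  body=$2

  # Assumption: "error_code" appears once, with its value on the same line.
  code=$(printf '%s\n' "$body" \
    | sed -n 's/.*"error_code"[[:space:]]*:[[:space:]]*"\([^"]*\)".*/\1/p' \
    | head -n 1)

  if [ "$http_status" = "403" ] && [ "$code" = "sandbox_egress_restricted" ]; then
    echo "Blocked by sandbox network restrictions: resend from an unrestricted environment"
  else
    # Any other failure: report the status and the code, if one was found.
    echo "HTTP $http_status (error_code: ${code:-none})"
  fi
}

# Hypothetical body, reduced to the documented error.details.error_code path.
describe_error 403 '{"error": {"details": {"error_code": "sandbox_egress_restricted"}}}'
```

The `sed` match keeps the sketch free of extra dependencies, but it is a text match rather than a JSON parse. A JSON parser is the safer choice in production code.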

## Example

```bash
# Requires WORKSPACE_ID, USER_ID, and ANTHROPIC_API_KEY to be set in the shell.
curl "https://api.anthropic.com/v1/organizations/workspaces/$WORKSPACE_ID/members/$USER_ID" \
    -X DELETE \
    -H 'anthropic-version: 2026-10-21' \
    -H "Authorization: Bearer $ANTHROPIC_API_KEY"
```

### Response (200)

```json
{
  "type": "workspace_member_deleted",
  "user_id": "user_01WxYzAbCdEfGhJkMnPqRsTu",
  "workspace_id": "wrkspc_01AbCdEfGhJkLmNpQrStUvWx"
}
```
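
By default, `curl` exits successfully even when the server returns an HTTP error, so a script has to check the result itself. Below is a minimal sketch that sends the same request and treats it as successful only when the status is 200 and `type` is `"workspace_member_deleted"`. The `delete_member` function and its messages are hypothetical, and it assumes `ANTHROPIC_API_KEY` is already set.

```bash
# Hypothetical helper: delete_member WORKSPACE_ID USER_ID
# Assumption: ANTHROPIC_API_KEY is set in the environment.
delete_member() {
  # -w appends the HTTP status code on its own line after the body.
  response=$(curl -sS -X DELETE \
    -H 'anthropic-version: 2026-10-21' \
    -H "Authorization: Bearer $ANTHROPIC_API_KEY" \
    -w '\n%{http_code}' \
    "https://api.anthropic.com/v1/organizations/workspaces/$1/members/$2") || return 1

  # Split the output: the last line is the status, the rest is the body.
  http_status=$(printf '%s\n' "$response" | tail -n 1)
  body=$(printf '%s\n' "$response" | sed '$d')

  if [ "$http_status" = "200" ] && printf '%s\n' "$body" \
      | grep -q '"type"[[:space:]]*:[[:space:]]*"workspace_member_deleted"'; then
    echo "Removed $2 from $1"
  else
    printf 'Request failed (HTTP %s): %s\n' "$http_status" "$body" >&2
    return 1
  fi
}
```

Call it as `delete_member "$WORKSPACE_ID" "$USER_ID"`. The nonzero return value on failure lets a script stop with `|| exit 1`.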