---
title: Deny Spend Limit Increase Request
url: https://platform.claude.com/docs/en/api/organization/spend_limits/increase_requests/deny
---

# Deny Spend Limit Increase Request

**POST** `/v1/organizations/spend_limit_increase_requests/{spend_limit_increase_request_id}/deny`

Deny a pending spend limit increase request.

The call is idempotent for a request that is already `denied`. Denying a request
that is already `approved` returns HTTP 400. Anthropic emails the requester
unless `suppress_notification` is set.
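
A minimal sketch of how a caller might act on these outcomes. The helper `classify_deny_status` and its labels are hypothetical. It assumes that denying an already-`denied` request returns 200 like the first call, and that 429 and 5xx responses are worth retrying.

```bash
# Hypothetical helper: map the HTTP status of a deny call to a label.
classify_deny_status() {
  case "$1" in
    # Assumption: a repeat deny also returns 200.
    200) echo "denied" ;;
    # Returned for an already-approved request, and possibly for other invalid input.
    400) echo "rejected" ;;
    # Assumption: rate limits and server errors are transient.
    429|5[0-9][0-9]) echo "retry" ;;
    # Anything else (for example 403) needs a look at the response body.
    *) echo "error" ;;
  esac
}

classify_deny_status 400  # prints "rejected"
```

Idempotency is what makes the `retry` branch reasonable: if an earlier attempt already took effect, repeating it leaves the request `denied`.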

## Path parameters

- `spend_limit_increase_request_id: string`

  ID of the spend limit increase request.

## Headers

- `"anthropic-version": optional string`

  The version of the Claude API you want to use.

  See [versioning and version history](https://platform.claude.com/docs/en/api/versioning?sdk=http) for details.

## Body parameters

- `suppress_notification: optional boolean`

  When set, Anthropic does not email the requester.
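
Because the only body parameter is optional, the body takes one of two simple shapes. In this sketch, `deny_body` and its `quiet` argument are hypothetical names, and it assumes that "set" means sending the JSON value `true`.

```bash
# Hypothetical helper: print the JSON body for a deny call.
deny_body() {
  if [ "${1:-}" = "quiet" ]; then
    # Assumption: `true` is the value that suppresses the email.
    printf '%s' '{"suppress_notification": true}'
  else
    # Omitting the parameter means the requester is emailed.
    printf '%s' '{}'
  fi
}
```

The output can be passed to curl as `-d "$(deny_body quiet)"`.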

## Returns

- `SpendLimitIncreaseRequest object`

  - `type: "spend_limit_increase_request"`

    default: spend_limit_increase_request

  - `id: string`

  - `actor: SpendLimitIncreaseRequestActor`

    Who submitted the increase request.

    - `SpendLimitUserActor object`

      A user within the organization. `name` and `email_address` are
      null when the underlying account is unavailable or has been deleted;
      `deleted` is true only for deleted accounts.

      - `type: "user_actor"`

        Actor type. Always `user_actor`.

        default: user_actor

      - `deleted: boolean`

        True only when the underlying account has been deleted.

        default: false

      - `email_address: string or null`

        The user's email address. Null when the account is unavailable or has been deleted.

      - `name: string or null`

        The user's current display name. Null when the account is unavailable, has been deleted, or has no name set.

      - `user_id: string`

        Tagged ID of the user.

    - `SpendLimitScopedAPIKeyActor object`

      A scoped Admin API key acting on behalf of the organization.

      - `type: "scoped_api_key_actor"`

        default: scoped_api_key_actor

      - `scoped_api_key_id: string`

  - `created_at: string`

    format: date-time

  - `period: SpendLimitPeriod`

    - `"daily"`

    - `"monthly"`

    - `"weekly"`

  - `resolution: SpendLimitIncreaseRequestResolution or null`

    How the request was resolved, or `null` while it is pending.

    - `SpendLimitIncreaseRequestDecisionResolution object`

      The request was resolved in some way other than automatic approval: an
      approve or deny call to this API, an admin's action in claude.ai, or an
      action by Anthropic.

      - `type: "decision"`

        Always `decision` for this variant.

        default: decision

    - `SpendLimitIncreaseRequestAutoApprovalResolution object`

      The request was approved automatically under the organization's
      auto-approval setting. The member's per-user limit for the request's
      `period` was raised by a fixed amount for the rest of that period. While
      the raise is in place, that limit's `auto_raise` field says when it
      expires.

      - `type: "auto_approval"`

        Always `auto_approval` for this variant.

        default: auto_approval

      - `amount: string`

        The per-user limit the approval set, as a non-negative integer decimal string in the minor unit of `currency`.

      - `currency: string`

        ISO 4217 code of the currency of `amount` and `increase_amount`.

      - `increase_amount: string`

        The amount the approval added to the limit that was blocking the member, as a non-negative integer decimal string in the minor unit of `currency`.

  - `resolved_at: string or null`

    format: date-time

  - `resolved_by: SpendLimitIncreaseRequestResolvedBy or null`

    Who approved or denied the increase request.

    - `SpendLimitUserActor object`

      A user within the organization. `name` and `email_address` are
      null when the underlying account is unavailable or has been deleted;
      `deleted` is true only for deleted accounts.

    - `SpendLimitScopedAPIKeyActor object`

      A scoped Admin API key acting on behalf of the organization.

  - `spend_summary: SpendSummary or null`

    Per-member effective-limit report row (`GET /spend_limits/effective`).

    - `actor: SpendLimitUserActor or SpendLimitScopedAPIKeyActor`

      - `SpendLimitUserActor object`

        A user within the organization. `name` and `email_address` are
        null when the underlying account is unavailable or has been deleted;
        `deleted` is true only for deleted accounts.

      - `SpendLimitScopedAPIKeyActor object`

        A scoped Admin API key acting on behalf of the organization.

    - `amount: string or null`

      Effective limit amount as a non-negative integer decimal string in the minor unit of `currency` (cents for USD). `null` means no limit applies for this row's `period`. Each period resolves independently, so another period may still cap this member.

    - `auto_raise: SpendLimitAutoRaise or null`

      The `auto_raise` of the limit that `spend_limit_id` identifies: `null` unless `source` is the member's own per-user limit (type `user`) and that limit has an automatic raise.

      - `expires_at: string`

        RFC 3339 datetime at which the raise expires, which is the start of the limit's next period. The limit keeps the raised amount until Anthropic reverts it some time after expiry, so this value can be in the past.

        format: date-time

      - `reverts_to: SpendLimitAutoRaiseRevertsTo`

        What the revert does: restore the member's earlier per-user amount, or remove this limit so an inherited one applies again.

        - `SpendLimitAutoRaiseRevertsToAmount object`

          The member had a per-user limit before the raise. The revert restores
          this amount.

          - `type: "amount"`

            Always `amount` for this variant.

            default: amount

          - `amount: string`

            The per-user limit the member had before the raise, as a non-negative integer decimal string in the minor unit of the limit's `currency`.

        - `SpendLimitAutoRaiseRevertsToInherited object`

          The member had no per-user limit for this period before the raise. The
          revert removes this limit, and any inherited limit applies again.

          - `type: "inherited"`

            Always `inherited` for this variant.

            default: inherited

      - `spend_limit_increase_request_id: string`

        Tagged ID (`slir_...`) of the spend limit increase request whose automatic approval set this limit.

    - `currency: string`

      ISO 4217 code of the organization's billing currency; the unit for `amount` and `period_to_date_spend`.

    - `period: SpendLimitPeriod`

      Period this row's effective limit and spend are reported for.

    - `period_to_date_spend: string`

      The member's spend so far in the current period, as a non-negative decimal string in the minor unit of `currency` (cents for USD). Metered usage is not rounded to whole cents, so the value may carry fractional minor units up to three decimal places (e.g. `"12050.5"`). Reads as `"0"` when the spend reading is temporarily unavailable.

    - `scope: SpendLimitUserScope or SpendLimitSeatTierScope or SpendLimitRBACGroupScope or 4 more`

      - `SpendLimitUserScope object`

        Scope selecting a single member of the organization.

        - `type: "user"`

          Scope type. Always `user` for this scope.

          default: user

        - `user_id: string`

          Tagged ID of the member the spend limit applies to.

      - `SpendLimitSeatTierScope object`

        - `type: "seat_tier"`

          default: seat_tier

        - `seat_tier: string`

      - `SpendLimitRBACGroupScope object`

        - `type: "rbac_group"`

          default: rbac_group

        - `rbac_group_id: string`

      - `SpendLimitOrganizationServiceScope object`

        - `type: "organization_service"`

          default: organization_service

        - `service: string`

      - `SpendLimitOrganizationScope object`

        - `type: "organization"`

          default: organization

      - `SpendLimitWorkspaceScope object`

        Scope selecting one workspace of a Claude Console organization.

        - `type: "workspace"`

          Scope type. Always `workspace` for this scope.

          default: workspace

        - `workspace_id: string`

          Tagged ID of the workspace the spend limit applies to.

      - `SpendLimitUsageTierScope object`

        Scope of the monthly spend cap Anthropic sets for a Claude Console
        organization from its usage tier, or a higher cap Anthropic granted the
        organization. Read-only; its `created_at` and `updated_at` are the
        organization's creation time, so `amount` can change while `updated_at` stays
        the same.

        - `type: "usage_tier"`

          Scope type. Always `usage_tier` for this scope.

          default: usage_tier

    - `source: SpendLimitUserScope or SpendLimitSeatTierScope or SpendLimitRBACGroupScope or 4 more`

      - `SpendLimitUserScope object`

        Scope selecting a single member of the organization.

      - `SpendLimitSeatTierScope object`

      - `SpendLimitRBACGroupScope object`

      - `SpendLimitOrganizationServiceScope object`

      - `SpendLimitOrganizationScope object`

      - `SpendLimitWorkspaceScope object`

        Scope selecting one workspace of a Claude Console organization.

      - `SpendLimitUsageTierScope object`

        Scope of the monthly spend cap Anthropic sets for a Claude Console
        organization from its usage tier, or a higher cap Anthropic granted the
        organization. Read-only; its `created_at` and `updated_at` are the
        organization's creation time, so `amount` can change while `updated_at` stays
        the same.

    - `spend_limit_id: string`

  - `status: SpendLimitIncreaseRequestStatus`

    - `"approved"`

    - `"denied"`

    - `"pending"`
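
In `spend_summary`, `amount` is an integer string (or `null`), while `period_to_date_spend` can carry up to three decimal places. One way to compare them without floating point is to scale both to thousandths of a minor unit. The helpers `to_milli` and `remaining_milli` below are hypothetical, and the sketch assumes a JSON `null` is passed in as the literal string `null`.

```bash
# Hypothetical helper: convert "12050.5" to an integer count of
# thousandths of a minor unit (12050500).
to_milli() {
  local whole frac
  whole="${1%%.*}"
  frac=""
  case "$1" in *.*) frac="${1#*.}" ;; esac
  # Pad the fraction on the right and keep exactly three digits.
  frac=$(printf '%.3s' "${frac}000")
  # The leading 1 (subtracted again as 1000) stops "050" being read as octal.
  echo $(( whole * 1000 + 1${frac} - 1000 ))
}

# Hypothetical helper: limit minus spend for one period.
# Assumption: a null amount arrives as the string "null".
remaining_milli() {
  if [ "$1" = "null" ]; then
    echo "no limit for this period"
    return
  fi
  echo $(( $(to_milli "$1") - $(to_milli "$2") ))
}

remaining_milli 50000 12050.5  # prints 37949500
```

For USD, 37949500 thousandths of a cent is 37949.5 cents, or $379.495. Since a spend of `"0"` can also mean the reading is unavailable, a result equal to the full limit is best treated with caution.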
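
The `actor` and `resolved_by` fields can hold either actor variant, and a user's `name` and `email_address` may be null. A minimal sketch of choosing a display label follows. The helper `actor_label`, its argument order, the fallback order, and the sample values are assumptions for illustration, as is passing JSON `null` as the string `null`.

```bash
# Hypothetical helper: choose a display label for an actor.
# Arguments: type, ID (user_id or scoped_api_key_id), name, email_address.
actor_label() {
  local type="$1" id="$2" name="${3:-null}" email="${4:-null}"
  if [ "$type" = "scoped_api_key_actor" ]; then
    # API key actors carry only an ID.
    echo "API key $id"
  elif [ "$name" != "null" ]; then
    echo "$name"
  elif [ "$email" != "null" ]; then
    # The name can be null on a live account that has none set.
    echo "$email"
  else
    # Both are null when the account is unavailable or deleted.
    echo "$id"
  fi
}

# Hypothetical sample values.
actor_label user_actor user_example null someone@example.com  # prints "someone@example.com"
```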

## Errors

Any method can also return the general [HTTP errors](https://platform.claude.com/docs/en/api/errors?sdk=http).

Each code below is the value of `error.details.error_code` in the response body.

- `sandbox_egress_restricted` (HTTP status 403)

  The request came from a Claude sandbox with restricted network access, which is not allowed to make this request. Send it from outside the sandbox, or from a sandbox with unrestricted network access.
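
A sketch of detecting this error from a response body. The helper `error_code` is hypothetical, and the sample body is trimmed to the documented `error.details.error_code` path. It assumes the `error_code` key appears only once in the body; a JSON parser is the sturdier choice where one is available.

```bash
# Hypothetical helper: read a JSON body on stdin and print its error_code.
# Assumption: "error_code" appears once, with its value on the same line.
error_code() {
  sed -n 's/.*"error_code"[[:space:]]*:[[:space:]]*"\([^"]*\)".*/\1/p'
}

# Illustrative body containing only the documented path.
body='{"error": {"details": {"error_code": "sandbox_egress_restricted"}}}'

if [ "$(printf '%s\n' "$body" | error_code)" = "sandbox_egress_restricted" ]; then
  echo "Resend from outside the restricted sandbox."
fi
```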

## Example

```bash
curl "https://api.anthropic.com/v1/organizations/spend_limit_increase_requests/$SPEND_LIMIT_INCREASE_REQUEST_ID/deny" \
    -H 'Content-Type: application/json' \
    -H 'anthropic-version: 2026-10-21' \
    -H "Authorization: Bearer $ANTHROPIC_API_KEY" \
    -d '{}'
```
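
The same call can be wrapped to deny several requests without emailing the requesters. This is a minimal sketch: `deny_quietly` is a hypothetical name, it reuses the URL and headers from the request above, and it assumes `ANTHROPIC_API_KEY` is set and that `true` suppresses the email.

```bash
# Hypothetical helper: deny each request ID given as an argument and
# print one "<id> <HTTP status>" line per request.
deny_quietly() {
  local base="https://api.anthropic.com/v1/organizations/spend_limit_increase_requests"
  local id code
  for id in "$@"; do
    # -s hides progress, -o discards the body, -w prints the status code.
    # Assumption: `true` is the value that suppresses the email.
    code=$(curl -s -o /dev/null -w '%{http_code}' "$base/$id/deny" \
      -H 'Content-Type: application/json' \
      -H 'anthropic-version: 2026-10-21' \
      -H "Authorization: Bearer $ANTHROPIC_API_KEY" \
      -d '{"suppress_notification": true}')
    printf '%s %s\n' "$id" "$code"
  done
}
```

Call it as `deny_quietly "$SPEND_LIMIT_INCREASE_REQUEST_ID"`, adding more IDs as needed. Printing one status per ID keeps a 400 on an already-`approved` request from hiding the results of the others.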

### Response (200)

```json
{
  "id": "id",
  "actor": {
    "deleted": true,
    "email_address": "email_address",
    "name": "name",
    "type": "user_actor",
    "user_id": "user_01WxYzAbCdEfGhJkMnPqRsTu"
  },
  "created_at": "2019-12-27T18:11:19.117Z",
  "period": "daily",
  "resolution": {
    "type": "decision"
  },
  "resolved_at": "2019-12-27T18:11:19.117Z",
  "resolved_by": {
    "deleted": true,
    "email_address": "email_address",
    "name": "name",
    "type": "user_actor",
    "user_id": "user_01WxYzAbCdEfGhJkMnPqRsTu"
  },
  "spend_summary": {
    "actor": {
      "deleted": true,
      "email_address": "email_address",
      "name": "name",
      "type": "user_actor",
      "user_id": "user_01WxYzAbCdEfGhJkMnPqRsTu"
    },
    "amount": "50000",
    "auto_raise": {
      "expires_at": "2019-12-27T18:11:19.117Z",
      "reverts_to": {
        "amount": "50000",
        "type": "amount"
      },
      "spend_limit_increase_request_id": "spend_limit_increase_request_id"
    },
    "currency": "USD",
    "period": "daily",
    "period_to_date_spend": "12050.5",
    "scope": {
      "type": "user",
      "user_id": "user_01WxYzAbCdEfGhJkMnPqRsTu"
    },
    "source": {
      "type": "user",
      "user_id": "user_01WxYzAbCdEfGhJkMnPqRsTu"
    },
    "spend_limit_id": "spend_limit_id"
  },
  "status": "approved",
  "type": "spend_limit_increase_request"
}
```
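
A script may want to confirm the final state from the response body as well as from the HTTP status. A minimal sketch, where `is_denied` is a hypothetical helper that relies on `status` being the only key with that name in the schema documented on this page:

```bash
# Hypothetical helper: succeed (exit 0) when the JSON on stdin has
# "status": "denied". Assumption: no nested object has a "status" key.
is_denied() {
  grep -Eq '"status"[[:space:]]*:[[:space:]]*"denied"'
}

# Illustrative response trimmed to two documented fields.
response='{"status": "denied", "type": "spend_limit_increase_request"}'

if printf '%s\n' "$response" | is_denied; then
  echo "Request denied."
fi
```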