---
title: Disable API Key
url: https://platform.claude.com/docs/en/api/organization/api_keys/disable
---

# Disable API Key

**POST** `/v1/organizations/api_keys/{api_key_id}/disable`

Disable an API key until it is enabled again.

The key's `status` becomes `inactive`, and the API refuses requests that use it.

## Path parameters

- `api_key_id: string`

  ID of the API key.

## Headers

- `"anthropic-version": optional string`

  The version of the Claude API you want to use.

  Read more in the [versioning and version history documentation](https://platform.claude.com/docs/en/api/versioning?sdk=http).

## Returns

- `APIKey object`

  - `type: "api_key"`

    Object type.

    For API keys, this is always `"api_key"`.

    default: api_key

  - `id: string`

    ID of the API key.

  - `created_at: string`

    RFC 3339 datetime string indicating when the API key was created.

    format: date-time

  - `created_by: APIKeyCreatedBy or null`

    The ID and type of the actor that created the API key, or `null` when the
    creator is not recorded (legacy, workload-identity-federated, or
    system-created keys).

    - `type: "service_account" or "user"`

      Type of the actor that created the object.

      - `"service_account"`

      - `"user"`

    - `id: string`

      ID of the actor that created the object.

  - `expires_at: string or null`

    RFC 3339 datetime string indicating when the API key expires, or `null` if it never expires.

    format: date-time

  - `key_type: APIKeyType`

    Type of the API key.

    - `"user"` or `"service_account"`: acts as the user or service account in `principal`.
    - `"legacy_workspace"`: has a Workspace and no `principal`.
    - `"legacy_admin"`: an Admin API key, which has no Workspace and no `principal`.

    No type will ever need more data, because `principal` and `scope` hold it.

    - `"legacy_admin"`

    - `"legacy_workspace"`

    - `"service_account"`

    - `"user"`

  - `name: string`

    Name of the API key.

  - `partial_key_hint: string or null`

    Partially redacted hint for the API key.

  - `principal: APIKeyUserActor or APIKeyServiceAccountActor or null`

    The principal the API key acts as (a User or a Service Account), or `null` if the API key is not bound to a principal.

    - `APIKeyUserActor object`

      - `type: "user_actor"`

        Principal type. Always `"user_actor"` for a User.

        default: user_actor

      - `user_id: string`

        ID of the User the API key acts as.

    - `APIKeyServiceAccountActor object`

      - `type: "service_account_actor"`

        Principal type. Always `"service_account_actor"` for a Service Account.

        default: service_account_actor

      - `service_account_id: string`

        ID of the Service Account the API key acts as.

  - `scope: APIKeyOrganizationScope or APIKeyWorkspaceScope`

    Where the API key belongs. A key in a Workspace has `{"type": "workspace", "workspace_id": "wrkspc_..."}`, with the Workspace's real ID even when it is the organization's default Workspace. An Admin API key, or a principal-bound API key that has no Workspace, has `{"type": "organization"}`.

    - `APIKeyOrganizationScope object`

      - `type: "organization"`

        Scope type. Always `"organization"`: the API key has no Workspace. Only a principal-bound API key or an Admin API key can have this scope.

        default: organization

    - `APIKeyWorkspaceScope object`

      - `type: "workspace"`

        Scope type. Always `"workspace"`: the API key belongs to one Workspace.

        default: workspace

      - `workspace_id: string`

        ID of the Workspace the API key belongs to, including when it is the organization's default Workspace.

  - `status: "active" or "archived" or "expired" or "inactive"`

    Status of the API key.

    - `"active"`

    - `"archived"`

    - `"expired"`

    - `"inactive"`
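
The `key_type` descriptions imply a mapping from `principal` and `scope` to the key's type. The following is a minimal sketch of that mapping, inferred from the field descriptions rather than taken from the API itself. The function name `expected_key_type` and the use of the literal string `null` for a missing `principal` are assumptions made for illustration.

```bash
# Hypothetical helper: infer key_type from principal.type and scope.type.
# Assumption: the caller passes the string "null" when principal is null.
expected_key_type() {
  principal_type="$1"
  scope_type="$2"
  case "$principal_type:$scope_type" in
    # A principal-bound key can have either scope.
    user_actor:*) echo "user" ;;
    service_account_actor:*) echo "service_account" ;;
    # Without a principal, the scope separates the two legacy types.
    null:workspace) echo "legacy_workspace" ;;
    null:organization) echo "legacy_admin" ;;
    *) echo "unrecognized combination: $principal_type, $scope_type" >&2; return 1 ;;
  esac
}

expected_key_type null organization  # prints legacy_admin
```

In practice, read `key_type` directly from the response; the sketch only shows how the three fields relate.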

## Errors

In addition to the errors listed here, any method can return the general [HTTP errors](https://platform.claude.com/docs/en/api/errors?sdk=http).

Each code below is the value of `error.details.error_code` in the response body.

- `api_key_requester_unconfirmed` (HTTP status 403)

  The API could not confirm that this request came from your organization, so it refused a change to an API key.

  - If you were updating an API key, the key did not change.
  - If you were archiving a service account, it is archived, but some of its API keys are not.
  - If you were removing a user, they are still a member, but they may be signed out and some of their API keys may be turned off.

  It is safe to send the same request again. If the error continues, contact Anthropic support and give them the `request_id` from this response.

- `sandbox_egress_restricted` (HTTP status 403)

  The request came from a Claude sandbox with restricted network access, which is not allowed to make this request. Send it from outside the sandbox, or from a sandbox with unrestricted network access.
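
Both codes arrive with HTTP status 403, so a script has to read `error.details.error_code` to tell them apart. This is a minimal sketch of that branching. The functions `error_code` and `next_step`, the action labels they print, and the trimmed sample body are hypothetical, and the `sed` pattern assumes `error_code` appears once with its value on the same line.

```bash
# Hypothetical helper: print the error_code value from a JSON body on stdin.
# Assumption: "error_code" appears once, with its value on the same line.
error_code() {
  sed -n 's/.*"error_code"[[:space:]]*:[[:space:]]*"\([^"]*\)".*/\1/p'
}

# Hypothetical helper: map the error body on stdin to an action label.
next_step() {
  case "$(error_code)" in
    # Documented as safe to send again.
    api_key_requester_unconfirmed) echo "retry" ;;
    # Needs a different origin: outside the sandbox or unrestricted network access.
    sandbox_egress_restricted) echo "change-environment" ;;
    # Anything else falls back to the general HTTP errors.
    *) echo "see-http-errors" ;;
  esac
}

# Trimmed sample body, for illustration only.
printf '%s\n' '{"error": {"details": {"error_code": "sandbox_egress_restricted"}}}' | next_step  # prints change-environment
```

A real JSON parser is more robust than `sed`; the pattern is used here only to keep the example free of dependencies.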

## Example

```bash
curl "https://api.anthropic.com/v1/organizations/api_keys/$API_KEY_ID/disable" \
    -X POST \
    -H 'Content-Length: 0' \
    -H 'anthropic-version: 2026-10-21' \
    -H "Authorization: Bearer $ANTHROPIC_API_KEY"
```
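
In a script, the same request could be wrapped so that it checks the HTTP status and resends on `api_key_requester_unconfirmed`, which is documented as safe to retry. This is a sketch under stated assumptions: the function name `disable_api_key`, the limit of three attempts, and the two-second pause are illustrative choices, not API requirements.

```bash
# Hypothetical wrapper: print the response body and return 0 on HTTP 200,
# otherwise print the last body to stderr and return 1.
disable_api_key() {
  key_id="$1"
  # Assumption: three attempts with a two-second pause between them.
  for attempt in 1 2 3; do
    # -w appends the HTTP status code as the final line of output.
    response=$(curl -sS -w '\n%{http_code}' \
        "https://api.anthropic.com/v1/organizations/api_keys/$key_id/disable" \
        -X POST \
        -H 'Content-Length: 0' \
        -H 'anthropic-version: 2026-10-21' \
        -H "Authorization: Bearer $ANTHROPIC_API_KEY") || return 1
    code=$(printf '%s\n' "$response" | tail -n 1)
    body=$(printf '%s\n' "$response" | sed '$d')
    case "$code:$body" in
      200:*)
        printf '%s\n' "$body"
        return 0
        ;;
      403:*api_key_requester_unconfirmed*)
        # Wait before the next attempt, but not after the last one.
        if [ "$attempt" -lt 3 ]; then sleep 2; fi
        ;;
      *)
        # Any other response is not retried.
        break
        ;;
    esac
  done
  printf '%s\n' "$body" >&2
  return 1
}
```

Call it as `disable_api_key "$API_KEY_ID"`. If it still fails with `api_key_requester_unconfirmed`, the body printed to stderr is where to look for the `request_id` to give to support.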

### Response (200)

```json
{
  "id": "apikey_01BcDeFgHjKmNpQrStUvWxYz",
  "created_at": "2024-10-30T23:58:27.427722Z",
  "created_by": {
    "id": "user_01WxYzAbCdEfGhJkMnPqRsTu",
    "type": "user"
  },
  "expires_at": "2024-10-30T23:58:27.427722Z",
  "key_type": "user",
  "name": "Developer Key",
  "partial_key_hint": "sk-ant-api03-R2D...igAA",
  "principal": {
    "type": "user_actor",
    "user_id": "user_01WxYzAbCdEfGhJkMnPqRsTu"
  },
  "scope": {
    "type": "workspace",
    "workspace_id": "wrkspc_01AbCdEfGhJkLmNpQrStUvWx"
  },
  "status": "active",
  "type": "api_key"
}
```
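
Because disabling a key sets its `status` to `inactive`, a script can confirm the change from the returned object. This is a minimal sketch: the function name `is_disabled` and the trimmed sample body are hypothetical, and the text match assumes no other field contains the same `"status": "inactive"` text.

```bash
# Hypothetical helper: succeed when the JSON body on stdin has status "inactive".
# Assumption: no other field contains the same text.
is_disabled() {
  grep -Eq '"status"[[:space:]]*:[[:space:]]*"inactive"'
}

# Trimmed sample body, for illustration only.
if printf '%s\n' '{"status": "inactive", "type": "api_key"}' | is_disabled; then
  echo "key disabled"  # this branch runs for the sample body
fi
```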