---
title: Download Plugin Version Archive
url: https://platform.claude.com/docs/en/api/organization/plugins/versions/download
---

# Download Plugin Version Archive

**GET** `/v1/organizations/plugins/{plugin_id}/versions/{version}/content`

Download one version's `.zip` archive, exactly as stored. Downloads of Plugins from
members' personal plugin marketplaces can be recorded on the Compliance API activity
feed.

The response body is the archive (`Content-Type: application/zip`), sent as an
attachment whose filename is derived from the Plugin's name. That filename is not
unique, so name saved files after the `plugin_id` and `version` values in the request
path instead.
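
A minimal sketch of saving an archive under a name built from the two path IDs. The helper names (`archive_filename`, `download_archive`) and the `<plugin_id>-<version>.zip` naming scheme are assumptions for illustration; the URL and headers are the ones used on this page.

```bash
# Hypothetical helper: build a local filename from the two path IDs.
# The "<plugin_id>-<version>.zip" scheme is an assumption, not an API convention.
archive_filename() {
  printf '%s-%s.zip\n' "$1" "$2"
}

# Hypothetical helper: download one version into the current directory.
# --fail makes curl exit non-zero on an HTTP error instead of saving the error body.
download_archive() {
  plugin_id=$1
  version=$2
  curl --fail --silent --show-error \
    --output "$(archive_filename "$plugin_id" "$version")" \
    -H 'anthropic-version: 2026-10-21' \
    -H "Authorization: Bearer $ANTHROPIC_API_KEY" \
    "https://api.anthropic.com/v1/organizations/plugins/$plugin_id/versions/$version/content"
}
```

Call it as `download_archive "$PLUGIN_ID" "$VERSION"`. An explicit `--output` is used rather than curl's `--remote-header-name` (`-J`), which would take the non-unique name from the response.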

**Accepted credentials:** an Admin API key with the `read:plugins` or `read:org_audit` scope, or a Compliance Access Key with the `read:compliance_org_data` scope. The `read:compliance_org_data` scope is accepted only while the Compliance API is enabled.

A key with any of these read scopes (`read:plugins`, `read:org_audit`, or
`read:compliance_org_data`) can download the files of Plugins in members' personal
marketplaces, including files that claude.ai's admin settings do not show. A
`read:org_audit` or `read:compliance_org_data` key created for all of your parent
organization's linked organizations can do the same in any organization under that
parent that has access to this API, by passing `organization_id`.

The Compliance API activity feed can record such a download as a
`claude_plugin_archive_accessed` event, which identifies the key, the Plugin, the
version, and the member. It does so only while activity events are captured for the
Plugin's organization, and even then a record is not guaranteed. The files are served
whether or not the download is recorded. Downloads of organization-owned Plugins are
not recorded.

**Rate limit:** 300 requests per minute for the organization the key was created in (the parent organization, if the key has no organization of its own), shared by all Plugins API `GET` and validation requests.
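
Because the limit is shared, a bulk download job may want to spend only part of it. The sketch below turns a per-minute budget into a pause between requests. The helper names (`pause_seconds`, `paced`), the example IDs, and the 240-request budget are assumptions, and it assumes a `sleep` that accepts fractional seconds (as GNU and BSD versions do).

```bash
# Hypothetical helper: seconds each worker waits between requests so that all
# workers together stay within the budget. Usage: pause_seconds BUDGET WORKERS
pause_seconds() {
  ms=$(( (60000 * $2 + $1 - 1) / $1 ))   # round up to a whole millisecond
  printf '%d.%03d\n' $(( ms / 1000 )) $(( ms % 1000 ))
}

# Hypothetical helper: read "plugin_id version" pairs from stdin, run the given
# command on each pair, and pause after every call.
paced() {
  interval=$1
  shift
  while read -r plugin_id version; do
    "$@" "$plugin_id" "$version" </dev/null
    sleep "$interval"
  done
}

# Assumed budget: 240 of the 300 requests per minute, one worker.
# echo stands in for a real download command; the IDs are placeholders.
printf '%s\n' 'plugin_a pluginver_1' 'plugin_b pluginver_2' |
  paced "$(pause_seconds 240 1)" echo
```

At the full limit with one worker the pause is 60 / 300 = 0.2 seconds; a 240-request budget lengthens it to 0.25 seconds and leaves 60 requests per minute for other callers.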

The `anthropic-beta: ce-plugins-2026-09-01` header is accepted but not required. A request without it must send `anthropic-version`. The Plugins API is available to Claude Enterprise organizations only. It is not available to Claude Platform (Claude Console) organizations, or to organizations with HIPAA readiness enabled.

## Path parameters

- `plugin_id: string`

  ID of the Plugin (prefixed `plugin_`).

- `version: string`

  ID of the Plugin Version (prefixed `pluginver_`). `latest` is not accepted here.
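
A small sketch that checks the two documented prefixes before building the request URL, so a value such as `latest` fails locally instead of spending a request. The `content_url` helper is hypothetical, and it checks only the prefixes, since this page does not specify the rest of the ID format.

```bash
# Hypothetical helper: print the download URL, or fail if a prefix is wrong.
content_url() {
  case $1 in
    plugin_?*) ;;
    *) echo "plugin_id must start with plugin_: $1" >&2; return 1 ;;
  esac
  case $2 in
    pluginver_?*) ;;
    *) echo "version must start with pluginver_: $2" >&2; return 1 ;;
  esac
  printf 'https://api.anthropic.com/v1/organizations/plugins/%s/versions/%s/content\n' "$1" "$2"
}
```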

## Query parameters

- `organization_id: optional string`

  The organization to read from, given as its UUID or its `org_`-prefixed ID. A value that is neither returns a 400.

  A `read:org_audit` or `read:compliance_org_data` key created for all of a parent organization's linked organizations can pass a child organization of that parent to read it instead of the organization the key was created in. An organization that is not a child of the key's parent, or where the Plugins API is not available, returns a 404.

  Any other key may pass only its own organization's ID; another organization returns a 404. A key with no organization of its own must always pass `organization_id`.
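
A sketch of reading from a child organization, assuming `$ANTHROPIC_API_KEY` holds a key created for all linked organizations. The helper names (`is_org_id`, `download_from_org`), the local format check, and the output filename are assumptions; the server remains the authority on which values are valid.

```bash
# Hypothetical check: accept an org_-prefixed ID or a hyphenated UUID.
is_org_id() {
  printf '%s\n' "$1" |
    grep -Eq '^(org_.+|[0-9a-fA-F]{8}(-[0-9a-fA-F]{4}){3}-[0-9a-fA-F]{12})$'
}

# Hypothetical helper. Usage: download_from_org ORG_ID PLUGIN_ID VERSION
download_from_org() {
  if ! is_org_id "$1"; then
    echo "organization_id is neither a UUID nor an org_ ID: $1" >&2
    return 1
  fi
  # --get sends the --data-urlencode value as a query string on a GET request.
  curl --fail --silent --show-error --get \
    --data-urlencode "organization_id=$1" \
    --output "$1-$2-$3.zip" \
    -H 'anthropic-version: 2026-10-21' \
    -H "Authorization: Bearer $ANTHROPIC_API_KEY" \
    "https://api.anthropic.com/v1/organizations/plugins/$2/versions/$3/content"
}
```

The local check only catches the malformed-value case (400). Whether the organization is a child of the key's parent and has the Plugins API available (404 otherwise) can only be determined by the server.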

## Headers

- `"anthropic-version": optional string`

  The version of the Claude API you want to use. Required when the request does not send the `anthropic-beta: ce-plugins-2026-09-01` header.

  Read more about [versioning and the version history](https://platform.claude.com/docs/en/api/versioning?sdk=http).

## Errors

Any method can also return the general [HTTP errors](https://platform.claude.com/docs/en/api/errors?sdk=http).

Each code below is the value of `error.details.error_code` in the response body.

- `cmek_key_disabled` (HTTP status 400)

  The workspace's customer-managed encryption key is disabled or revoked. Re-enable the key, then retry.

- `cmek_key_network_blocked` (HTTP status 400)

  The key management service's network access controls blocked the request to the workspace's customer-managed encryption key. The key itself may be healthy.

- `sandbox_egress_restricted` (HTTP status 403)

  The request came from a Claude sandbox with restricted network access, which is not allowed to call this endpoint. Send it from outside the sandbox, or from a sandbox with unrestricted network access.
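
One way to act on these codes is to write the response to a temporary file and keep it as the archive only on success. This sketch assumes a successful download returns HTTP 200. The helper names (`explain_error`, `fetch_archive`) and the message wording are assumptions, and the `sed` match is a simple stand-in for a real JSON parser.

```bash
# Hypothetical helper: read an error body on stdin and print a suggested action.
explain_error() {
  # Simple text match for "error_code": "..."; not a full JSON parse.
  code=$(sed -n 's/.*"error_code"[[:space:]]*:[[:space:]]*"\([^"]*\)".*/\1/p' | head -n 1)
  case $code in
    cmek_key_disabled) echo "Re-enable the encryption key, then retry." ;;
    cmek_key_network_blocked) echo "Check the key service's network access controls." ;;
    sandbox_egress_restricted) echo "Retry from outside the restricted sandbox." ;;
    *) echo "No endpoint-specific code; see the general HTTP errors." ;;
  esac
}

# Hypothetical helper. Usage: fetch_archive URL DEST
fetch_archive() {
  body=$(mktemp) || return 1
  http_status=$(curl --silent --show-error --output "$body" --write-out '%{http_code}' \
    -H 'anthropic-version: 2026-10-21' \
    -H "Authorization: Bearer $ANTHROPIC_API_KEY" \
    "$1") || { rm -f "$body"; return 1; }
  # Assumption: 200 means the body is the .zip archive.
  if [ "$http_status" = 200 ]; then
    mv "$body" "$2"
  else
    explain_error <"$body" >&2
    rm -f "$body"
    return 1
  fi
}
```

The temporary file keeps a JSON error body from being saved under a `.zip` name. Where `jq` is available, `jq -r '.error.details.error_code'` extracts the code more robustly than `sed`.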

## Example

```bash
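# The response is a binary .zip, so write it to a file named after the two IDs.
curl "https://api.anthropic.com/v1/organizations/plugins/$PLUGIN_ID/versions/$VERSION/content" \
    -H 'anthropic-version: 2026-10-21' \
    -H "Authorization: Bearer $ANTHROPIC_API_KEY" \
    --output "$PLUGIN_ID-$VERSION.zip"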
```