---
title: Effective
url: https://platform.claude.com/docs/en/api/organization/spend_limits/effective
---

# Effective

## List Effective Spend Limits

**GET** `/v1/organizations/spend_limits/effective`

List each member's effective spend limit and period-to-date spend.

Returns one row for each (member, period) pair that resolves to a spend limit,
along with the `source` scope that limit comes from.
Paginates by member, so a member's periods never split across pages.
Supported for Claude Enterprise organizations only, not for Claude Console
organizations.
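
Collecting every row means following the cursor from page to page. The loop below is a minimal sketch, assuming that a `null` `next_page` marks the last page and that cursors contain no double quotes. The function name `list_effective_spend_limits` is hypothetical, and `sed` stands in for a real JSON parser to keep the example dependency-free.

```bash
# Hypothetical helper: print the JSON body of every page, one after another.
list_effective_spend_limits() {
  local url='https://api.anthropic.com/v1/organizations/spend_limits/effective'
  local cursor='' body

  while true; do
    # Send `page` only once a previous response has supplied a cursor.
    if [ -n "$cursor" ]; then
      set -- --data-urlencode "page=$cursor"
    else
      set --
    fi

    # -G puts the data in the query string; -f turns HTTP errors into a failure.
    body=$(curl -fsS -G "$url" \
      -H 'anthropic-version: 2026-10-21' \
      -H "Authorization: Bearer $ANTHROPIC_API_KEY" \
      "$@") || return 1
    printf '%s\n' "$body"

    # Assumption: a null `next_page` (no match here) means there are no more pages.
    cursor=$(printf '%s\n' "$body" |
      sed -n 's/.*"next_page": *"\([^"]*\)".*/\1/p')
    [ -n "$cursor" ] || break
  done
}
```

Because a member's periods never split across pages, each printed body can be processed on its own without merging rows from neighboring pages.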

### Query parameters

- `limit: optional number`

  Maximum number of members per page. A member's period rows never split across pages, so a page may contain more than `limit` rows. Defaults to `20`.

  default: 20, minimum: 1, maximum: 1000

- `page: optional string`

  Opaque cursor from a previous response's `next_page` field.

- `"period[]": optional array of SpendLimitPeriod`

  Restrict the report to these limit periods. Omit to return a row for every period in which a member resolves to a spend limit.

  maxItems: 3

  - `"daily"`

  - `"monthly"`

  - `"weekly"`

- `"user_ids[]": optional array of string`

  Restrict the report to these members, by tagged user ID (`user_...`). At most 100 entries.

  maxItems: 100
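
The array parameters can be combined in one request. This sketch asks for monthly limits for a chosen set of members, assuming each array value is sent by repeating its key (`user_ids[]=...&user_ids[]=...`), as the bracketed names suggest. The function name `list_monthly_limits_for` is hypothetical.

```bash
# Hypothetical helper: fetch monthly limits for the user IDs given as arguments.
list_monthly_limits_for() {
  local id
  local count=$#

  # `user_ids[]` accepts at most 100 entries.
  if [ "$count" -lt 1 ] || [ "$count" -gt 100 ]; then
    echo 'expected between 1 and 100 user IDs' >&2
    return 1
  fi

  # Assumption: array values are sent as repeated keys.
  # Append one curl option per ID, then drop the original arguments.
  for id in "$@"; do
    set -- "$@" --data-urlencode "user_ids[]=$id"
  done
  shift "$count"

  curl -fsS -G 'https://api.anthropic.com/v1/organizations/spend_limits/effective' \
    -H 'anthropic-version: 2026-10-21' \
    -H "Authorization: Bearer $ANTHROPIC_API_KEY" \
    --data-urlencode 'limit=100' \
    --data-urlencode 'period[]=monthly' \
    "$@"
}

# Usage: list_monthly_limits_for user_01WxYzAbCdEfGhJkMnPqRsTu
```

Since `limit` counts members, setting it to `100` should let the largest allowed `user_ids[]` list fit on a single page.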

### Headers

- `"anthropic-version": optional string`

  The version of the Claude API you want to use.

  Read more about [versioning and our version history](https://platform.claude.com/docs/en/api/versioning?sdk=http).

### Returns

- `data: array of SpendSummary`

  - `actor: SpendLimitUserActor or SpendLimitScopedAPIKeyActor`

    - `SpendLimitUserActor object`

      A user within the organization. `name` and `email_address` are
      null when the underlying account is unavailable or has been deleted;
      `deleted` is true only for deleted accounts.

      - `type: "user_actor"`

        Actor type. Always `user_actor`.

        default: user_actor

      - `deleted: boolean`

        True only when the underlying account has been deleted.

        default: false

      - `email_address: string or null`

        The user's email address. Null when the account is unavailable or has been deleted.

      - `name: string or null`

        The user's current display name. Null when the account is unavailable, has been deleted, or has no name set.

      - `user_id: string`

        Tagged ID of the user.

    - `SpendLimitScopedAPIKeyActor object`

      A scoped Admin API key acting on behalf of the organization.

      - `type: "scoped_api_key_actor"`

        default: scoped_api_key_actor

      - `scoped_api_key_id: string`

  - `amount: string or null`

    Effective limit amount as a non-negative integer decimal string in the minor unit of `currency` (cents for USD). `null` means no limit applies for this row's `period`. Each period resolves independently, so another period may still cap this member.

  - `auto_raise: SpendLimitAutoRaise or null`

    The `auto_raise` of the limit that `spend_limit_id` identifies: `null` unless `source` is the member's own per-user limit (type `user`) and that limit has an automatic raise.

    - `expires_at: string`

      RFC 3339 datetime at which the raise expires: the start of the limit's next period. The limit keeps the raised amount until Anthropic reverts it, which happens some time after expiry, so this timestamp can be in the past.

      format: date-time

    - `reverts_to: SpendLimitAutoRaiseRevertsTo`

      What the revert does: restore the member's earlier per-user amount, or remove this limit so an inherited one applies again.

      - `SpendLimitAutoRaiseRevertsToAmount object`

        The member had a per-user limit before the raise. The revert restores
        this amount.

        - `type: "amount"`

          Always `amount` for this variant.

          default: amount

        - `amount: string`

          The per-user limit the member had before the raise, as a non-negative integer decimal string in the minor unit of the limit's `currency`.

      - `SpendLimitAutoRaiseRevertsToInherited object`

        The member had no per-user limit for this period before the raise. The
        revert removes this limit, and any inherited limit applies again.

        - `type: "inherited"`

          Always `inherited` for this variant.

          default: inherited

    - `spend_limit_increase_request_id: string`

      Tagged ID (`slir_...`) of the spend-limit increase request whose automatic approval set this limit.

  - `currency: string`

    ISO 4217 code of the organization's billing currency. `amount` and `period_to_date_spend` are expressed in this currency's minor unit.

  - `period: SpendLimitPeriod`

    The period that this row's effective limit and spend cover.

    - `"daily"`

    - `"monthly"`

    - `"weekly"`

  - `period_to_date_spend: string`

    The member's spend so far in the current period, as a non-negative decimal string in the minor unit of `currency` (cents for USD). Metered usage is not rounded to whole cents, so the value may carry up to three decimal places (e.g. `"12050.5"`). Reads as `"0"` when the spend reading is temporarily unavailable.

  - `scope: SpendLimitUserScope or SpendLimitSeatTierScope or SpendLimitRBACGroupScope or 4 more`

    - `SpendLimitUserScope object`

      Scope selecting a single member of the organization.

      - `type: "user"`

        Scope type. Always `user` for this scope.

        default: user

      - `user_id: string`

        Tagged ID of the member the spend limit applies to.

    - `SpendLimitSeatTierScope object`

      - `type: "seat_tier"`

        default: seat_tier

      - `seat_tier: string`

    - `SpendLimitRBACGroupScope object`

      - `type: "rbac_group"`

        default: rbac_group

      - `rbac_group_id: string`

    - `SpendLimitOrganizationServiceScope object`

      - `type: "organization_service"`

        default: organization_service

      - `service: string`

    - `SpendLimitOrganizationScope object`

      - `type: "organization"`

        default: organization

    - `SpendLimitWorkspaceScope object`

      Scope selecting one workspace of a Claude Console organization.

      - `type: "workspace"`

        Scope type. Always `workspace` for this scope.

        default: workspace

      - `workspace_id: string`

        Tagged ID of the workspace the spend limit applies to.

    - `SpendLimitUsageTierScope object`

      Scope of the monthly spend cap Anthropic sets for a Claude Console
      organization from its usage tier, or a higher cap Anthropic granted the
      organization. Read-only; its `created_at` and `updated_at` are the
      organization's creation time, so `amount` can change while `updated_at` stays
      the same.

      - `type: "usage_tier"`

        Scope type. Always `usage_tier` for this scope.

        default: usage_tier

  - `source: SpendLimitUserScope or SpendLimitSeatTierScope or SpendLimitRBACGroupScope or 4 more`

    - `SpendLimitUserScope object`

      Scope selecting a single member of the organization.

    - `SpendLimitSeatTierScope object`

    - `SpendLimitRBACGroupScope object`

    - `SpendLimitOrganizationServiceScope object`

    - `SpendLimitOrganizationScope object`

    - `SpendLimitWorkspaceScope object`

      Scope selecting one workspace of a Claude Console organization.

    - `SpendLimitUsageTierScope object`

      Scope of the monthly spend cap Anthropic sets for a Claude Console
      organization from its usage tier, or a higher cap Anthropic granted the
      organization. Read-only; its `created_at` and `updated_at` are the
      organization's creation time, so `amount` can change while `updated_at` stays
      the same.

  - `spend_limit_id: string`

- `next_page: string or null`

  Opaque cursor to pass as the `page` query parameter of the next request.
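
A row's remaining headroom is `amount` minus `period_to_date_spend`, both in the minor unit of `currency`. The sketch below shows that arithmetic, including the `null` case and fractional spend. The function name `remaining_spend` is hypothetical.

```bash
# Hypothetical helper: print the remaining spend in minor units.
# $1 = amount (integer string, or the word null), $2 = period_to_date_spend
remaining_spend() {
  local amount="$1" spend="$2"

  # A null amount means no limit applies for this period.
  if [ "$amount" = 'null' ]; then
    echo 'no limit'
    return 0
  fi

  # awk handles the fractional part; LC_ALL=C keeps the decimal point a dot.
  LC_ALL=C awk -v amount="$amount" -v spend="$spend" 'BEGIN {
    left = amount - spend
    printf "%.3f\n", left    # spend carries at most three decimal places
  }'
}

remaining_spend 50000 12050.5   # prints 37949.500
remaining_spend null 12050.5    # prints no limit
```

Treat a spend of `"0"` with caution: it can also mean the reading is temporarily unavailable, in which case the computed headroom may be overstated.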

### Errors

Any method can also return the general [HTTP errors](https://platform.claude.com/docs/en/api/errors?sdk=http).

Each code below is the value of `error.details.error_code` in the response body.

- `organization_type_not_supported` (HTTP status 400)

  The endpoint does not support the organization's type. Each endpoint's description says which organization types it supports.
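
A caller can separate this error from other failures by reading the error code out of the body. This is a minimal sketch that uses `jq` to read `error.details.error_code`. The function name `fetch_effective_spend_limits` and its exit statuses (`2` for an unsupported organization type, `1` otherwise) are hypothetical choices.

```bash
# Hypothetical helper: print the body on success, or report the error.
fetch_effective_spend_limits() {
  local response http_status body code

  # -w appends the HTTP status on its own line after the body.
  response=$(curl -sS -w '\n%{http_code}' \
    'https://api.anthropic.com/v1/organizations/spend_limits/effective' \
    -H 'anthropic-version: 2026-10-21' \
    -H "Authorization: Bearer $ANTHROPIC_API_KEY") || return 1
  http_status=$(printf '%s\n' "$response" | tail -n 1)
  body=$(printf '%s\n' "$response" | sed '$d')

  if [ "$http_status" = '200' ]; then
    printf '%s\n' "$body"
    return 0
  fi

  # The error code is the value of error.details.error_code.
  code=$(printf '%s\n' "$body" |
    jq -r '.error.details.error_code // empty')

  if [ "$code" = 'organization_type_not_supported' ]; then
    echo 'this endpoint supports Claude Enterprise organizations only' >&2
    return 2
  fi
  echo "request failed with HTTP $http_status" >&2
  return 1
}
```

A distinct exit status lets a script stop instead of retrying, since repeating the request does not change the organization's type.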

### Example

```bash
curl https://api.anthropic.com/v1/organizations/spend_limits/effective \
    -H 'anthropic-version: 2026-10-21' \
    -H "Authorization: Bearer $ANTHROPIC_API_KEY"
```

#### Response (200)

```json
{
  "data": [
    {
      "actor": {
        "deleted": true,
        "email_address": "email_address",
        "name": "name",
        "type": "user_actor",
        "user_id": "user_01WxYzAbCdEfGhJkMnPqRsTu"
      },
      "amount": "50000",
      "auto_raise": {
        "expires_at": "2019-12-27T18:11:19.117Z",
        "reverts_to": {
          "amount": "50000",
          "type": "amount"
        },
        "spend_limit_increase_request_id": "spend_limit_increase_request_id"
      },
      "currency": "USD",
      "period": "daily",
      "period_to_date_spend": "12050.5",
      "scope": {
        "type": "user",
        "user_id": "user_01WxYzAbCdEfGhJkMnPqRsTu"
      },
      "source": {
        "type": "user",
        "user_id": "user_01WxYzAbCdEfGhJkMnPqRsTu"
      },
      "spend_limit_id": "spend_limit_id"
    }
  ],
  "next_page": "next_page"
}
```
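
Several fields in this response are unions or nullable, so a consumer has to branch on them. The sketch below flattens each row into one tab-separated line, assuming `jq` is installed. The function name `summarize_limits` and the labels it prints are hypothetical.

```bash
# Hypothetical helper: read a response body on stdin, print one line per row.
# Columns: actor ID, period, amount, source type, pending revert.
# Assumption: jq is available on PATH.
summarize_limits() {
  jq -r '
    .data[]
    | [
        # user_actor rows carry user_id; API key rows carry scoped_api_key_id
        (.actor.user_id // .actor.scoped_api_key_id),
        .period,
        # a null amount means no limit applies for this period
        (.amount // "no limit"),
        .source.type,
        # describe what happens when an automatic raise is reverted
        (if .auto_raise == null then "-"
         elif .auto_raise.reverts_to.type == "amount"
         then "reverts to " + .auto_raise.reverts_to.amount
         else "reverts to inherited"
         end)
      ]
    | @tsv'
}
```

Pipe the output of the `curl` request into `summarize_limits` to see which scope sets each member's limit and which limits have an automatic raise.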