---
title: Enable API Key
url: https://platform.claude.com/docs/en/api/organization/api_keys/enable
---

# Enable API Key

**POST** `/v1/organizations/api_keys/{api_key_id}/enable`

Turn a disabled API key back on.

Its `status` becomes `active`. An archived or expired API key can't be turned back
on, and a disabled Admin API key can be turned back on only in the Console.
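
These rules can be checked before you send the request. The following is a minimal sketch, assuming that a disabled key reports `status` as `inactive` and that an Admin API key has `key_type` `legacy_admin`. The helper name `enable_route` and its output words are hypothetical and not part of the API.

```bash
# Hypothetical helper: prints where a key can be turned back on.
# Assumption: a "disabled" key is one whose status is "inactive".
enable_route() {
  local key_status="$1" key_type="$2"
  case "$key_status" in
    active) echo "already_active" ;;
    # Archived and expired keys can't be turned back on.
    archived | expired) echo "never" ;;
    inactive)
      # A disabled Admin API key can be turned back on only in the Console.
      if [ "$key_type" = "legacy_admin" ]; then
        echo "console"
      else
        echo "api"
      fi
      ;;
    *)
      echo "unknown status: $key_status" >&2
      return 1
      ;;
  esac
}

enable_route inactive user          # prints "api"
enable_route inactive legacy_admin  # prints "console"
enable_route expired user           # prints "never"
```

A result of `api` means only that these two rules don't block the request. The call can still fail, for example when an active-key limit has been reached.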

## Path parameters

- `api_key_id: string`

  ID of the API key to enable.

## Headers

- `"anthropic-version": optional string`

  The version of the Claude API you want to use.

  For details, see [versioning and version history](https://platform.claude.com/docs/en/api/versioning?sdk=http).

## Returns

- `APIKey object`

  - `type: "api_key"`

    Object type.

    For API keys, this is always `"api_key"`.

    default: api_key

  - `id: string`

    ID of the API key.

  - `created_at: string`

    RFC 3339 datetime string indicating when the API key was created.

    format: date-time

  - `created_by: APIKeyCreatedBy or null`

    The ID and type of the actor that created the API key, or `null` when the
    creator is not recorded (legacy, workload-identity-federated, or
    system-created keys).

    - `type: "service_account" or "user"`

      Type of the actor that created the object.

      - `"service_account"`

      - `"user"`

    - `id: string`

      ID of the actor that created the object.

  - `expires_at: string or null`

    RFC 3339 datetime string indicating when the API key expires, or `null` if it never expires.

    format: date-time

  - `key_type: APIKeyType`

    Type of the API key.

    - `"user"` or `"service_account"`: acts as the user or service account in `principal`.
    - `"legacy_workspace"`: has a Workspace and no `principal`.
    - `"legacy_admin"`: an Admin API key, which has no Workspace and no `principal`.

    No type will ever need additional fields, because `principal` and `scope` hold the type-specific data.

    - `"legacy_admin"`

    - `"legacy_workspace"`

    - `"service_account"`

    - `"user"`

  - `name: string`

    Name of the API key.

  - `partial_key_hint: string or null`

    Partially redacted hint for the API key.

  - `principal: APIKeyUserActor or APIKeyServiceAccountActor or null`

    The principal the API key acts as (a User or a Service Account), or `null` if the API key is not bound to a principal.

    - `APIKeyUserActor object`

      - `type: "user_actor"`

        Principal type. Always `"user_actor"` for a User.

        default: user_actor

      - `user_id: string`

        ID of the User the API key acts as.

    - `APIKeyServiceAccountActor object`

      - `type: "service_account_actor"`

        Principal type. Always `"service_account_actor"` for a Service Account.

        default: service_account_actor

      - `service_account_id: string`

        ID of the Service Account the API key acts as.

  - `scope: APIKeyOrganizationScope or APIKeyWorkspaceScope`

    Where the API key belongs:

    - Its Workspace (`{"type": "workspace", "workspace_id": "wrkspc_..."}`), with the Workspace's real ID even when it is the organization's default Workspace.
    - The organization (`{"type": "organization"}`), for an Admin API key or a principal-bound API key that has no Workspace.

    - `APIKeyOrganizationScope object`

      - `type: "organization"`

        Scope type. Always `"organization"`: the API key has no Workspace. Only a principal-bound API key or an Admin API key can have this scope.

        default: organization

    - `APIKeyWorkspaceScope object`

      - `type: "workspace"`

        Scope type. Always `"workspace"`: the API key belongs to one Workspace.

        default: workspace

      - `workspace_id: string`

        ID of the Workspace the API key belongs to, including when it is the organization's default Workspace.

  - `status: "active" or "archived" or "expired" or "inactive"`

    Status of the API key.

    - `"active"`

    - `"archived"`

    - `"expired"`

    - `"inactive"`

## Errors

Like any method, this one can also return the general [HTTP errors](https://platform.claude.com/docs/en/api/errors?sdk=http).

Each code below is the value of `error.details.error_code` in the response body.

- `org_api_key_limit_exceeded` (HTTP status 400)

  The organization has reached its limit of active API keys.

- `workspace_api_key_limit_exceeded` (HTTP status 400)

  The Workspace has reached its limit of active API keys.

- `api_key_requester_unconfirmed` (HTTP status 403)

  The API could not confirm that this request came from your organization, so it refused a change to an API key.

  - If you were updating an API key, the key did not change.
  - If you were archiving a service account, it is archived, but some of its API keys are not.
  - If you were removing a user, they are still a member, but they may be signed out and some of their API keys may be turned off.

  It is safe to send the same request again. If the error continues, contact Anthropic support and give them the `request_id` from this response.

- `sandbox_egress_restricted` (HTTP status 403)

  The request came from a Claude sandbox with restricted network access, which is not allowed to make this request. Send it from outside the sandbox, or from a sandbox with unrestricted network access.
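
Of these codes, only `api_key_requester_unconfirmed` is described as safe to retry unchanged. The following is a minimal sketch that retries on that code and stops on everything else. The function name `enable_api_key`, the three-attempt limit, and the delays are assumptions, and the `sed` lookup assumes `error_code` appears once in the response body.

```bash
# Hypothetical wrapper: enables key $1 and prints the response body on success.
enable_api_key() {
  local key_id="$1" attempt response http_status body code
  # Assumption: three attempts, with a delay that grows by one second each time.
  for attempt in 1 2 3; do
    # -w appends the HTTP status code on its own final line.
    response=$(curl -sS -w '\n%{http_code}' -X POST \
      "https://api.anthropic.com/v1/organizations/api_keys/$key_id/enable" \
      -H 'Content-Length: 0' \
      -H 'anthropic-version: 2026-10-21' \
      -H "Authorization: Bearer $ANTHROPIC_API_KEY") || return 1
    http_status=$(printf '%s\n' "$response" | tail -n 1)
    body=$(printf '%s\n' "$response" | sed '$d')

    if [ "$http_status" = "200" ]; then
      printf '%s\n' "$body"
      return 0
    fi

    # Assumption: "error_code" appears once, under error.details.
    code=$(printf '%s\n' "$body" |
      sed -n 's/.*"error_code"[[:space:]]*:[[:space:]]*"\([^"]*\)".*/\1/p')
    if [ "$code" != "api_key_requester_unconfirmed" ]; then
      echo "not retrying: HTTP $http_status ${code:-(no error_code)}" >&2
      return 1
    fi
    if [ "$attempt" -lt 3 ]; then
      sleep "$attempt"
    fi
  done

  # Print the last body so its request_id can be passed to support.
  echo "still unconfirmed after 3 attempts: $body" >&2
  return 1
}
```

Call it as `enable_api_key "$API_KEY_ID"`. The limit and sandbox errors are not retried, because they persist until the number of active keys or the origin of the request changes.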

## Example

```bash
curl "https://api.anthropic.com/v1/organizations/api_keys/$API_KEY_ID/enable" \
    -X POST \
    -H 'Content-Length: 0' \
    -H 'anthropic-version: 2026-10-21' \
    -H "Authorization: Bearer $ANTHROPIC_API_KEY"
```

### Response (200)

```json
{
  "id": "apikey_01BcDeFgHjKmNpQrStUvWxYz",
  "created_at": "2024-10-30T23:58:27.427722Z",
  "created_by": {
    "id": "user_01WxYzAbCdEfGhJkMnPqRsTu",
    "type": "user"
  },
  "expires_at": "2024-10-30T23:58:27.427722Z",
  "key_type": "user",
  "name": "Developer Key",
  "partial_key_hint": "sk-ant-api03-R2D...igAA",
  "principal": {
    "type": "user_actor",
    "user_id": "user_01WxYzAbCdEfGhJkMnPqRsTu"
  },
  "scope": {
    "type": "workspace",
    "workspace_id": "wrkspc_01AbCdEfGhJkLmNpQrStUvWx"
  },
  "status": "active",
  "type": "api_key"
}
```
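
A script can confirm the result by checking that the returned `status` is `active`. The following is a minimal sketch; the helper name `is_active` is hypothetical, and the pattern match assumes `status` appears once in the body, as it does in this response.

```bash
# Hypothetical helper: reads an APIKey object on stdin and succeeds
# only if it contains a "status" field equal to "active".
# Assumption: "status" appears once in the body.
is_active() {
  grep -Eq '"status"[[:space:]]*:[[:space:]]*"active"'
}

if printf '%s\n' '{"status": "active", "type": "api_key"}' | is_active; then
  echo "key is enabled"  # prints "key is enabled"
fi
```

To use it with a live call, pipe the output of the `curl` request into `is_active` and branch on its exit status.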