---
title: Enrollments
url: https://platform.claude.com/docs/en/api/organization/academy/enrollments
---

# Enrollments

## List Academy Enrollments

**GET** `/v1/organizations/academy/enrollments`

List the Academy Enrollments of the organization's members. Each one shows a member's progress in one Claude Academy course.

The list includes only enrollments that belong to current members and count toward the organization. An enrollment usually counts toward the organization the member was signed in to when they enrolled. An enrollment can drop off the list without notice, for example when the member leaves the organization or deletes their Claude Academy data.

**Accepted credentials:** an Admin API key with the `read:academy` scope.

This endpoint is available to Claude Enterprise organizations only. It is not available to Claude Platform (Claude Console) organizations, or to organizations with HIPAA readiness enabled.
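
Because enrollments can disappear from the list without notice, a client that keeps a local copy may want to compare full listings over time. A minimal sketch, assuming each snapshot is a file with one enrollment `id` per line; the function name `removed_enrollments` and the file layout are hypothetical.

```bash
# Hypothetical helper: print IDs that are in the previous snapshot
# but missing from the current one.
# Assumption: each file holds one enrollment ID per line.
removed_enrollments() {
  local previous=$1 current=$2
  # The first file read (current) fills the lookup table; lines from the
  # second file (previous) are printed only when they are not in it.
  awk 'FILENAME == ARGV[1] { seen[$0] = 1; next } !($0 in seen)' \
    "$current" "$previous"
}
```

Both snapshots should come from unfiltered listings that cover every page. Otherwise an enrollment that was only filtered out would look like a removal.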

### Query parameters

- `limit: optional number`

  Number of items to return per page.

  Defaults to `20`. Ranges from `1` to `1000`.

  default: 20, minimum: 1, maximum: 1000

- `order: optional "asc" or "desc"`

  Sort direction. Defaults to `desc`, newest first.

  default: desc

  - `"asc"`

  - `"desc"`

- `order_by: optional "created_at" or "updated_at"`

  Timestamp field to sort by. Defaults to `created_at`. Enrollments with the same timestamp are sorted by `id`.

  default: created_at

  - `"created_at"`

  - `"updated_at"`

- `page: optional string`

  The `next_page` token from the previous response. Omit it to get the first page.

  minLength: 1, maxLength: 1024

- `"updated_at[gt]": optional string`

  Return enrollments whose `updated_at` is after this RFC 3339 timestamp. Also set `order_by=updated_at`. You can combine `[gte]`, `[gt]`, `[lte]` and `[lt]`. `[gte]` and `[gt]` also return enrollments updated slightly before the timestamp.

  format: date-time

- `"updated_at[gte]": optional string`

  Return enrollments whose `updated_at` is at or after this RFC 3339 timestamp. Also set `order_by=updated_at`. You can combine `[gte]`, `[gt]`, `[lte]` and `[lt]`. `[gte]` and `[gt]` also return enrollments updated slightly before the timestamp.

  format: date-time

- `"updated_at[lt]": optional string`

  Return enrollments whose `updated_at` is before this RFC 3339 timestamp. Also set `order_by=updated_at`. You can combine `[gte]`, `[gt]`, `[lte]` and `[lt]`. `[gte]` and `[gt]` also return enrollments updated slightly before the timestamp.

  format: date-time

- `"updated_at[lte]": optional string`

  Return enrollments whose `updated_at` is at or before this RFC 3339 timestamp. Also set `order_by=updated_at`. You can combine `[gte]`, `[gt]`, `[lte]` and `[lt]`. `[gte]` and `[gt]` also return enrollments updated slightly before the timestamp.

  format: date-time
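
One way to use these filters is an incremental sync: request enrollments updated since a saved timestamp, then merge them into a local copy by `id`, since `[gte]` can return records that were already seen. A minimal sketch, assuming `curl` and `jq` are installed and the local copy stores one enrollment object per line. The names `fetch_updated_since` and `merge_by_id` are hypothetical, and the headers are copied from this page's example request.

```bash
# Hypothetical helper: fetch the first page of enrollments updated
# at or after the RFC 3339 timestamp given as $1, oldest first.
fetch_updated_since() {
  local since=$1
  # --data-urlencode encodes only the value, so the brackets in the
  # parameter name are written pre-encoded (%5B is [ and %5D is ]).
  curl --silent --show-error --fail --get \
    https://api.anthropic.com/v1/organizations/academy/enrollments \
    -H 'anthropic-version: 2026-10-21' \
    -H "Authorization: Bearer $ANTHROPIC_API_KEY" \
    --data-urlencode 'order_by=updated_at' \
    --data-urlencode 'order=asc' \
    --data-urlencode "updated_at%5Bgte%5D=$since"
}

# Hypothetical helper: merge two files of enrollment objects.
# Assumption: $1 is the stored copy and $2 holds the newer records,
# so a record in $2 replaces the one with the same id in $1.
merge_by_id() {
  jq -cn 'reduce inputs as $e ({}; .[$e.id] = $e) | .[]' "$1" "$2"
}
```

For example, `fetch_updated_since 2026-12-01T00:00:00Z | jq -c '.data[]' > new.jsonl` followed by `merge_by_id stored.jsonl new.jsonl`. A real sync would also follow `next_page`.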

### Headers

- `"anthropic-version": optional string`

  The version of the Claude API you want to use.

  Read more about [versioning and our version history](https://platform.claude.com/docs/en/api/versioning?sdk=http).

### Returns

- `data: array of AcademyEnrollment`

  - `type: "academy_enrollment"`

    default: academy_enrollment

  - `id: string`

    Tagged ID of the enrollment (`acen_` prefix).

  - `actor: AcademyEnrollmentActor`

    The member the enrollment belongs to. Check `type` before reading the other fields, because new actor types can be added.

    - `AcademyEnrollmentUserActor object`

      The member the enrollment belongs to.

      - `type: "user_actor"`

        default: user_actor

      - `email_address: string or null`

        The member's email address; null if the member has no verified address.

      - `user_id: string`

        Tagged ID of the user (`user_` prefix).

  - `badge_issued_at: string or null`

    RFC 3339 timestamp of when the member's badge for the course was issued; null while the member has no badge.

    format: date-time

  - `course_id: string`

    ID of the course (`acco_` prefix).

  - `course_title: string or null`

    The course's current title, in English; null when the course is no longer offered to the organization.

  - `created_at: string`

    RFC 3339 timestamp of when the member first enrolled.

    format: date-time

  - `status: AcademyEnrollmentStatus`

    The member's progress in the course. Treat an unrecognized `type` as not completed.

    - `AcademyEnrollmentEnrolledStatus object`

      The member has enrolled.

      - `type: "enrolled"`

        default: enrolled

    - `AcademyEnrollmentInProgressStatus object`

      The member has started a lesson.

      - `type: "in_progress"`

        default: in_progress

    - `AcademyEnrollmentCompletedStatus object`

      The member has completed the course.

      - `type: "completed"`

        default: completed

      - `completed_at: string or null`

        RFC 3339 timestamp of when the member completed the course; null when the date is not known.

        format: date-time

    - `AcademyEnrollmentWithdrawnStatus object`

      The member has withdrawn from the course.

      - `type: "withdrawn"`

        default: withdrawn

  - `updated_at: string`

    RFC 3339 timestamp of the most recent of these events: Claude Academy recorded the enrollment, `status` or `badge_issued_at` changed, or the member moved the enrollment to this organization.

    format: date-time

- `next_page: string or null`

  Token to pass as `page` in the next request to retrieve the next page of data.
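
Reading the whole list means passing each `next_page` token back as `page`. A minimal sketch, assuming `curl` and `jq` are installed and that a null `next_page` marks the last page; the name `list_all_enrollments` is hypothetical.

```bash
# Hypothetical helper: print every enrollment, one JSON object per line.
list_all_enrollments() {
  local page='' body
  while :; do
    # Build the query arguments; add page only after the first request.
    set -- --data-urlencode 'limit=1000'
    if [ -n "$page" ]; then
      set -- "$@" --data-urlencode "page=$page"
    fi

    body=$(curl --silent --show-error --fail --get \
      https://api.anthropic.com/v1/organizations/academy/enrollments \
      -H 'anthropic-version: 2026-10-21' \
      -H "Authorization: Bearer $ANTHROPIC_API_KEY" \
      "$@") || return 1

    printf '%s\n' "$body" | jq -c '.data[]'

    # Assumption: a null next_page means there are no more pages.
    page=$(printf '%s\n' "$body" | jq -r '.next_page // empty')
    [ -n "$page" ] || break
  done
}
```

The sketch uses the maximum `limit` of `1000` to keep the number of requests low, and it stops at the first failed request without retrying.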

### Example

```bash
# ANTHROPIC_API_KEY must hold an Admin API key with the read:academy scope.
curl https://api.anthropic.com/v1/organizations/academy/enrollments \
    -H 'anthropic-version: 2026-10-21' \
    -H "Authorization: Bearer $ANTHROPIC_API_KEY"
```

#### Response (200)

```json
{
  "data": [
    {
      "id": "acen_01HXYZABCDEFGH",
      "actor": {
        "email_address": "user@example.com",
        "type": "user_actor",
        "user_id": "user_01WxYzAbCdEfGhJkMnPqRsTu"
      },
      "badge_issued_at": "2026-12-08T18:04:10Z",
      "course_id": "acco_tk9do23ky8ac",
      "course_title": "Claude Code 101",
      "created_at": "2026-12-03T16:20:00Z",
      "status": {
        "type": "enrolled"
      },
      "type": "academy_enrollment",
      "updated_at": "2026-12-08T18:04:10Z"
    }
  ],
  "next_page": "next_page"
}
```
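
A response in this shape can be flattened into rows for a report. A minimal sketch, assuming `jq` is installed; the name `enrollments_to_csv`, the choice of columns, and the fallback from a null `course_title` to `course_id` are illustrative choices rather than part of the API.

```bash
# Hypothetical helper: read a response body on stdin and print one CSV row
# per enrollment with id, course, status type and badge timestamp.
enrollments_to_csv() {
  # Assumption: course_id is an acceptable label when course_title is null.
  # @csv writes a null badge_issued_at as an empty field.
  jq -r '.data[]
    | [.id, (.course_title // .course_id), .status.type, .badge_issued_at]
    | @csv'
}
```

For the response above, this prints `"acen_01HXYZABCDEFGH","Claude Code 101","enrolled","2026-12-08T18:04:10Z"`.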

## Domain types

### Academy Enrollment

- `AcademyEnrollment object`

  One member's record in one Claude Academy course.

  - `type: "academy_enrollment"`

    default: academy_enrollment

  - `id: string`

    Tagged ID of the enrollment (`acen_` prefix).

  - `actor: AcademyEnrollmentActor`

    The member the enrollment belongs to. Check `type` before reading the other fields, because new actor types can be added.

    - `AcademyEnrollmentUserActor object`

      The member the enrollment belongs to.

      - `type: "user_actor"`

        default: user_actor

      - `email_address: string or null`

        The member's email address; null if the member has no verified address.

      - `user_id: string`

        Tagged ID of the user (`user_` prefix).

  - `badge_issued_at: string or null`

    RFC 3339 timestamp of when the member's badge for the course was issued; null while the member has no badge.

    format: date-time

  - `course_id: string`

    ID of the course (`acco_` prefix).

  - `course_title: string or null`

    The course's current title, in English; null when the course is no longer offered to the organization.

  - `created_at: string`

    RFC 3339 timestamp of when the member first enrolled.

    format: date-time

  - `status: AcademyEnrollmentStatus`

    The member's progress in the course. Treat an unrecognized `type` as not completed.

    - `AcademyEnrollmentEnrolledStatus object`

      The member has enrolled.

      - `type: "enrolled"`

        default: enrolled

    - `AcademyEnrollmentInProgressStatus object`

      The member has started a lesson.

      - `type: "in_progress"`

        default: in_progress

    - `AcademyEnrollmentCompletedStatus object`

      The member has completed the course.

      - `type: "completed"`

        default: completed

      - `completed_at: string or null`

        RFC 3339 timestamp of when the member completed the course; null when the date is not known.

        format: date-time

    - `AcademyEnrollmentWithdrawnStatus object`

      The member has withdrawn from the course.

      - `type: "withdrawn"`

        default: withdrawn

  - `updated_at: string`

    RFC 3339 timestamp of the most recent of these events: Claude Academy recorded the enrollment, `status` or `badge_issued_at` changed, or the member moved the enrollment to this organization.

    format: date-time
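
Since `updated_at` moves forward when `status` or `badge_issued_at` changes, the largest value seen so far can serve as the starting point for the next `updated_at[gte]` request. A minimal sketch, assuming `jq` is installed and the input has one `AcademyEnrollment` object per line, in the order returned by a request with `order_by=updated_at` and `order=desc`; the name `latest_updated_at` is hypothetical.

```bash
# Hypothetical helper: print the newest updated_at among the enrollment
# objects on stdin, or nothing when the input is empty.
latest_updated_at() {
  # With order_by=updated_at and order=desc the list is newest first,
  # so the first object has the newest updated_at.
  jq -rs '.[0].updated_at // empty'
}
```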

### Academy Enrollment Actor

- `AcademyEnrollmentActor = AcademyEnrollmentUserActor`

  - `AcademyEnrollmentUserActor object`

    The member the enrollment belongs to.

    - `type: "user_actor"`

      default: user_actor

    - `email_address: string or null`

      The member's email address; null if the member has no verified address.

    - `user_id: string`

      Tagged ID of the user (`user_` prefix).
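
`user_actor` is the only actor type listed today, but others can be added, so code should branch on `type` first. A minimal sketch, assuming `jq` is installed and the input has one `AcademyEnrollment` object per line; the name `actor_label`, the fallback to `user_id`, and the placeholder text are hypothetical.

```bash
# Hypothetical helper: print a display label for each enrollment's actor.
actor_label() {
  # Read email_address and user_id only for user_actor.
  # Assumption: user_id is an acceptable label when email_address is null.
  jq -r '.actor
    | if .type == "user_actor"
      then (.email_address // .user_id)
      else "unsupported actor type: \(.type)"
      end'
}
```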

### Academy Enrollment Completed Status

- `AcademyEnrollmentCompletedStatus object`

  The member has completed the course.

  - `type: "completed"`

    default: completed

  - `completed_at: string or null`

    RFC 3339 timestamp of when the member completed the course; null when the date is not known.

    format: date-time
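
A completed enrollment can have a null `completed_at`, so completion is best read from `type` rather than from the presence of a date. A minimal sketch, assuming `jq` is installed and the input has one `AcademyEnrollment` object per line; the name `completion_dates` and the `unknown` placeholder are hypothetical.

```bash
# Hypothetical helper: print id and completion date, tab-separated,
# for completed enrollments only.
completion_dates() {
  # Assumption: "unknown" is a suitable placeholder for a null completed_at.
  jq -r 'select(.status.type == "completed")
    | [.id, (.status.completed_at // "unknown")]
    | @tsv'
}
```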

### Academy Enrollment Enrolled Status

- `AcademyEnrollmentEnrolledStatus object`

  The member has enrolled.

  - `type: "enrolled"`

    default: enrolled

### Academy Enrollment In Progress Status

- `AcademyEnrollmentInProgressStatus object`

  The member has started a lesson.

  - `type: "in_progress"`

    default: in_progress

### Academy Enrollment Status

- `AcademyEnrollmentStatus = AcademyEnrollmentEnrolledStatus or AcademyEnrollmentInProgressStatus or AcademyEnrollmentCompletedStatus or AcademyEnrollmentWithdrawnStatus`

  - `AcademyEnrollmentEnrolledStatus object`

    The member has enrolled.

    - `type: "enrolled"`

      default: enrolled

  - `AcademyEnrollmentInProgressStatus object`

    The member has started a lesson.

    - `type: "in_progress"`

      default: in_progress

  - `AcademyEnrollmentCompletedStatus object`

    The member has completed the course.

    - `type: "completed"`

      default: completed

    - `completed_at: string or null`

      RFC 3339 timestamp of when the member completed the course; null when the date is not known.

      format: date-time

  - `AcademyEnrollmentWithdrawnStatus object`

    The member has withdrawn from the course.

    - `type: "withdrawn"`

      default: withdrawn
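
Matching only on `completed` and grouping everything else together keeps an unrecognized `type` on the not-completed side. A minimal sketch, assuming `jq` is installed and the input has one `AcademyEnrollment` object per line; the name `completion_summary` and its output keys are hypothetical.

```bash
# Hypothetical helper: count completed and not-completed enrollments.
completion_summary() {
  # Only "completed" is matched by name. enrolled, in_progress, withdrawn
  # and any unrecognized type all fall into not_completed.
  jq -cs '(map(select(.status.type == "completed")) | length) as $done
    | {completed: $done, not_completed: (length - $done)}'
}
```

Summing the three other known types instead would silently drop any unrecognized status from the totals.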

### Academy Enrollment User Actor

- `AcademyEnrollmentUserActor object`

  The member the enrollment belongs to.

  - `type: "user_actor"`

    default: user_actor

  - `email_address: string or null`

    The member's email address; null if the member has no verified address.

  - `user_id: string`

    Tagged ID of the user (`user_` prefix).

### Academy Enrollment Withdrawn Status

- `AcademyEnrollmentWithdrawnStatus object`

  The member has withdrawn from the course.

  - `type: "withdrawn"`

    default: withdrawn