---
title: External Keys
url: https://platform.claude.com/docs/en/api/organization/external_keys
---

# External Keys

## Create External Key

**POST** `/v1/organizations/external_keys`

Create an external key config owned by the caller's organization.

### Headers

- `"anthropic-version": optional string`

  The version of the Claude API you want to use.

  Read more about [versioning and our version history](https://platform.claude.com/docs/en/api/versioning?sdk=http).

### Body parameters

- `provider_config: AWSExternalKeyConfig or GCPExternalKeyConfig or AzureExternalKeyConfigParam`

  KMS provider identity and auth coordinates.

  - `AWSExternalKeyConfig object`

    - `type: "aws"`

    - `kms_arn: string`

      Full ARN of the AWS KMS key. On Claude Platform on AWS, alias ARNs are rejected, and your organization's own key must be a single-Region key.

      maxLength: 2048

    - `region: optional string or null`

      AWS region. Derived from `kms_arn` if omitted.

    - `role_arn: optional string or null`

      **Deprecated**: Leave this field out.

      IAM role ARN. This field is ignored.

  - `GCPExternalKeyConfig object`

    - `type: "gcp"`

    - `key_name: string`

      Full resource name of the Cloud KMS key.

  - `AzureExternalKeyConfigParam object`

    Azure Key Vault provider configuration.

    - `type: "azure"`

    - `key_name: string`

      Name of the key within the vault.

    - `tenant_id: string`

      Azure AD tenant ID.

    - `vault_uri: string`

      Key Vault data-plane URI: `https://{vault-name}.vault.azure.net` or `https://{hsm-name}.managedhsm.azure.net`.

    - `client_id: optional string or null`

      Azure AD application (client) ID. Omit to use Anthropic's multitenant app. Provide only if using a single-tenant app registration in the customer's directory.

- `display_name: optional string or null`

  Human-friendly display name.

  minLength: 1, maxLength: 255

- `geo: optional "us"`

  Data residency geo. Only `us` is supported.

- `user_profile_id: optional string or null`

  ID of a user profile to bind the key to. A user profile represents one of your customers, so bind each customer's key to that customer's user profile. A bound key can only be attached to a Workspace that has the same user profile, and a key created without a user profile ID can't be attached to a Workspace that has one. The binding is fixed at creation: you can't change it or add one later. Omit this field only for your organization's own key, never for a customer's.
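
The `user_profile_id` rules can be read as a single equality check between the key's profile and the Workspace's profile. The sketch below models only that condition; `can_attach` and the profile IDs are hypothetical, an empty string stands in for null, and the API may apply other checks at attach time.

```bash
# Hypothetical helper: models only the user-profile condition for attaching a key.
# Assumption: an empty string represents "no user profile" (null in the API).
can_attach() {
  key_profile=$1
  workspace_profile=$2
  # Allowed when both sides share a profile, or when neither side has one.
  if [ "$key_profile" = "$workspace_profile" ]; then
    echo allowed
  else
    echo rejected
  fi
}

can_attach "uprof_A" "uprof_A"  # allowed
can_attach "uprof_A" "uprof_B"  # rejected
can_attach "" "uprof_A"         # rejected
can_attach "" ""                # allowed
```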

### Returns

- `ExternalKey object`

  Customer-managed encryption key (CMEK) external key config belonging to the caller's organization.

  Configs are organization-scoped. Workspaces attach to a config; once any
  workspace references it, the provider fields become effectively immutable
  (the config is needed to decrypt existing encrypted data).

  - `type: "external_key"`

    default: external_key

  - `id: string`

    Identifier of the external key config: a tagged ID prefixed `ekey_`, or, on Claude Platform on AWS, an AWS KMS key's ARN.

  - `attachment: ExternalKeyAttachedAttachment or ExternalKeyUnattachedAttachment`

    Whether any workspace uses this config to encrypt its data. Live and archived workspaces count (an archived workspace's data remains encrypted under the config); deleted workspaces do not. Only an attached config is used by the encryption path; an `unattached` config is inert and can be deleted.

    - `ExternalKeyAttachedAttachment object`

      - `type: "attached"`

        default: attached

    - `ExternalKeyUnattachedAttachment object`

      - `type: "unattached"`

        default: unattached

  - `created_at: string`

    format: date-time

  - `display_name: string or null`

    Human-friendly display name. Null if none was set.

  - `geo: string`

    Data residency geo. Selects the region this key is used in.

  - `provider_config: AWSExternalKeyConfig or GCPExternalKeyConfig or AzureExternalKeyConfig`

    KMS provider identity and auth coordinates.

    - `AWSExternalKeyConfig object`

      - `type: "aws"`

      - `kms_arn: string`

        Full ARN of the AWS KMS key. On Claude Platform on AWS, alias ARNs are rejected, and your organization's own key must be a single-Region key.

        maxLength: 2048

      - `region: optional string or null`

        AWS region. Derived from `kms_arn` if omitted.

      - `role_arn: optional string or null`

        **Deprecated**: Leave this field out.

        IAM role ARN. This field is ignored.

    - `GCPExternalKeyConfig object`

      - `type: "gcp"`

      - `key_name: string`

        Full resource name of the Cloud KMS key.

    - `AzureExternalKeyConfig object`

      - `type: "azure"`

      - `key_name: string`

        Name of the key within the vault.

      - `tenant_id: string`

        Azure AD tenant ID.

      - `vault_uri: string`

        Key Vault data-plane URI: `https://{vault-name}.vault.azure.net` or `https://{hsm-name}.managedhsm.azure.net`.

      - `client_id: optional string or null`

        Azure AD application (client) ID. Omit to use Anthropic's multitenant app. Provide only if using a single-tenant app registration in the customer's directory.

  - `updated_at: string`

    format: date-time

  - `user_profile_id: string or null`

    ID of the user profile the key is bound to, or null if the key is not bound to one. A key bound to a user profile can only be attached to a Workspace that has the same user profile. A key that isn't bound can only be attached to a Workspace that has no user profile.

### Errors

Any method can also return the general [HTTP errors](https://platform.claude.com/docs/en/api/errors?sdk=http).

Each code below is the value of `error.details.error_code` in the response body.

- `user_profile_not_found` (HTTP status 400)

  The request depends on a user profile that does not exist in the organization or is no longer active. The request either names this user profile by ID, or names a resource, such as an External Key, that is bound to it.

- `sandbox_egress_restricted` (HTTP status 403)

  The request came from a Claude sandbox with restricted network access, which is not allowed to make this request. Send it from outside the sandbox, or from a sandbox with unrestricted network access.
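
A minimal sketch of branching on these codes follows. The helper names and messages are hypothetical, and the sample body is trimmed to the documented `error.details.error_code` path, so a real response likely carries more fields. It uses `sed` to avoid dependencies; a JSON parser such as `jq` would be more robust.

```bash
# Hypothetical helper: prints the error_code string from a JSON body on stdin.
# Assumption: the key and its value appear on the same line.
error_code() {
  sed -n 's/.*"error_code"[[:space:]]*:[[:space:]]*"\([^"]*\)".*/\1/p'
}

# Hypothetical helper: maps the documented codes to a suggested next step.
explain_create_error() {
  case "$(error_code)" in
    user_profile_not_found)    echo "check user_profile_id" ;;
    sandbox_egress_restricted) echo "retry outside the restricted sandbox" ;;
    *)                         echo "see the general HTTP errors" ;;
  esac
}

# Illustrative error body, trimmed to the documented path.
body='{"error": {"details": {"error_code": "user_profile_not_found"}}}'
printf '%s\n' "$body" | explain_create_error  # check user_profile_id
```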

### Example

```bash
curl https://api.anthropic.com/v1/organizations/external_keys \
    -H 'Content-Type: application/json' \
    -H 'anthropic-version: 2026-10-21' \
    -H "Authorization: Bearer $ANTHROPIC_API_KEY" \
    -d '{
          "provider_config": {
            "kms_arn": "arn:aws:kms:us-east-1:111122223333:key/abcd1234-5678-90ab-cdef-000011112222",
            "type": "aws"
          },
          "display_name": "prod-us-key",
          "user_profile_id": "uprof_01SDCCSbTxrXDpWc1phhtcfK"
        }'
```

#### Response (200)

```json
{
  "id": "ekey_01SDCCSbTxrXDpWc1phhtcfK",
  "attachment": {
    "type": "attached"
  },
  "created_at": "2024-10-30T23:58:27.427722Z",
  "display_name": "prod-us-key",
  "geo": "us",
  "provider_config": {
    "kms_arn": "arn:aws:kms:us-east-1:111122223333:key/abcd1234-5678-90ab-cdef-000011112222",
    "type": "aws",
    "region": "us-east-1",
    "role_arn": "arn:aws:iam::111122223333:role/anthropic-cmek"
  },
  "type": "external_key",
  "updated_at": "2024-10-30T23:58:27.427722Z",
  "user_profile_id": "uprof_01SDCCSbTxrXDpWc1phhtcfK"
}
```

### Example (Claude Platform on AWS)

```bash
curl https://aws-external-anthropic.$AWS_REGION.api.aws/v1/organizations/external_keys \
    -H 'Content-Type: application/json' \
    -H 'anthropic-version: 2026-10-21' \
    --aws-sigv4 "aws:amz:$AWS_REGION:aws-external-anthropic" \
    --user "$AWS_ACCESS_KEY_ID:$AWS_SECRET_ACCESS_KEY" \
    -H "x-amz-security-token: $AWS_SESSION_TOKEN" \
    -H "anthropic-workspace-id: $ANTHROPIC_AWS_WORKSPACE_ID" \
    -d '{
          "provider_config": {
            "kms_arn": "arn:aws:kms:us-east-1:111122223333:key/abcd1234-5678-90ab-cdef-000011112222",
            "type": "aws"
          },
          "user_profile_id": "uprof_01SDCCSbTxrXDpWc1phhtcfK"
        }'
```

### Example (Google Cloud, Anthropic managed)

```bash
curl https://claude.googleapis.com/v1/projects/$ANTHROPIC_GOOGLE_CLOUD_PROJECT/locations/global/claudeOrganization/invoke/v1/organizations/external_keys \
    -H 'Content-Type: application/json' \
    -H 'anthropic-version: 2026-10-21' \
    -H "Authorization: Bearer $(gcloud auth application-default print-access-token)" \
    -d '{
          "provider_config": {
            "kms_arn": "arn:aws:kms:us-east-1:111122223333:key/abcd1234-5678-90ab-cdef-000011112222",
            "type": "aws"
          },
          "user_profile_id": "uprof_01SDCCSbTxrXDpWc1phhtcfK"
        }'
```
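
The requests above all register an AWS key. As a sketch of the `gcp` variant, the block below builds a request body from the parts of a Cloud KMS resource name (`projects/…/locations/…/keyRings/…/cryptoKeys/…`). The helper and all resource names are hypothetical placeholders, and the values are assumed to need no JSON escaping.

```bash
# Hypothetical helper: prints a create body for a Cloud KMS key.
# Arguments: project, location, key ring, key, display name.
# Assumption: no argument contains quotes or backslashes (no JSON escaping is done).
gcp_key_body() {
  key_name="projects/$1/locations/$2/keyRings/$3/cryptoKeys/$4"
  printf '{"provider_config": {"type": "gcp", "key_name": "%s"}, "display_name": "%s"}\n' \
    "$key_name" "$5"
}

# Placeholder names. user_profile_id is omitted, as for an organization's own key.
body=$(gcp_key_body my-project us my-ring my-key prod-gcp-key)
printf '%s\n' "$body"
```

Pass the result to a create request with `-d "$body"`. Check `key_name` first, since a Google Cloud key's `key_name` cannot be changed after creation.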

## List External Keys

**GET** `/v1/organizations/external_keys`

List external key configs in the caller's organization.

Results are ordered by creation time (newest first). Use the
`next_page` cursor from the response to fetch subsequent pages.

### Query parameters

- `limit: optional number`

  Number of results per page.

  default: 20, minimum: 1, maximum: 100

- `page: optional string`

  Opaque cursor from a previous response's `next_page`.
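
One way to walk every page is to feed each response's `next_page` back in as `page` until it is null. This is a minimal sketch: `list_external_key_pages` is a hypothetical name, and it assumes the cursor contains no JSON escape sequences, since it is extracted with `sed`.

```bash
# Hypothetical helper: prints each page of results until next_page is null.
list_external_key_pages() {
  page=""
  while :; do
    # -G sends the --data-urlencode values as the query string.
    # The page parameter is added only when a cursor is set.
    response=$(curl -sS --fail -G https://api.anthropic.com/v1/organizations/external_keys \
        -H 'anthropic-version: 2026-10-21' \
        -H "Authorization: Bearer $ANTHROPIC_API_KEY" \
        --data-urlencode 'limit=100' \
        ${page:+--data-urlencode "page=$page"}) || return 1
    printf '%s\n' "$response"
    # Matches only a quoted value, so a null next_page yields an empty string.
    # Assumption: the cursor has no JSON escapes.
    page=$(printf '%s\n' "$response" |
      sed -n 's/.*"next_page"[[:space:]]*:[[:space:]]*"\([^"]*\)".*/\1/p')
    [ -n "$page" ] || break
  done
}
```

Call `list_external_key_pages` with `ANTHROPIC_API_KEY` set. URL-encoding the cursor is the safer choice because its format is opaque.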

### Headers

- `"anthropic-version": optional string`

  The version of the Claude API you want to use.

  Read more about [versioning and our version history](https://platform.claude.com/docs/en/api/versioning?sdk=http).

### Returns

- `data: array of ExternalKey`

  - `type: "external_key"`

    default: external_key

  - `id: string`

    Identifier of the external key config: a tagged ID prefixed `ekey_`, or, on Claude Platform on AWS, an AWS KMS key's ARN.

  - `attachment: ExternalKeyAttachedAttachment or ExternalKeyUnattachedAttachment`

    Whether any workspace uses this config to encrypt its data. Live and archived workspaces count (an archived workspace's data remains encrypted under the config); deleted workspaces do not. Only an attached config is used by the encryption path; an `unattached` config is inert and can be deleted.

    - `ExternalKeyAttachedAttachment object`

      - `type: "attached"`

        default: attached

    - `ExternalKeyUnattachedAttachment object`

      - `type: "unattached"`

        default: unattached

  - `created_at: string`

    format: date-time

  - `display_name: string or null`

    Human-friendly display name. Null if none was set.

  - `geo: string`

    Data residency geo. Selects the region this key is used in.

  - `provider_config: AWSExternalKeyConfig or GCPExternalKeyConfig or AzureExternalKeyConfig`

    KMS provider identity and auth coordinates.

    - `AWSExternalKeyConfig object`

      - `type: "aws"`

      - `kms_arn: string`

        Full ARN of the AWS KMS key. On Claude Platform on AWS, alias ARNs are rejected, and your organization's own key must be a single-Region key.

        maxLength: 2048

      - `region: optional string or null`

        AWS region. Derived from `kms_arn` if omitted.

      - `role_arn: optional string or null`

        **Deprecated**: Leave this field out.

        IAM role ARN. This field is ignored.

    - `GCPExternalKeyConfig object`

      - `type: "gcp"`

      - `key_name: string`

        Full resource name of the Cloud KMS key.

    - `AzureExternalKeyConfig object`

      - `type: "azure"`

      - `key_name: string`

        Name of the key within the vault.

      - `tenant_id: string`

        Azure AD tenant ID.

      - `vault_uri: string`

        Key Vault data-plane URI: `https://{vault-name}.vault.azure.net` or `https://{hsm-name}.managedhsm.azure.net`.

      - `client_id: optional string or null`

        Azure AD application (client) ID. Omit to use Anthropic's multitenant app. Provide only if using a single-tenant app registration in the customer's directory.

  - `updated_at: string`

    format: date-time

  - `user_profile_id: string or null`

    ID of the user profile the key is bound to, or null if the key is not bound to one. A key bound to a user profile can only be attached to a Workspace that has the same user profile. A key that isn't bound can only be attached to a Workspace that has no user profile.

- `next_page: string or null`

  Opaque cursor for the next page, or null if there are no more results. Pass it as `?page=` to fetch the next page.

### Example

```bash
curl https://api.anthropic.com/v1/organizations/external_keys \
    -H 'anthropic-version: 2026-10-21' \
    -H "Authorization: Bearer $ANTHROPIC_API_KEY"
```

#### Response (200)

```json
{
  "data": [
    {
      "id": "ekey_01SDCCSbTxrXDpWc1phhtcfK",
      "attachment": {
        "type": "attached"
      },
      "created_at": "2024-10-30T23:58:27.427722Z",
      "display_name": "prod-us-key",
      "geo": "us",
      "provider_config": {
        "kms_arn": "arn:aws:kms:us-east-1:111122223333:key/abcd1234-5678-90ab-cdef-000011112222",
        "type": "aws",
        "region": "us-east-1",
        "role_arn": "arn:aws:iam::111122223333:role/anthropic-cmek"
      },
      "type": "external_key",
      "updated_at": "2024-10-30T23:58:27.427722Z",
      "user_profile_id": "uprof_01SDCCSbTxrXDpWc1phhtcfK"
    }
  ],
  "next_page": "next_page"
}
```

### Example (Claude Platform on AWS)

```bash
curl https://aws-external-anthropic.$AWS_REGION.api.aws/v1/organizations/external_keys \
    -H 'anthropic-version: 2026-10-21' \
    --aws-sigv4 "aws:amz:$AWS_REGION:aws-external-anthropic" \
    --user "$AWS_ACCESS_KEY_ID:$AWS_SECRET_ACCESS_KEY" \
    -H "x-amz-security-token: $AWS_SESSION_TOKEN" \
    -H "anthropic-workspace-id: $ANTHROPIC_AWS_WORKSPACE_ID"
```

### Example (Google Cloud, Anthropic managed)

```bash
curl https://claude.googleapis.com/v1/projects/$ANTHROPIC_GOOGLE_CLOUD_PROJECT/locations/global/claudeOrganization/invoke/v1/organizations/external_keys \
    -H 'anthropic-version: 2026-10-21' \
    -H "Authorization: Bearer $(gcloud auth application-default print-access-token)"
```

## Get External Key

**GET** `/v1/organizations/external_keys/{external_key_id}`

Retrieve a single external key config in the caller's organization by ID.

### Path parameters

- `external_key_id: string`

  ID of the External Key.

  maxLength: 2048

### Headers

- `"anthropic-version": optional string`

  The version of the Claude API you want to use.

  Read more about [versioning and our version history](https://platform.claude.com/docs/en/api/versioning?sdk=http).

### Returns

- `ExternalKey object`

  CMEK external key config belonging to the caller's organization.

  Configs are organization-scoped. Workspaces attach to a config; once any
  workspace references it, the provider fields become effectively immutable
  (the config is needed to decrypt existing encrypted data).

  - `type: "external_key"`

    default: external_key

  - `id: string`

    Identifier of the external key config: a tagged ID prefixed `ekey_`, or, on Claude Platform on AWS, an AWS KMS key's ARN.

  - `attachment: ExternalKeyAttachedAttachment or ExternalKeyUnattachedAttachment`

    Whether any workspace uses this config to encrypt its data. Live and archived workspaces count (an archived workspace's data remains encrypted under the config); deleted workspaces do not. Only an attached config is used by the encryption path; an `unattached` config is inert and can be deleted.

    - `ExternalKeyAttachedAttachment object`

      - `type: "attached"`

        default: attached

    - `ExternalKeyUnattachedAttachment object`

      - `type: "unattached"`

        default: unattached

  - `created_at: string`

    format: date-time

  - `display_name: string or null`

    Human-friendly display name. Null if none was set.

  - `geo: string`

    Data residency geo. Selects the region this key is used in.

  - `provider_config: AWSExternalKeyConfig or GCPExternalKeyConfig or AzureExternalKeyConfig`

    KMS provider identity and auth coordinates.

    - `AWSExternalKeyConfig object`

      - `type: "aws"`

      - `kms_arn: string`

        Full ARN of the AWS KMS key. On Claude Platform on AWS, alias ARNs are rejected, and your organization's own key must be a single-Region key.

        maxLength: 2048

      - `region: optional string or null`

        AWS region. Derived from `kms_arn` if omitted.

      - `role_arn: optional string or null`

        **Deprecated**: Leave this field out.

        IAM role ARN. This field is ignored.

    - `GCPExternalKeyConfig object`

      - `type: "gcp"`

      - `key_name: string`

        Full resource name of the Cloud KMS key.

    - `AzureExternalKeyConfig object`

      - `type: "azure"`

      - `key_name: string`

        Name of the key within the vault.

      - `tenant_id: string`

        Azure AD tenant ID.

      - `vault_uri: string`

        Key Vault data-plane URI: `https://{vault-name}.vault.azure.net` or `https://{hsm-name}.managedhsm.azure.net`.

      - `client_id: optional string or null`

        Azure AD application (client) ID. Omit to use Anthropic's multitenant app. Provide only if using a single-tenant app registration in the customer's directory.

  - `updated_at: string`

    format: date-time

  - `user_profile_id: string or null`

    ID of the user profile the key is bound to, or null if the key is not bound to one. A key bound to a user profile can only be attached to a Workspace that has the same user profile. A key that isn't bound can only be attached to a Workspace that has no user profile.

### Example

```bash
curl https://api.anthropic.com/v1/organizations/external_keys/$EXTERNAL_KEY_ID \
    -H 'anthropic-version: 2026-10-21' \
    -H "Authorization: Bearer $ANTHROPIC_API_KEY"
```

#### Response (200)

```json
{
  "id": "ekey_01SDCCSbTxrXDpWc1phhtcfK",
  "attachment": {
    "type": "attached"
  },
  "created_at": "2024-10-30T23:58:27.427722Z",
  "display_name": "prod-us-key",
  "geo": "us",
  "provider_config": {
    "kms_arn": "arn:aws:kms:us-east-1:111122223333:key/abcd1234-5678-90ab-cdef-000011112222",
    "type": "aws",
    "region": "us-east-1",
    "role_arn": "arn:aws:iam::111122223333:role/anthropic-cmek"
  },
  "type": "external_key",
  "updated_at": "2024-10-30T23:58:27.427722Z",
  "user_profile_id": "uprof_01SDCCSbTxrXDpWc1phhtcfK"
}
```

### Example (Claude Platform on AWS)

```bash
curl https://aws-external-anthropic.$AWS_REGION.api.aws/v1/organizations/external_keys/$EXTERNAL_KEY_ID \
    -H 'anthropic-version: 2026-10-21' \
    --aws-sigv4 "aws:amz:$AWS_REGION:aws-external-anthropic" \
    --user "$AWS_ACCESS_KEY_ID:$AWS_SECRET_ACCESS_KEY" \
    -H "x-amz-security-token: $AWS_SESSION_TOKEN" \
    -H "anthropic-workspace-id: $ANTHROPIC_AWS_WORKSPACE_ID"
```

### Example (Google Cloud, Anthropic managed)

```bash
curl https://claude.googleapis.com/v1/projects/$ANTHROPIC_GOOGLE_CLOUD_PROJECT/locations/global/claudeOrganization/invoke/v1/organizations/external_keys/$EXTERNAL_KEY_ID \
    -H 'anthropic-version: 2026-10-21' \
    -H "Authorization: Bearer $(gcloud auth application-default print-access-token)"
```

## Update External Key

**POST** `/v1/organizations/external_keys/{external_key_id}`

Partially update an external key config. Omitted fields are left unchanged.

`display_name` is always editable. `geo` and `provider_config` cannot
be changed once any workspace references this config, and a Google Cloud
key's provider and `key_name` cannot be changed at all.
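
These rules can be sketched as a lookup on the field, the config's `attachment.type`, and its provider. `can_update` is a hypothetical helper. It assumes that "referenced by a workspace" matches `attachment.type` being `attached`, and it treats a `gcp` config's `provider_config` as fully locked because `type` and `key_name` are its only fields.

```bash
# Hypothetical helper: prints "editable" or "locked".
# Arguments: field, attachment type (attached|unattached), provider (aws|gcp|azure).
# Assumption: "attached" means at least one workspace references the config.
can_update() {
  case "$1" in
    display_name) echo editable ;;
    geo)
      if [ "$2" = attached ]; then echo locked; else echo editable; fi ;;
    provider_config)
      # Google Cloud keys are locked even while unattached.
      if [ "$2" = attached ] || [ "$3" = gcp ]; then echo locked; else echo editable; fi ;;
    *) echo locked ;;  # not an update body parameter, e.g. user_profile_id
  esac
}

can_update display_name attached aws       # editable
can_update provider_config unattached aws  # editable
can_update provider_config unattached gcp  # locked
```

An "editable" result is not a guarantee: the request can still fail with `external_key_in_workspace_policy`.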

### Path parameters

- `external_key_id: string`

  ID of the External Key.

  maxLength: 2048

### Headers

- `"anthropic-version": optional string`

  The version of the Claude API you want to use.

  Read more about [versioning and our version history](https://platform.claude.com/docs/en/api/versioning?sdk=http).

### Body parameters

- `display_name: optional string or null`

  Human-friendly display name.

  minLength: 1, maxLength: 255

- `geo: optional "us" or null`

  Data residency geo. Only `us` is supported.

- `provider_config: optional AWSExternalKeyConfig or GCPExternalKeyConfig or AzureExternalKeyConfigParam or null`

  KMS provider identity and auth coordinates.

  - `AWSExternalKeyConfig object`

    - `type: "aws"`

    - `kms_arn: string`

      Full ARN of the AWS KMS key. On Claude Platform on AWS, alias ARNs are rejected, and your organization's own key must be a single-Region key.

      maxLength: 2048

    - `region: optional string or null`

      AWS region. Derived from `kms_arn` if omitted.

    - `role_arn: optional string or null`

      **Deprecated**: Leave this field out.

      IAM role ARN. This field is ignored.

  - `GCPExternalKeyConfig object`

    - `type: "gcp"`

    - `key_name: string`

      Full resource name of the Cloud KMS key.

  - `AzureExternalKeyConfigParam object`

    Azure Key Vault provider configuration.

    - `type: "azure"`

    - `key_name: string`

      Name of the key within the vault.

    - `tenant_id: string`

      Azure AD tenant ID.

    - `vault_uri: string`

      Key Vault data-plane URI: `https://{vault-name}.vault.azure.net` or `https://{hsm-name}.managedhsm.azure.net`.

    - `client_id: optional string or null`

      Azure AD application (client) ID. Omit to use Anthropic's multitenant app. Provide only if using a single-tenant app registration in the customer's directory.

### Returns

- `ExternalKey object`

  CMEK external key config belonging to the caller's organization.

  Configs are organization-scoped. Workspaces attach to a config; once any
  workspace references it, the provider fields become effectively immutable
  (the config is needed to decrypt existing encrypted data).

  - `type: "external_key"`

    default: external_key

  - `id: string`

    Identifier of the external key config: a tagged ID prefixed `ekey_`, or, on Claude Platform on AWS, an AWS KMS key's ARN.

  - `attachment: ExternalKeyAttachedAttachment or ExternalKeyUnattachedAttachment`

    Whether any workspace uses this config to encrypt its data. Live and archived workspaces count (an archived workspace's data remains encrypted under the config); deleted workspaces do not. Only an attached config is used by the encryption path; an `unattached` config is inert and can be deleted.

    - `ExternalKeyAttachedAttachment object`

      - `type: "attached"`

        default: attached

    - `ExternalKeyUnattachedAttachment object`

      - `type: "unattached"`

        default: unattached

  - `created_at: string`

    format: date-time

  - `display_name: string or null`

    Human-friendly display name. Null if none was set.

  - `geo: string`

    Data residency geo. Selects the region this key is used in.

  - `provider_config: AWSExternalKeyConfig or GCPExternalKeyConfig or AzureExternalKeyConfig`

    KMS provider identity and auth coordinates.

    - `AWSExternalKeyConfig object`

      - `type: "aws"`

      - `kms_arn: string`

        Full ARN of the AWS KMS key. On Claude Platform on AWS, alias ARNs are rejected, and your organization's own key must be a single-Region key.

        maxLength: 2048

      - `region: optional string or null`

        AWS region. Derived from `kms_arn` if omitted.

      - `role_arn: optional string or null`

        **Deprecated**: Leave this field out.

        IAM role ARN. This field is ignored.

    - `GCPExternalKeyConfig object`

      - `type: "gcp"`

      - `key_name: string`

        Full resource name of the Cloud KMS key.

    - `AzureExternalKeyConfig object`

      - `type: "azure"`

      - `key_name: string`

        Name of the key within the vault.

      - `tenant_id: string`

        Azure AD tenant ID.

      - `vault_uri: string`

        Key Vault data-plane URI: `https://{vault-name}.vault.azure.net` or `https://{hsm-name}.managedhsm.azure.net`.

      - `client_id: optional string or null`

        Azure AD application (client) ID. Omit to use Anthropic's multitenant app. Provide only if using a single-tenant app registration in the customer's directory.

  - `updated_at: string`

    format: date-time

  - `user_profile_id: string or null`

    ID of the user profile the key is bound to, or null if the key is not bound to one. A key bound to a user profile can only be attached to a Workspace that has the same user profile. A key that isn't bound can only be attached to a Workspace that has no user profile.

### Errors

Any method can also return the general [HTTP errors](https://platform.claude.com/docs/en/api/errors?sdk=http).

Each code below is the value of `error.details.error_code` in the response body.

- `external_key_in_workspace_policy` (HTTP status 400)

  The External Key can't be deleted or reconfigured while the organization's Workspace Policy lists it as an allowed key.

- `sandbox_egress_restricted` (HTTP status 403)

  The request came from a Claude sandbox with restricted network access, which is not allowed to make this request. Send it from outside the sandbox, or from a sandbox with unrestricted network access.

### Example

```bash
curl https://api.anthropic.com/v1/organizations/external_keys/$EXTERNAL_KEY_ID \
    -H 'Content-Type: application/json' \
    -H 'anthropic-version: 2026-10-21' \
    -H "Authorization: Bearer $ANTHROPIC_API_KEY" \
    -d '{}'
```

#### Response (200)

```json
{
  "id": "ekey_01SDCCSbTxrXDpWc1phhtcfK",
  "attachment": {
    "type": "attached"
  },
  "created_at": "2024-10-30T23:58:27.427722Z",
  "display_name": "prod-us-key",
  "geo": "us",
  "provider_config": {
    "kms_arn": "arn:aws:kms:us-east-1:111122223333:key/abcd1234-5678-90ab-cdef-000011112222",
    "type": "aws",
    "region": "us-east-1",
    "role_arn": "arn:aws:iam::111122223333:role/anthropic-cmek"
  },
  "type": "external_key",
  "updated_at": "2024-10-30T23:58:27.427722Z",
  "user_profile_id": "uprof_01SDCCSbTxrXDpWc1phhtcfK"
}
```

### Example (Claude Platform on AWS)

```bash
curl https://aws-external-anthropic.$AWS_REGION.api.aws/v1/organizations/external_keys/$EXTERNAL_KEY_ID \
    -H 'Content-Type: application/json' \
    -H 'anthropic-version: 2026-10-21' \
    --aws-sigv4 "aws:amz:$AWS_REGION:aws-external-anthropic" \
    --user "$AWS_ACCESS_KEY_ID:$AWS_SECRET_ACCESS_KEY" \
    -H "x-amz-security-token: $AWS_SESSION_TOKEN" \
    -H "anthropic-workspace-id: $ANTHROPIC_AWS_WORKSPACE_ID" \
    -d '{}'
```

### Example (Google Cloud, Anthropic managed)

```bash
curl https://claude.googleapis.com/v1/projects/$ANTHROPIC_GOOGLE_CLOUD_PROJECT/locations/global/claudeOrganization/invoke/v1/organizations/external_keys/$EXTERNAL_KEY_ID \
    -H 'Content-Type: application/json' \
    -H 'anthropic-version: 2026-10-21' \
    -H "Authorization: Bearer $(gcloud auth application-default print-access-token)" \
    -d '{}'
```

## Delete External Key

**DELETE** `/v1/organizations/external_keys/{external_key_id}`

Delete an external key config.

The request is rejected if any workspace still references this config.
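
A cleanup script might fetch the config first and delete it only when `attachment.type` is `unattached`. This is a minimal sketch: `delete_if_unattached` is a hypothetical name, and the string match assumes `type` is the first field inside `attachment`, as in the sample responses.

```bash
# Hypothetical helper: deletes a config only if it is currently unattached.
delete_if_unattached() {
  url="https://api.anthropic.com/v1/organizations/external_keys/$1"
  key=$(curl -sS --fail "$url" \
      -H 'anthropic-version: 2026-10-21' \
      -H "Authorization: Bearer $ANTHROPIC_API_KEY") || return 1
  # Strip whitespace so the match works on both compact and pretty-printed JSON.
  # Assumption: "type" is the first field inside "attachment".
  if printf '%s' "$key" | tr -d '[:space:]' | grep -qF '"attachment":{"type":"unattached"'; then
    curl -sS --fail -X DELETE "$url" \
        -H 'anthropic-version: 2026-10-21' \
        -H "Authorization: Bearer $ANTHROPIC_API_KEY"
  else
    echo "skipped: $1 is still attached" >&2
    return 1
  fi
}
```

The check only avoids a predictable rejection. A workspace could attach between the two calls, so the server's answer to the `DELETE` remains the source of truth.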

### Path parameters

- `external_key_id: string`

  ID of the External Key.

  maxLength: 2048

### Headers

- `"anthropic-version": optional string`

  The version of the Claude API you want to use.

  Read more about [versioning and our version history](https://platform.claude.com/docs/en/api/versioning?sdk=http).

### Returns

- `type: "external_key_deleted"`

  default: external_key_deleted

- `external_key_id: string`

  ID of the deleted External Key.

- `id: string`

  **Deprecated**: Use `external_key_id` instead; `id` always has the same value.

  ID of the deleted External Key.

### Errors

Any method can also return the general [HTTP errors](https://platform.claude.com/docs/en/api/errors?sdk=http).

Each code below is the value of `error.details.error_code` in the response body.

- `external_key_in_workspace_policy` (HTTP status 400)

  The External Key can't be deleted or reconfigured while the organization's Workspace Policy lists it as an allowed key.

- `sandbox_egress_restricted` (HTTP status 403)

  The request came from a Claude sandbox with restricted network access, which is not allowed to make this request. Send it from outside the sandbox, or from a sandbox with unrestricted network access.

### Example

```bash
curl https://api.anthropic.com/v1/organizations/external_keys/$EXTERNAL_KEY_ID \
    -X DELETE \
    -H 'anthropic-version: 2026-10-21' \
    -H "Authorization: Bearer $ANTHROPIC_API_KEY"
```

#### Response (200)

```json
{
  "id": "ekey_01AbCdEfGhIjKlMnOpQrStUv",
  "external_key_id": "ekey_01AbCdEfGhIjKlMnOpQrStUv",
  "type": "external_key_deleted"
}
```

### Example (Claude Platform on AWS)

```bash
curl https://aws-external-anthropic.$AWS_REGION.api.aws/v1/organizations/external_keys/$EXTERNAL_KEY_ID \
    -X DELETE \
    -H 'anthropic-version: 2026-10-21' \
    --aws-sigv4 "aws:amz:$AWS_REGION:aws-external-anthropic" \
    --user "$AWS_ACCESS_KEY_ID:$AWS_SECRET_ACCESS_KEY" \
    -H "x-amz-security-token: $AWS_SESSION_TOKEN" \
    -H "anthropic-workspace-id: $ANTHROPIC_AWS_WORKSPACE_ID"
```

### Example (Google Cloud, Anthropic managed)

```bash
curl https://claude.googleapis.com/v1/projects/$ANTHROPIC_GOOGLE_CLOUD_PROJECT/locations/global/claudeOrganization/invoke/v1/organizations/external_keys/$EXTERNAL_KEY_ID \
    -X DELETE \
    -H 'anthropic-version: 2026-10-21' \
    -H "Authorization: Bearer $(gcloud auth application-default print-access-token)"
```

## Validate External Key

**POST** `/v1/organizations/external_keys/{external_key_id}/validate`

Validate an external key config against the customer's KMS.

Anthropic performs an encrypt/decrypt roundtrip against the configured
KMS key and waits up to 30 seconds for the result. The response's `status`
field is `success` if the roundtrip succeeded, or `failure` with an `error`
message if it failed or timed out.
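
Because a failed roundtrip is reported in the body of a 200 response, a script needs to read `status` rather than rely on the HTTP code. In this sketch, `validate_external_key` is a hypothetical name and the 45-second client timeout is an arbitrary margin above the server's 30-second wait.

```bash
# Hypothetical helper: returns 0 on success, 1 on a failed roundtrip, 2 on a request error.
validate_external_key() {
  # Assumption: 45 s leaves enough margin over the 30 s server-side wait.
  response=$(curl -sS --fail --max-time 45 -X POST \
      "https://api.anthropic.com/v1/organizations/external_keys/$1/validate" \
      -H 'Content-Length: 0' \
      -H 'anthropic-version: 2026-10-21' \
      -H "Authorization: Bearer $ANTHROPIC_API_KEY") || return 2
  # Extract the status field from the JSON body.
  result=$(printf '%s\n' "$response" |
    sed -n 's/.*"status"[[:space:]]*:[[:space:]]*"\([^"]*\)".*/\1/p')
  if [ "$result" = success ]; then
    echo "validation succeeded"
  else
    echo "validation failed: $response" >&2
    return 1
  fi
}
```

For example, `validate_external_key "$EXTERNAL_KEY_ID"` can gate a later step such as attaching the key to a workspace.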

### Path parameters

- `external_key_id: string`

  ID of the External Key.

  maxLength: 2048

### Headers

- `"anthropic-version": optional string`

  The version of the Claude API you want to use.

  Read more about [versioning and our version history](https://platform.claude.com/docs/en/api/versioning?sdk=http).

### Returns

- `type: "external_key_validation"`

  default: external_key_validation

- `error: string or null`

  Error message when `status` is `failure`. Null otherwise.

- `status: "failure" or "success"`

  `success`: the encrypt/decrypt roundtrip succeeded. `failure`: the roundtrip failed or timed out; see `error`.

  - `"failure"`

  - `"success"`

### Errors

Any method can also return the general [HTTP errors](https://platform.claude.com/docs/en/api/errors?sdk=http).

Each code below is the value of `error.details.error_code` in the response body.

- `sandbox_egress_restricted` (HTTP status 403)

  The request came from a Claude sandbox with restricted network access, which is not allowed to make this request. Send it from outside the sandbox, or from a sandbox with unrestricted network access.

### Example

```bash
curl https://api.anthropic.com/v1/organizations/external_keys/$EXTERNAL_KEY_ID/validate \
    -X POST \
    -H 'Content-Length: 0' \
    -H 'anthropic-version: 2026-10-21' \
    -H "Authorization: Bearer $ANTHROPIC_API_KEY"
```

#### Response (200)

```json
{
  "error": "error",
  "status": "failure",
  "type": "external_key_validation"
}
```

### Example (Google Cloud, Anthropic managed)

```bash
curl https://claude.googleapis.com/v1/projects/$ANTHROPIC_GOOGLE_CLOUD_PROJECT/locations/global/claudeOrganization/invoke/v1/organizations/external_keys/$EXTERNAL_KEY_ID/validate \
    -X POST \
    -H 'Content-Length: 0' \
    -H 'anthropic-version: 2026-10-21' \
    -H "Authorization: Bearer $(gcloud auth application-default print-access-token)"
```

## Domain types

### AWS External Key Config

- `AWSExternalKeyConfig object`

  - `type: "aws"`

  - `kms_arn: string`

    Full ARN of the AWS KMS key. On Claude Platform on AWS, alias ARNs are rejected, and your organization's own key must be a single-Region key.

    maxLength: 2048

  - `region: optional string or null`

    AWS region. Derived from `kms_arn` if omitted.

  - `role_arn: optional string or null`

    **Deprecated**: Leave this field out.

    IAM role ARN. This field is ignored.
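
A minimal sketch of building this object for your organization's own key, with the Claude Platform on AWS restrictions checked up front. It assumes the standard ARN layout (`arn:partition:kms:region:account:key/id`) and that multi-Region key IDs start with `mrk-`; the function names and the sample ARN are hypothetical, and `kms_region` only illustrates where the region sits in the ARN, not how the API derives it.

```bash
# Hypothetical helper: the region is the fourth colon-separated ARN field.
kms_region() {
  printf '%s\n' "$1" | cut -d: -f4
}

# Hypothetical helper: print an AWSExternalKeyConfig object for a key ARN.
# The two checks mirror the Claude Platform on AWS restrictions on your organization's own key.
aws_provider_config() {
  case "$1" in
    arn:*:kms:*:alias/*)
      echo "alias ARNs are rejected; pass the key ARN" >&2
      return 1 ;;
    arn:*:kms:*:key/mrk-*)
      # Assumption: multi-Region key IDs carry the mrk- prefix.
      echo "your organization's own key must be a single-Region key" >&2
      return 1 ;;
  esac
  # region is omitted (derived from kms_arn); role_arn is deprecated and left out.
  printf '{"type":"aws","kms_arn":"%s"}\n' "$1"
}

# Placeholder ARN, not a real key.
arn='arn:aws:kms:us-east-2:111122223333:key/1234abcd-12ab-34cd-56ef-1234567890ab'
kms_region "$arn"            # prints us-east-2
aws_provider_config "$arn"
```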

### Azure External Key Config

- `AzureExternalKeyConfig object`

  - `type: "azure"`

  - `key_name: string`

    Name of the key within the vault.

  - `tenant_id: string`

    Azure AD tenant ID.

  - `vault_uri: string`

    Key Vault data-plane URI: `https://{vault-name}.vault.azure.net` or `https://{hsm-name}.managedhsm.azure.net`.

  - `client_id: optional string or null`

    Azure AD application (client) ID. Omit to use Anthropic's multitenant app. Provide only if using a single-tenant app registration in the customer's directory.

### Azure External Key Config Param

- `AzureExternalKeyConfigParam object`

  Azure Key Vault provider configuration.

  - `type: "azure"`

  - `key_name: string`

    Name of the key within the vault.

  - `tenant_id: string`

    Azure AD tenant ID.

  - `vault_uri: string`

    Key Vault data-plane URI: `https://{vault-name}.vault.azure.net` or `https://{hsm-name}.managedhsm.azure.net`.

  - `client_id: optional string or null`

    Azure AD application (client) ID. Omit to use Anthropic's multitenant app. Provide only if using a single-tenant app registration in the customer's directory.
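
A minimal sketch of the two `client_id` cases: omitted for Anthropic's multitenant app, included for a single-tenant app registration. The function name and all sample values are hypothetical, and the sketch assumes its arguments contain no characters that need JSON escaping.

```bash
# Hypothetical helper: print an AzureExternalKeyConfigParam object.
# Arguments: vault_uri key_name tenant_id [client_id]
# Assumption: no argument contains quotes or backslashes.
azure_provider_config() {
  base=$(printf '"type":"azure","vault_uri":"%s","key_name":"%s","tenant_id":"%s"' \
    "$1" "$2" "$3")
  if [ -n "${4:-}" ]; then
    # Single-tenant app registration: send its client ID.
    printf '{%s,"client_id":"%s"}\n' "$base" "$4"
  else
    # No client_id: Anthropic's multitenant app is used.
    printf '{%s}\n' "$base"
  fi
}

# Placeholder values, not real resources.
azure_provider_config 'https://example-vault.vault.azure.net' example-key example-tenant-id
azure_provider_config 'https://example-hsm.managedhsm.azure.net' example-key example-tenant-id example-client-id
```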

### External Key

- `ExternalKey object`

  Customer-managed encryption key (CMEK) external key config belonging to the caller's organization.

  Configs are organization-scoped, and workspaces attach to them. Once any
  workspace references a config, its provider fields become effectively immutable,
  because existing encrypted data needs the config for decryption.

  - `type: "external_key"`

    default: external_key

  - `id: string`

    Identifier of the external key config: a tagged ID prefixed `ekey_`, or, on Claude Platform on AWS, an AWS KMS key's ARN.

  - `attachment: ExternalKeyAttachedAttachment or ExternalKeyUnattachedAttachment`

    Whether any workspace uses this config to encrypt its data. Live and archived workspaces count (an archived workspace's data remains encrypted under the config); deleted workspaces do not. Only an `attached` config is used by the encryption path; an `unattached` config is inert and can be deleted.

    - `ExternalKeyAttachedAttachment object`

      - `type: "attached"`

        default: attached

    - `ExternalKeyUnattachedAttachment object`

      - `type: "unattached"`

        default: unattached

  - `created_at: string`

    format: date-time

  - `display_name: string or null`

    Human-friendly display name. Null if none was set.

  - `geo: string`

    Data residency geo. Selects the region this key is used in.

  - `provider_config: AWSExternalKeyConfig or GCPExternalKeyConfig or AzureExternalKeyConfig`

    KMS provider identity and auth coordinates.

    - `AWSExternalKeyConfig object`

      - `type: "aws"`

      - `kms_arn: string`

        Full ARN of the AWS KMS key. On Claude Platform on AWS, alias ARNs are rejected, and your organization's own key must be a single-Region key.

        maxLength: 2048

      - `region: optional string or null`

        AWS region. Derived from `kms_arn` if omitted.

      - `role_arn: optional string or null`

        **Deprecated**: Leave this field out.

        IAM role ARN. This field is ignored.

    - `GCPExternalKeyConfig object`

      - `type: "gcp"`

      - `key_name: string`

        Full resource name of the Cloud KMS key.

    - `AzureExternalKeyConfig object`

      - `type: "azure"`

      - `key_name: string`

        Name of the key within the vault.

      - `tenant_id: string`

        Azure AD tenant ID.

      - `vault_uri: string`

        Key Vault data-plane URI: `https://{vault-name}.vault.azure.net` or `https://{hsm-name}.managedhsm.azure.net`.

      - `client_id: optional string or null`

        Azure AD application (client) ID. Omit to use Anthropic's multitenant app. Provide only if using a single-tenant app registration in the customer's directory.

  - `updated_at: string`

    format: date-time

  - `user_profile_id: string or null`

    ID of the user profile the key is bound to, or null if the key is not bound to one. A bound key can be attached only to a Workspace that has the same user profile. An unbound key can be attached only to a Workspace that has no user profile.
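
The `attachment` and `user_profile_id` rules can be sketched as client-side checks. Both functions and the sample values are hypothetical; the sketch assumes an empty string stands in for a null user profile and that `attachment` holds only its `type` field.

```bash
# Hypothetical helper: print attachment.type from an ExternalKey object on stdin.
# Assumption: "type" is the first (and only) field inside "attachment".
attachment_type() {
  tr -d '\n' |
    sed -n 's/.*"attachment"[[:space:]]*:[[:space:]]*{[[:space:]]*"type"[[:space:]]*:[[:space:]]*"\([^"]*\)".*/\1/p'
}

# Hypothetical helper: succeed when the key's and the Workspace's user profiles match.
# Assumption: "" represents null, so one equality test covers both the
# "same user profile" and the "neither has a user profile" cases.
profiles_match() {
  [ "$1" = "$2" ]
}

# Sample object, trimmed to the fields used here.
key='{"type":"external_key","attachment":{"type":"unattached"}}'
printf '%s\n' "$key" | attachment_type                       # prints unattached
if profiles_match "" ""; then echo "can attach"; fi          # prints can attach
```

An `unattached` result does not guarantee that a delete succeeds: the request is still refused while the organization's Workspace Policy lists the key as allowed.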

### External Key Attached Attachment

- `ExternalKeyAttachedAttachment object`

  - `type: "attached"`

    default: attached

### External Key Changed Error Details

- `ExternalKeyChangedErrorDetails object`

  - `error_code: "external_key_changed"`

### External Key In Workspace Policy Error Details

- `ExternalKeyInWorkspacePolicyErrorDetails object`

  - `error_code: "external_key_in_workspace_policy"`

### External Key Unattached Attachment

- `ExternalKeyUnattachedAttachment object`

  - `type: "unattached"`

    default: unattached

### External Key Validation Failed Error Details

- `ExternalKeyValidationFailedErrorDetails object`

  - `error_code: "external_key_validation_failed"`

### External Key Validation Timed Out Error Details

- `ExternalKeyValidationTimedOutErrorDetails object`

  - `error_code: "external_key_validation_timed_out"`

### GCP External Key Config

- `GCPExternalKeyConfig object`

  - `type: "gcp"`

  - `key_name: string`

    Full resource name of the Cloud KMS key.
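
A minimal sketch of assembling `key_name`, assuming the standard Cloud KMS key resource name layout (`projects/{project}/locations/{location}/keyRings/{key-ring}/cryptoKeys/{key}`). The function name and sample values are hypothetical.

```bash
# Hypothetical helper: print a GCPExternalKeyConfig object.
# Arguments: project location key_ring key
# Assumption: key_name follows the standard Cloud KMS key resource name layout.
gcp_provider_config() {
  key_name="projects/$1/locations/$2/keyRings/$3/cryptoKeys/$4"
  printf '{"type":"gcp","key_name":"%s"}\n' "$key_name"
}

# Placeholder values, not real resources.
gcp_provider_config example-project us example-ring example-key
```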

### External Key Delete Response

- `ExternalKeyDeleteResponse object`

  - `type: "external_key_deleted"`

    default: external_key_deleted

  - `external_key_id: string`

    ID of the deleted External Key.

  - `id: string`

    **Deprecated**: Use `external_key_id` instead; `id` always has the same value.

    ID of the deleted External Key.

### External Key Validate Response

- `ExternalKeyValidateResponse object`

  Result of a validation roundtrip against the customer's KMS.

  Returned with HTTP 200 for both outcomes, because the operation itself
  completed; `status` says whether the key works.

  - `type: "external_key_validation"`

    default: external_key_validation

  - `error: string or null`

    Error message when `status` is `failure`. Null otherwise.

  - `status: "failure" or "success"`

    `success` if the encrypt/decrypt roundtrip succeeded. `failure` if the roundtrip failed or timed out; see `error`.

    - `"failure"`

    - `"success"`

## Errors

### external_key_in_workspace_policy

HTTP status 400

- `error_code: "external_key_in_workspace_policy"`

  The External Key can't be deleted or reconfigured while the organization's Workspace Policy lists it as an allowed key.

  - `details: ExternalKeyInWorkspacePolicyErrorDetails`

    - `error_code: "external_key_in_workspace_policy"`

### external_key_validation_failed

HTTP status 400

- `error_code: "external_key_validation_failed"`

  The External Key failed Anthropic's validation, so the request was refused. The error message gives the reason when one is available.

  - `details: ExternalKeyValidationFailedErrorDetails`

    - `error_code: "external_key_validation_failed"`

### external_key_validation_timed_out

HTTP status 400

- `error_code: "external_key_validation_timed_out"`

  Anthropic's validation of the External Key did not finish in time, so the request was refused. Wait a moment, then send the request again.

  - `details: ExternalKeyValidationTimedOutErrorDetails`

    - `error_code: "external_key_validation_timed_out"`

### external_key_changed

HTTP status 409

- `error_code: "external_key_changed"`

  The External Key changed while the request was validating it. Send the request again.

  - `details: ExternalKeyChangedErrorDetails`

    - `error_code: "external_key_changed"`
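
Three of the four codes above share HTTP status 400, so the status alone does not say whether a retry can help. A minimal sketch of branching on `error_code` instead; the `next_action` function and its action labels are hypothetical, and treating the policy and validation failures as non-retryable is an assumption drawn from their descriptions.

```bash
# Hypothetical helper: map an error_code value to a suggested next step.
next_action() {
  case "$1" in
    external_key_changed)
      echo "retry" ;;               # 409: send the request again
    external_key_validation_timed_out)
      echo "wait-then-retry" ;;     # 400: wait a moment, then send it again
    external_key_validation_failed)
      echo "fix-key" ;;             # 400: assumption, read the message and fix the key first
    external_key_in_workspace_policy)
      echo "fix-policy" ;;          # 400: assumption, the policy must stop listing the key
    *)
      echo "unknown" ;;             # fall back to general HTTP error handling
  esac
}

next_action external_key_changed    # prints retry
```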