---
title: Federation
url: https://platform.claude.com/docs/en/api/organization/federation
---

# Federation

## Federation › Issuers

### Create Federation Issuer

**POST** `/v1/organizations/federation_issuers`

**Requires an OAuth access token with the `org:admin` scope**, from `ant auth login --scope org:admin` or a workload identity federation rule; Admin API keys are not accepted. See [Manage WIF with the Admin API](https://platform.claude.com/docs/en/manage-claude/wif-admin-api?sdk=http).

Register an OIDC issuer that Anthropic will trust for workload identity
federation in your organization.

The `jwks` field controls how the issuer's signing keys are obtained. It
takes one of three shapes, selected by `type`:

- `discovery`: resolve keys through OIDC discovery.
- `explicit_url`: fetch keys from a fixed JWKS URL.
- `inline`: provide a static key set.

When `jwks.type` is `discovery` and no `discovery_base` is set, the issuer
URL must be publicly reachable over HTTPS so Anthropic can fetch the
discovery document. For `explicit_url` and `inline`, the issuer URL is only
matched against the JWT's `iss` claim and is not fetched.
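
The following sketch shows what a request body might look like for each `jwks` shape. The helper names (`issuer_body`, `create_issuer`), the `idp.example.com` URLs, and the JWK values are all placeholders for illustration; substitute your own.

```bash
# Hypothetical helper: print a create-issuer request body for one jwks type.
# The example.com URLs, the issuer name, and the JWK values are placeholders.
issuer_body() {
  case "$1" in
    discovery)
      # No discovery_base, so issuer_url must be publicly reachable over HTTPS.
      jwks='{"type": "discovery"}' ;;
    explicit_url)
      # Keys come from a fixed URL; issuer_url is only compared to `iss`.
      jwks='{"type": "explicit_url", "url": "https://idp.example.com/keys.json"}' ;;
    inline)
      # Static key set; replace the placeholder modulus with a real public key.
      jwks='{"type": "inline", "keys": [{"kty": "RSA", "kid": "example-key", "n": "REPLACE_WITH_MODULUS", "e": "AQAB"}]}' ;;
    *)
      echo "unknown jwks type: $1" >&2
      return 1 ;;
  esac
  printf '{"issuer_url": "https://idp.example.com", "name": "example-idp", "jwks": %s}\n' "$jwks"
}

# Hypothetical helper: send the body to the create endpoint.
# ANTHROPIC_AUTH_TOKEN holds an org:admin OAuth access token.
create_issuer() {
  body=$(issuer_body "$1") || return 1
  curl -sS https://api.anthropic.com/v1/organizations/federation_issuers \
      -H 'Content-Type: application/json' \
      -H 'anthropic-version: 2026-10-21' \
      -H "Authorization: Bearer $ANTHROPIC_AUTH_TOKEN" \
      -d "$body"
}

# Usage: create_issuer explicit_url
```

`inline` is the only mode with no network fetch, so it may suit an issuer whose keys Anthropic cannot reach; the trade-off is that you update the key set yourself when keys rotate.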

#### Headers

- `"anthropic-version": optional string`

  The version of the Claude API you want to use.

  See [API versioning](https://platform.claude.com/docs/en/api/versioning?sdk=http) for details and the version history.

#### Body parameters

- `issuer_url: string`

  The `iss` claim value to match against.

  minLength: 1

- `name: string`

  Slug identifier (lowercase, digits, hyphens). Unique within the organization; a duplicate name returns 409.

  minLength: 1, maxLength: 255

- `check_jti: optional boolean or null`

  Whether the jwt-bearer exchange enforces JTI single-use (replay protection) for tokens from this issuer. Defaults to true. Applies only to assertions carrying a `jti` claim; tokens without one are accepted without single-use enforcement.

- `jwks: optional JWKSDiscovery or JWKSExplicitURL or JWKSInline`

  How signing keys are obtained. Defaults to OIDC discovery.

  - `JWKSDiscovery object`

    JWKS via the issuer's OIDC discovery document.

    - `type: "discovery"`

    - `ca_cert_pem: optional string or null`

      Optional custom CA (PEM) for TLS verification of the JWKS fetch.

      maxLength: 8192

    - `discovery_base: optional string or null`

      Set when the discovery URL differs from `issuer_url`.

  - `JWKSExplicitURL object`

    JWKS fetched from a fixed endpoint.

    - `type: "explicit_url"`

    - `url: string`

      JWKS endpoint.

      minLength: 1

    - `ca_cert_pem: optional string or null`

      Optional custom CA (PEM) for TLS verification of the JWKS fetch.

      maxLength: 8192

  - `JWKSInline object`

    JWKS supplied directly; no network fetch.

    - `type: "inline"`

    - `keys: array of map[unknown]`

      Inline JWK objects.

      minItems: 1

- `max_jwt_lifetime_seconds: optional number or null`

  Maximum allowed iat→exp spread for assertions from this issuer (1-176400 seconds, i.e. up to 49h). Defaults to 3600 (1h). Assertions must carry both `iat` and `exp`; a missing `iat` is rejected.

  minimum: 1, maximum: 176400
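
To pick a value for `max_jwt_lifetime_seconds`, it can help to compare it with the `iat` and `exp` claims your IdP actually issues. This is a minimal local sketch of that check, not the server's validation logic; the `lifetime_ok` name is hypothetical, and treating the limit as inclusive is an assumption.

```bash
# Hypothetical helper: lifetime_ok IAT EXP [MAX_SECONDS]
# Succeeds when both claims are present and exp - iat fits within the limit.
lifetime_ok() {
  iat=$1
  exp=$2
  max=${3:-3600}  # 3600 is the documented default
  # Both claims are required.
  [ -n "$iat" ] && [ -n "$exp" ] || return 1
  # Assumption: a lifetime exactly equal to the limit is allowed.
  [ $((exp - iat)) -le "$max" ]
}

# A two-hour token exceeds the default limit but fits a 7200-second limit.
lifetime_ok 1700000000 1700007200 || echo "exceeds the default limit"
lifetime_ok 1700000000 1700007200 7200 && echo "fits a 7200-second limit"
```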

#### Returns

- `FederationIssuer object`

  Registered external OIDC identity provider.

  Records an external IdP the organization trusts for the RFC 7523
  jwt-bearer grant. The `issuer_url` must match the JWT `iss` claim exactly.

  - `type: "federation_issuer"`

    default: federation_issuer

  - `id: string`

    Tagged ID of the federation issuer.

  - `archived_at: string or null`

    If set, all rules referencing this issuer reject token exchange.

    format: date-time

  - `archived_by_actor_id: string or null`

    Tagged ID (`user_`/`svac_`) of the actor that archived this issuer.

  - `check_jti: boolean`

    Whether the jwt-bearer exchange enforces JTI single-use (replay protection) for tokens from this issuer. Applies only to assertions carrying a `jti` claim; tokens without one are accepted without single-use enforcement.

  - `created_at: string`

    When this issuer was created.

    format: date-time

  - `created_by_actor_id: string or null`

    Tagged ID (`user_`/`svac_`) of the actor that created this issuer.

  - `issuer_url: string`

    The `iss` claim value. Incoming JWTs must match exactly.

  - `jwks: JWKSDiscovery or JWKSExplicitURL or JWKSInline`

    How signing keys are obtained for signature verification.

    - `JWKSDiscovery object`

      JWKS via the issuer's OIDC discovery document.

      - `type: "discovery"`

      - `ca_cert_pem: optional string or null`

        Optional custom CA (PEM) for TLS verification of the JWKS fetch.

        maxLength: 8192

      - `discovery_base: optional string or null`

        Set when the discovery URL differs from `issuer_url`.

    - `JWKSExplicitURL object`

      JWKS fetched from a fixed endpoint.

      - `type: "explicit_url"`

      - `url: string`

        JWKS endpoint.

        minLength: 1

      - `ca_cert_pem: optional string or null`

        Optional custom CA (PEM) for TLS verification of the JWKS fetch.

        maxLength: 8192

    - `JWKSInline object`

      JWKS supplied directly; no network fetch.

      - `type: "inline"`

      - `keys: array of map[unknown]`

        Inline JWK objects.

        minItems: 1

  - `jwks_polling_disabled_at: string or null`

    If set, Anthropic's JWKS poller has paused polling for this issuer after repeated fetch failures. Re-enable by sending `jwks_polling_disabled: false` via the issuer update endpoint (POST) once the upstream JWKS endpoint is fixed. You may need a Console session for this if the issuer backs a rule with any scope other than `workspace:developer` or `workspace:inference`. See [Permissions and constraints](https://platform.claude.com/docs/en/manage-claude/wif-admin-api?sdk=http#permissions-and-constraints).

    format: date-time

  - `max_jwt_lifetime_seconds: number`

    Maximum allowed iat→exp spread for assertions from this issuer (1-176400 seconds, i.e. up to 49h). Assertions must carry both `iat` and `exp`; a missing `iat` is rejected.

  - `name: string`

    Admin-chosen slug identifier.

  - `poll_status: FederationIssuerPollStatus or null`

    Live state of Anthropic's JWKS polling for this issuer. Populated on both single-issuer retrieval and list responses, including archived issuers. Typically null for inline-key issuers (no polling), or when poll status is temporarily unavailable or polling has not started yet.

    - `consecutive_failures: number`

      Consecutive fetch failures since the last success.

    - `last_fetched_at: string or null`

      When the last successful fetch completed.

      format: date-time

    - `next_poll_at: string or null`

      When the next fetch is scheduled. Null if paused.

      format: date-time

  - `updated_at: string`

    When this issuer was last updated.

    format: date-time

  - `updated_by_actor_id: string or null`

    Tagged ID (`user_`/`svac_`) of the actor that last updated this issuer.
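
Because `issuer_url` must equal the `iss` claim exactly, a small difference such as a trailing slash is enough to break the match. The sketch below decodes a sample token's payload so you can compare the two strings. The helper names are hypothetical, the `sed` extraction assumes a simple unescaped `iss` string, and the signature is not verified.

```bash
# Hypothetical helper: print the `iss` claim of a JWT (no signature check).
jwt_iss() {
  # The payload is the second dot-separated segment, encoded as base64url.
  payload=$(printf '%s' "$1" | cut -d. -f2 | tr '_-' '/+')
  # Restore the padding that base64url omits.
  case $(( ${#payload} % 4 )) in
    2) payload="$payload==" ;;
    3) payload="$payload=" ;;
  esac
  # Assumption: `iss` is a plain string with no escaped characters.
  printf '%s' "$payload" | base64 -d | sed -n 's/.*"iss" *: *"\([^"]*\)".*/\1/p'
}

# Hypothetical helper: iss_matches TOKEN ISSUER_URL (exact string comparison).
iss_matches() {
  [ "$(jwt_iss "$1")" = "$2" ]
}

# Usage: iss_matches "$SAMPLE_JWT" https://token.actions.githubusercontent.com
```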

#### Errors

Any method can also return the general [HTTP errors](https://platform.claude.com/docs/en/api/errors?sdk=http).

Each code below is the value of `error.details.error_code` in the response body.

- `sandbox_egress_restricted` (HTTP status 403)

  The request came from a Claude sandbox with restricted network access, and such sandboxes cannot make this request. Send it from outside the sandbox, or from a sandbox with unrestricted network access.
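
One way a script might branch on these failures is to combine the HTTP status with `error.details.error_code`. The helper names and the messages are assumptions, and the `sed` pattern is a shortcut for a real JSON parser.

```bash
# Hypothetical helper: explain_failure HTTP_STATUS RESPONSE_BODY
explain_failure() {
  # Assumption: "error_code" appears only under error.details.
  code=$(printf '%s\n' "$2" | sed -n 's/.*"error_code" *: *"\([^"]*\)".*/\1/p')
  case "$1:$code" in
    403:sandbox_egress_restricted) echo "resend from outside the restricted sandbox" ;;
    409:*) echo "issuer name already in use" ;;
    *) echo "unexpected status $1; see the general HTTP errors" ;;
  esac
}

# Hypothetical helper: POST a JSON body and report any failure on stderr.
# ANTHROPIC_AUTH_TOKEN holds an org:admin OAuth access token.
post_issuer() {
  # -w appends the status code as the last line of output.
  resp=$(curl -sS -w '\n%{http_code}' \
      https://api.anthropic.com/v1/organizations/federation_issuers \
      -H 'Content-Type: application/json' \
      -H 'anthropic-version: 2026-10-21' \
      -H "Authorization: Bearer $ANTHROPIC_AUTH_TOKEN" \
      -d "$1") || return 1
  http_status=$(printf '%s\n' "$resp" | tail -n 1)
  body=$(printf '%s\n' "$resp" | sed '$d')
  if [ "$http_status" = 200 ]; then
    printf '%s\n' "$body"
  else
    explain_failure "$http_status" "$body" >&2
    return 1
  fi
}
```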

#### Example

```bash
curl https://api.anthropic.com/v1/organizations/federation_issuers \
    -H 'Content-Type: application/json' \
    -H 'anthropic-version: 2026-10-21' \
    -H "Authorization: Bearer $ANTHROPIC_API_KEY" \
    -d '{
          "issuer_url": "https://token.actions.githubusercontent.com",
          "name": "github-actions"
        }'
```

##### Response (200)

```json
{
  "id": "fdis_01SDCCSbTxrXDpWc1phhtcfK",
  "archived_at": "2019-12-27T18:11:19.117Z",
  "archived_by_actor_id": "archived_by_actor_id",
  "check_jti": true,
  "created_at": "2024-10-30T23:58:27.427722Z",
  "created_by_actor_id": "created_by_actor_id",
  "issuer_url": "https://token.actions.githubusercontent.com",
  "jwks": {
    "type": "discovery",
    "ca_cert_pem": "ca_cert_pem",
    "discovery_base": "discovery_base"
  },
  "jwks_polling_disabled_at": "2019-12-27T18:11:19.117Z",
  "max_jwt_lifetime_seconds": 0,
  "name": "github-actions",
  "poll_status": {
    "consecutive_failures": 0,
    "last_fetched_at": "2019-12-27T18:11:19.117Z",
    "next_poll_at": "2019-12-27T18:11:19.117Z"
  },
  "type": "federation_issuer",
  "updated_at": "2024-10-30T23:58:27.427722Z",
  "updated_by_actor_id": "updated_by_actor_id"
}
```

### List Federation Issuers

**GET** `/v1/organizations/federation_issuers`

**Requires an OAuth access token with the `org:admin` scope**, from `ant auth login --scope org:admin` or a workload identity federation rule; Admin API keys are not accepted. See [Manage WIF with the Admin API](https://platform.claude.com/docs/en/manage-claude/wif-admin-api?sdk=http).

List federation issuers in your organization.

Archived issuers are excluded unless `include_archived=true`.

#### Query parameters

- `include_archived: optional boolean`

  Include archived resources. Defaults to false.

  default: false

- `limit: optional number`

  Number of results per page.

  default: 20, minimum: 1, maximum: 100

- `page: optional string`

  Opaque cursor from a previous response's `next_page`.
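
A minimal pagination sketch: request a page, pass its `next_page` back as `page`, and stop when the cursor is null. The `list_all_issuers` name is an assumption, and the `sed` pattern stands in for a real JSON parser.

```bash
# Hypothetical helper: print every page of issuers, including archived ones.
# ANTHROPIC_AUTH_TOKEN holds an org:admin OAuth access token.
list_all_issuers() {
  page=''
  while :; do
    # Send the cursor only after the first page; URL-encode it because it is opaque.
    if [ -n "$page" ]; then
      set -- --data-urlencode "page=$page"
    else
      set --
    fi
    # -G turns the data arguments into GET query parameters.
    resp=$(curl -sS --fail -G \
        https://api.anthropic.com/v1/organizations/federation_issuers \
        -d limit=100 -d include_archived=true "$@" \
        -H 'anthropic-version: 2026-10-21' \
        -H "Authorization: Bearer $ANTHROPIC_AUTH_TOKEN") || return 1
    printf '%s\n' "$resp"
    # A null next_page does not match the quoted pattern, which ends the loop.
    page=$(printf '%s\n' "$resp" | sed -n 's/.*"next_page" *: *"\([^"]*\)".*/\1/p')
    [ -n "$page" ] || break
  done
}

# Usage: list_all_issuers
```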

#### Headers

- `"anthropic-version": optional string`

  The version of the Claude API you want to use.

  See [API versioning](https://platform.claude.com/docs/en/api/versioning?sdk=http) for details and the version history.

#### Returns

- `data: array of FederationIssuer`

  - `type: "federation_issuer"`

    default: federation_issuer

  - `id: string`

    Tagged ID of the federation issuer.

  - `archived_at: string or null`

    If set, all rules referencing this issuer reject token exchange.

    format: date-time

  - `archived_by_actor_id: string or null`

    Tagged ID (`user_`/`svac_`) of the actor that archived this issuer.

  - `check_jti: boolean`

    Whether the jwt-bearer exchange enforces JTI single-use (replay protection) for tokens from this issuer. Applies only to assertions carrying a `jti` claim; tokens without one are accepted without single-use enforcement.

  - `created_at: string`

    When this issuer was created.

    format: date-time

  - `created_by_actor_id: string or null`

    Tagged ID (`user_`/`svac_`) of the actor that created this issuer.

  - `issuer_url: string`

    The `iss` claim value. Incoming JWTs must match exactly.

  - `jwks: JWKSDiscovery or JWKSExplicitURL or JWKSInline`

    How signing keys are obtained for signature verification.

    - `JWKSDiscovery object`

      JWKS via the issuer's OIDC discovery document.

      - `type: "discovery"`

      - `ca_cert_pem: optional string or null`

        Optional custom CA (PEM) for TLS verification of the JWKS fetch.

        maxLength: 8192

      - `discovery_base: optional string or null`

        Set when the discovery URL differs from `issuer_url`.

    - `JWKSExplicitURL object`

      JWKS fetched from a fixed endpoint.

      - `type: "explicit_url"`

      - `url: string`

        JWKS endpoint.

        minLength: 1

      - `ca_cert_pem: optional string or null`

        Optional custom CA (PEM) for TLS verification of the JWKS fetch.

        maxLength: 8192

    - `JWKSInline object`

      JWKS supplied directly; no network fetch.

      - `type: "inline"`

      - `keys: array of map[unknown]`

        Inline JWK objects.

        minItems: 1

  - `jwks_polling_disabled_at: string or null`

    If set, Anthropic's JWKS poller has paused polling for this issuer after repeated fetch failures. Re-enable by sending `jwks_polling_disabled: false` via the issuer update endpoint (POST) once the upstream JWKS endpoint is fixed. You may need a Console session for this if the issuer backs a rule with any scope other than `workspace:developer` or `workspace:inference`. See [Permissions and constraints](https://platform.claude.com/docs/en/manage-claude/wif-admin-api?sdk=http#permissions-and-constraints).

    format: date-time

  - `max_jwt_lifetime_seconds: number`

    Maximum allowed iat→exp spread for assertions from this issuer (1-176400 seconds, i.e. up to 49h). Assertions must carry both `iat` and `exp`; a missing `iat` is rejected.

  - `name: string`

    Admin-chosen slug identifier.

  - `poll_status: FederationIssuerPollStatus or null`

    Live state of Anthropic's JWKS polling for this issuer. Populated on both single-issuer retrieval and list responses, including archived issuers. Typically null for inline-key issuers (no polling), or when poll status is temporarily unavailable or polling has not started yet.

    - `consecutive_failures: number`

      Consecutive fetch failures since the last success.

    - `last_fetched_at: string or null`

      When the last successful fetch completed.

      format: date-time

    - `next_poll_at: string or null`

      When the next fetch is scheduled. Null if paused.

      format: date-time

  - `updated_at: string`

    When this issuer was last updated.

    format: date-time

  - `updated_by_actor_id: string or null`

    Tagged ID (`user_`/`svac_`) of the actor that last updated this issuer.

- `next_page: string or null`

  Opaque cursor for the next page, or null if there are no more results.

#### Example

```bash
curl https://api.anthropic.com/v1/organizations/federation_issuers \
    -H 'anthropic-version: 2026-10-21' \
    -H "Authorization: Bearer $ANTHROPIC_API_KEY"
```

##### Response (200)

```json
{
  "data": [
    {
      "id": "fdis_01SDCCSbTxrXDpWc1phhtcfK",
      "archived_at": "2019-12-27T18:11:19.117Z",
      "archived_by_actor_id": "archived_by_actor_id",
      "check_jti": true,
      "created_at": "2024-10-30T23:58:27.427722Z",
      "created_by_actor_id": "created_by_actor_id",
      "issuer_url": "https://token.actions.githubusercontent.com",
      "jwks": {
        "type": "discovery",
        "ca_cert_pem": "ca_cert_pem",
        "discovery_base": "discovery_base"
      },
      "jwks_polling_disabled_at": "2019-12-27T18:11:19.117Z",
      "max_jwt_lifetime_seconds": 0,
      "name": "github-actions",
      "poll_status": {
        "consecutive_failures": 0,
        "last_fetched_at": "2019-12-27T18:11:19.117Z",
        "next_poll_at": "2019-12-27T18:11:19.117Z"
      },
      "type": "federation_issuer",
      "updated_at": "2024-10-30T23:58:27.427722Z",
      "updated_by_actor_id": "updated_by_actor_id"
    }
  ],
  "next_page": "next_page"
}
```

### Get Federation Issuer

**GET** `/v1/organizations/federation_issuers/{federation_issuer_id}`

**Requires an OAuth access token with the `org:admin` scope**, from `ant auth login --scope org:admin` or a workload identity federation rule; Admin API keys are not accepted. See [Manage WIF with the Admin API](https://platform.claude.com/docs/en/manage-claude/wif-admin-api?sdk=http).

Retrieve a federation issuer by its ID (`fdis_...`).

#### Path parameters

- `federation_issuer_id: string`

  ID of the federation issuer.

#### Headers

- `"anthropic-version": optional string`

  The version of the Claude API you want to use.

  See [API versioning](https://platform.claude.com/docs/en/api/versioning?sdk=http) for details and the version history.

#### Returns

- `FederationIssuer object`

  Registered external OIDC identity provider.

  Records an external IdP the organization trusts for the RFC 7523
  jwt-bearer grant. The `issuer_url` must match the JWT `iss` claim exactly.

  - `type: "federation_issuer"`

    default: federation_issuer

  - `id: string`

    Tagged ID of the federation issuer.

  - `archived_at: string or null`

    If set, all rules referencing this issuer reject token exchange.

    format: date-time

  - `archived_by_actor_id: string or null`

    Tagged ID (`user_`/`svac_`) of the actor that archived this issuer.

  - `check_jti: boolean`

    Whether the jwt-bearer exchange enforces JTI single-use (replay protection) for tokens from this issuer. Applies only to assertions carrying a `jti` claim; tokens without one are accepted without single-use enforcement.

  - `created_at: string`

    When this issuer was created.

    format: date-time

  - `created_by_actor_id: string or null`

    Tagged ID (`user_`/`svac_`) of the actor that created this issuer.

  - `issuer_url: string`

    The `iss` claim value. Incoming JWTs must match exactly.

  - `jwks: JWKSDiscovery or JWKSExplicitURL or JWKSInline`

    How signing keys are obtained for signature verification.

    - `JWKSDiscovery object`

      JWKS via the issuer's OIDC discovery document.

      - `type: "discovery"`

      - `ca_cert_pem: optional string or null`

        Optional custom CA (PEM) for TLS verification of the JWKS fetch.

        maxLength: 8192

      - `discovery_base: optional string or null`

        Set when the discovery URL differs from `issuer_url`.

    - `JWKSExplicitURL object`

      JWKS fetched from a fixed endpoint.

      - `type: "explicit_url"`

      - `url: string`

        JWKS endpoint.

        minLength: 1

      - `ca_cert_pem: optional string or null`

        Optional custom CA (PEM) for TLS verification of the JWKS fetch.

        maxLength: 8192

    - `JWKSInline object`

      JWKS supplied directly; no network fetch.

      - `type: "inline"`

      - `keys: array of map[unknown]`

        Inline JWK objects.

        minItems: 1

  - `jwks_polling_disabled_at: string or null`

    If set, Anthropic's JWKS poller has paused polling for this issuer after repeated fetch failures. Re-enable by sending `jwks_polling_disabled: false` via the issuer update endpoint (POST) once the upstream JWKS endpoint is fixed. You may need a Console session for this if the issuer backs a rule with any scope other than `workspace:developer` or `workspace:inference`. See [Permissions and constraints](https://platform.claude.com/docs/en/manage-claude/wif-admin-api?sdk=http#permissions-and-constraints).

    format: date-time

  - `max_jwt_lifetime_seconds: number`

    Maximum allowed iat→exp spread for assertions from this issuer (1-176400 seconds, i.e. up to 49h). Assertions must carry both `iat` and `exp`; a missing `iat` is rejected.

  - `name: string`

    Admin-chosen slug identifier.

  - `poll_status: FederationIssuerPollStatus or null`

    Live state of Anthropic's JWKS polling for this issuer. Populated on both single-issuer retrieval and list responses, including archived issuers. Typically null for inline-key issuers (no polling), or when poll status is temporarily unavailable or polling has not started yet.

    - `consecutive_failures: number`

      Consecutive fetch failures since the last success.

    - `last_fetched_at: string or null`

      When the last successful fetch completed.

      format: date-time

    - `next_poll_at: string or null`

      When the next fetch is scheduled. Null if paused.

      format: date-time

  - `updated_at: string`

    When this issuer was last updated.

    format: date-time

  - `updated_by_actor_id: string or null`

    Tagged ID (`user_`/`svac_`) of the actor that last updated this issuer.
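
The `jwks_polling_disabled_at` and `poll_status` fields can be combined into a rough health check, sketched here. The `jwks_health` name and its output strings are assumptions, and the `sed` patterns stand in for a real JSON parser.

```bash
# Hypothetical helper: summarize JWKS polling for one issuer ID.
# ANTHROPIC_AUTH_TOKEN holds an org:admin OAuth access token.
jwks_health() {
  resp=$(curl -sS --fail \
      "https://api.anthropic.com/v1/organizations/federation_issuers/$1" \
      -H 'anthropic-version: 2026-10-21' \
      -H "Authorization: Bearer $ANTHROPIC_AUTH_TOKEN") || return 1
  # Empty when the field is null.
  paused=$(printf '%s\n' "$resp" | sed -n 's/.*"jwks_polling_disabled_at" *: *"\([^"]*\)".*/\1/p')
  # Empty when poll_status is null.
  failures=$(printf '%s\n' "$resp" | sed -n 's/.*"consecutive_failures" *: *\([0-9][0-9]*\).*/\1/p')
  if [ -n "$paused" ]; then
    echo "paused: $paused"
  elif [ -z "$failures" ]; then
    echo "no poll status"
  elif [ "$failures" -gt 0 ]; then
    echo "failing: $failures"
  else
    echo "ok"
  fi
}

# Usage: jwks_health "$FEDERATION_ISSUER_ID"
```

A `no poll status` result is not necessarily a problem, since `poll_status` is typically null for inline-key issuers.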

#### Example

```bash
curl https://api.anthropic.com/v1/organizations/federation_issuers/$FEDERATION_ISSUER_ID \
    -H 'anthropic-version: 2026-10-21' \
    -H "Authorization: Bearer $ANTHROPIC_API_KEY"
```

##### Response (200)

```json
{
  "id": "fdis_01SDCCSbTxrXDpWc1phhtcfK",
  "archived_at": "2019-12-27T18:11:19.117Z",
  "archived_by_actor_id": "archived_by_actor_id",
  "check_jti": true,
  "created_at": "2024-10-30T23:58:27.427722Z",
  "created_by_actor_id": "created_by_actor_id",
  "issuer_url": "https://token.actions.githubusercontent.com",
  "jwks": {
    "type": "discovery",
    "ca_cert_pem": "ca_cert_pem",
    "discovery_base": "discovery_base"
  },
  "jwks_polling_disabled_at": "2019-12-27T18:11:19.117Z",
  "max_jwt_lifetime_seconds": 0,
  "name": "github-actions",
  "poll_status": {
    "consecutive_failures": 0,
    "last_fetched_at": "2019-12-27T18:11:19.117Z",
    "next_poll_at": "2019-12-27T18:11:19.117Z"
  },
  "type": "federation_issuer",
  "updated_at": "2024-10-30T23:58:27.427722Z",
  "updated_by_actor_id": "updated_by_actor_id"
}
```

### Update Federation Issuer

**POST** `/v1/organizations/federation_issuers/{federation_issuer_id}`

**Requires an OAuth access token with the `org:admin` scope**, from `ant auth login --scope org:admin` or a workload identity federation rule; Admin API keys are not accepted. See [Manage WIF with the Admin API](https://platform.claude.com/docs/en/manage-claude/wif-admin-api?sdk=http).

Partially update a federation issuer.

Setting `jwks` replaces the entire JWKS configuration at once. Updating an
archived issuer returns 400; create a new issuer instead.

To update an issuer that backs a rule with a scope other than
`workspace:developer` or `workspace:inference`, you may need a Console
session. See [Permissions and
constraints](https://platform.claude.com/docs/en/manage-claude/wif-admin-api?sdk=http#permissions-and-constraints).
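
As a sketch of a partial update, the request below sends only `jwks` to point an issuer at a fixed JWKS URL. The `set_jwks_url` name and the example URL are assumptions for illustration.

```bash
# Hypothetical helper: set_jwks_url ISSUER_ID JWKS_URL
# ANTHROPIC_AUTH_TOKEN holds an org:admin OAuth access token.
set_jwks_url() {
  # Assumption: the URL contains no characters that need JSON escaping.
  body=$(printf '{"jwks": {"type": "explicit_url", "url": "%s"}}' "$2")
  curl -sS --fail \
      "https://api.anthropic.com/v1/organizations/federation_issuers/$1" \
      -H 'Content-Type: application/json' \
      -H 'anthropic-version: 2026-10-21' \
      -H "Authorization: Bearer $ANTHROPIC_AUTH_TOKEN" \
      -d "$body"
}

# Usage (placeholder URL):
# set_jwks_url "$FEDERATION_ISSUER_ID" https://idp.example.com/keys.json
```

Because `jwks` is replaced as a whole, include `ca_cert_pem` in the new object if the fetch still needs a custom CA.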

#### Path parameters

- `federation_issuer_id: string`

  ID of the federation issuer to update.

#### Headers

- `"anthropic-version": optional string`

  The version of the Claude API you want to use.

  See [API versioning](https://platform.claude.com/docs/en/api/versioning?sdk=http) for details and the version history.

#### Body parameters

- `check_jti: optional boolean or null`

  Whether the jwt-bearer exchange enforces JTI single-use (replay protection) for tokens from this issuer. Applies only to assertions carrying a `jti` claim; tokens without one are accepted without single-use enforcement.

- `issuer_url: optional string or null`

  Replaces the `iss` claim value to match against. For discovery-mode issuers without a `discovery_base`, Anthropic also fetches the OIDC discovery document and signing keys from this URL, so changing it repoints the JWKS source. Changing the issuer URL to a well-known shared platform is rejected if any live rule under this issuer does not constrain tenant identity.

  minLength: 1

- `jwks: optional JWKSDiscovery or JWKSExplicitURL or JWKSInline or null`

  Replaces the entire JWKS configuration.

  - `JWKSDiscovery object`

    JWKS via the issuer's OIDC discovery document.

    - `type: "discovery"`

    - `ca_cert_pem: optional string or null`

      Optional custom CA (PEM) for TLS verification of the JWKS fetch.

      maxLength: 8192

    - `discovery_base: optional string or null`

      Set when the discovery URL differs from `issuer_url`.

  - `JWKSExplicitURL object`

    JWKS fetched from a fixed endpoint.

    - `type: "explicit_url"`

    - `url: string`

      JWKS endpoint.

      minLength: 1

    - `ca_cert_pem: optional string or null`

      Optional custom CA (PEM) for TLS verification of the JWKS fetch.

      maxLength: 8192

  - `JWKSInline object`

    JWKS supplied directly; no network fetch.

    - `type: "inline"`

    - `keys: array of map[unknown]`

      Inline JWK objects.

      minItems: 1

- `jwks_polling_disabled: optional boolean or null`

  Send `false` to re-enable polling after the system pauses it. Polling is only paused automatically, so sending `true` is rejected.

- `max_jwt_lifetime_seconds: optional number or null`

  Maximum allowed iat→exp spread for assertions from this issuer (1-176400 seconds, i.e. up to 49h). Assertions must carry both `iat` and `exp`; a missing `iat` is rejected.

  minimum: 1, maximum: 176400

- `name: optional string or null`

  Replaces the slug identifier (lowercase, digits, hyphens). Unique within the organization; a duplicate name returns 409.

  minLength: 1, maxLength: 255
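
One possible way to resume paused polling is to confirm the upstream JWKS endpoint responds and then send `jwks_polling_disabled: false`. The `resume_polling` name, the example URL, and the pre-check itself are assumptions rather than API requirements.

```bash
# Hypothetical helper: resume_polling ISSUER_ID JWKS_URL
# ANTHROPIC_AUTH_TOKEN holds an org:admin OAuth access token.
resume_polling() {
  # Optional pre-check (assumption): stop if the JWKS URL still returns an error.
  if ! curl -sS --fail -o /dev/null "$2"; then
    echo "JWKS endpoint is still failing; not resuming" >&2
    return 1
  fi
  # false is the only accepted value for this field.
  curl -sS --fail \
      "https://api.anthropic.com/v1/organizations/federation_issuers/$1" \
      -H 'Content-Type: application/json' \
      -H 'anthropic-version: 2026-10-21' \
      -H "Authorization: Bearer $ANTHROPIC_AUTH_TOKEN" \
      -d '{"jwks_polling_disabled": false}'
}

# Usage (placeholder URL):
# resume_polling "$FEDERATION_ISSUER_ID" https://idp.example.com/keys.json
```

The pre-check only shows that the endpoint is reachable from your machine, which does not guarantee that Anthropic's poller can reach it.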

#### Returns

- `FederationIssuer object`

  Registered external OIDC identity provider.

  Records an external IdP the organization trusts for the RFC 7523
  jwt-bearer grant. The `issuer_url` must match the JWT `iss` claim exactly.

  - `type: "federation_issuer"`

    default: federation_issuer

  - `id: string`

    Tagged ID of the federation issuer.

  - `archived_at: string or null`

    If set, all rules referencing this issuer reject token exchange.

    format: date-time

  - `archived_by_actor_id: string or null`

    Tagged ID (`user_`/`svac_`) of the actor that archived this issuer.

  - `check_jti: boolean`

    Whether the jwt-bearer exchange enforces JTI single-use (replay protection) for tokens from this issuer. Applies only to assertions carrying a `jti` claim; tokens without one are accepted without single-use enforcement.

  - `created_at: string`

    When this issuer was created.

    format: date-time

  - `created_by_actor_id: string or null`

    Tagged ID (`user_`/`svac_`) of the actor that created this issuer.

  - `issuer_url: string`

    The `iss` claim value. Incoming JWTs must match exactly.

  - `jwks: JWKSDiscovery or JWKSExplicitURL or JWKSInline`

    How signing keys are obtained for signature verification.

    - `JWKSDiscovery object`

      JWKS via the issuer's OIDC discovery document.

      - `type: "discovery"`

      - `ca_cert_pem: optional string or null`

        Optional custom CA (PEM) for TLS verification of the JWKS fetch.

        maxLength: 8192

      - `discovery_base: optional string or null`

        Set when the discovery URL differs from `issuer_url`.

    - `JWKSExplicitURL object`

      JWKS fetched from a fixed endpoint.

      - `type: "explicit_url"`

      - `url: string`

        JWKS endpoint.

        minLength: 1

      - `ca_cert_pem: optional string or null`

        Optional custom CA (PEM) for TLS verification of the JWKS fetch.

        maxLength: 8192

    - `JWKSInline object`

      JWKS supplied directly; no network fetch.

      - `type: "inline"`

      - `keys: array of map[unknown]`

        Inline JWK objects.

        minItems: 1

  - `jwks_polling_disabled_at: string or null`

    If set, Anthropic's JWKS poller has paused polling for this issuer after repeated fetch failures. Re-enable by sending `jwks_polling_disabled: false` via the issuer update endpoint (POST) once the upstream JWKS endpoint is fixed. You may need a Console session for this if the issuer backs a rule with any scope other than `workspace:developer` or `workspace:inference`. See [Permissions and constraints](https://platform.claude.com/docs/en/manage-claude/wif-admin-api?sdk=http#permissions-and-constraints).

    format: date-time

  - `max_jwt_lifetime_seconds: number`

    Maximum allowed iat→exp spread for assertions from this issuer (1-176400 seconds, i.e. up to 49h). Assertions must carry both `iat` and `exp`; a missing `iat` is rejected.

  - `name: string`

    Admin-chosen slug identifier.

  - `poll_status: FederationIssuerPollStatus or null`

    Live state of Anthropic's JWKS polling for this issuer. Populated on both single-issuer retrieval and list responses, including archived issuers. Typically null for inline-key issuers (no polling), or when poll status is temporarily unavailable or polling has not started yet.

    - `consecutive_failures: number`

      Consecutive fetch failures since the last success.

    - `last_fetched_at: string or null`

      When the last successful fetch completed.

      format: date-time

    - `next_poll_at: string or null`

      When the next fetch is scheduled. Null if paused.

      format: date-time

  - `updated_at: string`

    When this issuer was last updated.

    format: date-time

  - `updated_by_actor_id: string or null`

    Tagged ID (`user_`/`svac_`) of the actor that last updated this issuer.

#### Errors

Any method can also return the general [HTTP errors](https://platform.claude.com/docs/en/api/errors?sdk=http).

Each code below is the value of `error.details.error_code` in the response body.

- `sandbox_egress_restricted` (HTTP status 403)

  The request came from a Claude sandbox with restricted network access, and such sandboxes cannot make this request. Send it from outside the sandbox, or from a sandbox with unrestricted network access.

#### Example

```bash
curl https://api.anthropic.com/v1/organizations/federation_issuers/$FEDERATION_ISSUER_ID \
    -H 'Content-Type: application/json' \
    -H 'anthropic-version: 2026-10-21' \
    -H "Authorization: Bearer $ANTHROPIC_API_KEY" \
    -d '{}'
```

##### Response (200)

```json
{
  "id": "fdis_01SDCCSbTxrXDpWc1phhtcfK",
  "archived_at": "2019-12-27T18:11:19.117Z",
  "archived_by_actor_id": "archived_by_actor_id",
  "check_jti": true,
  "created_at": "2024-10-30T23:58:27.427722Z",
  "created_by_actor_id": "created_by_actor_id",
  "issuer_url": "https://token.actions.githubusercontent.com",
  "jwks": {
    "type": "discovery",
    "ca_cert_pem": "ca_cert_pem",
    "discovery_base": "discovery_base"
  },
  "jwks_polling_disabled_at": "2019-12-27T18:11:19.117Z",
  "max_jwt_lifetime_seconds": 0,
  "name": "github-actions",
  "poll_status": {
    "consecutive_failures": 0,
    "last_fetched_at": "2019-12-27T18:11:19.117Z",
    "next_poll_at": "2019-12-27T18:11:19.117Z"
  },
  "type": "federation_issuer",
  "updated_at": "2024-10-30T23:58:27.427722Z",
  "updated_by_actor_id": "updated_by_actor_id"
}
```

### Archive Federation Issuer

**POST** `/v1/organizations/federation_issuers/{federation_issuer_id}/archive`

**Requires an OAuth access token with the `org:admin` scope**, from `ant auth login --scope org:admin` or a workload identity federation rule; Admin API keys are not accepted. See [Manage WIF with the Admin API](https://platform.claude.com/docs/en/manage-claude/wif-admin-api?sdk=http).

Archive a federation issuer.

This operation is idempotent: re-archiving returns the issuer with its
original `archived_at`. The request is rejected with 400 if any live
(non-archived) federation rule still references the issuer. A rule's issuer
cannot be changed, so archive those rules first and, if you still need
them, recreate them against another issuer.
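
A minimal sketch of an archive call that surfaces the 400 case. The `archive_issuer` name and its messages are assumptions, as is treating 200 as the success status and 400 as a sign of live rules.

```bash
# Hypothetical helper: archive_issuer ISSUER_ID
# ANTHROPIC_AUTH_TOKEN holds an org:admin OAuth access token.
archive_issuer() {
  # Discard the body and capture only the HTTP status code.
  http_status=$(curl -sS -o /dev/null -w '%{http_code}' -X POST \
      "https://api.anthropic.com/v1/organizations/federation_issuers/$1/archive" \
      -H 'Content-Length: 0' \
      -H 'anthropic-version: 2026-10-21' \
      -H "Authorization: Bearer $ANTHROPIC_AUTH_TOKEN") || return 1
  case "$http_status" in
    200)
      # Assumption: 200 covers both a first archive and a repeat call.
      echo "archived" ;;
    400)
      # Assumption: the 400 was caused by live rules referencing the issuer.
      echo "archive the rules that reference this issuer first" >&2
      return 1 ;;
    *)
      echo "unexpected status $http_status" >&2
      return 1 ;;
  esac
}

# Usage: archive_issuer "$FEDERATION_ISSUER_ID"
```

Since the call is idempotent, retrying it after a network failure should be safe.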

#### Path parameters

- `federation_issuer_id: string`

  ID of the federation issuer to archive.

#### Headers

- `"anthropic-version": optional string`

  The version of the Claude API you want to use.

  See [API versioning](https://platform.claude.com/docs/en/api/versioning?sdk=http) for details and the version history.

#### Returns

- `FederationIssuer object`

  Registered external OIDC identity provider.

  Records an external IdP the organization trusts for the RFC 7523
  jwt-bearer grant. The `issuer_url` must match the JWT `iss` claim exactly.

  - `type: "federation_issuer"`

    default: federation_issuer

  - `id: string`

    Tagged ID of the federation issuer.

  - `archived_at: string or null`

    If set, all rules referencing this issuer reject token exchange.

    format: date-time

  - `archived_by_actor_id: string or null`

    Tagged ID (`user_`/`svac_`) of the actor that archived this issuer.

  - `check_jti: boolean`

    Whether the jwt-bearer exchange enforces JTI single-use (replay protection) for tokens from this issuer. Applies only to assertions carrying a `jti` claim; tokens without one are accepted without single-use enforcement.

  - `created_at: string`

    When this issuer was created.

    format: date-time

  - `created_by_actor_id: string or null`

    Tagged ID (`user_`/`svac_`) of the actor that created this issuer.

  - `issuer_url: string`

    The `iss` claim value. Incoming JWTs must match exactly.

  - `jwks: JWKSDiscovery or JWKSExplicitURL or JWKSInline`

    How signing keys are obtained for signature verification.

    - `JWKSDiscovery object`

      JWKS via the issuer's OIDC discovery document.

      - `type: "discovery"`

      - `ca_cert_pem: optional string or null`

        Optional custom CA (PEM) for TLS verification of the JWKS fetch.

        maxLength: 8192

      - `discovery_base: optional string or null`

        Set when the discovery URL differs from `issuer_url`.

    - `JWKSExplicitURL object`

      JWKS fetched from a fixed endpoint.

      - `type: "explicit_url"`

      - `url: string`

        JWKS endpoint.

        minLength: 1

      - `ca_cert_pem: optional string or null`

        Optional custom CA (PEM) for TLS verification of the JWKS fetch.

        maxLength: 8192

    - `JWKSInline object`

      JWKS supplied directly; no network fetch.

      - `type: "inline"`

      - `keys: array of map[unknown]`

        Inline JWK objects.

        minItems: 1

  - `jwks_polling_disabled_at: string or null`

    If set, Anthropic's JWKS poller has paused polling for this issuer after repeated fetch failures. Re-enable by sending `jwks_polling_disabled: false` via the issuer update endpoint (POST) once the upstream JWKS endpoint is fixed. You may need a Console session for this if the issuer backs a rule with any scope other than `workspace:developer` or `workspace:inference`. See [Permissions and constraints](https://platform.claude.com/docs/en/manage-claude/wif-admin-api?sdk=http#permissions-and-constraints).

    format: date-time

  - `max_jwt_lifetime_seconds: number`

    Maximum allowed difference between `iat` and `exp` for assertions from this issuer (1-176400 seconds, i.e. up to 49h). Assertions must carry both `iat` and `exp`; an assertion missing `iat` is rejected.

  - `name: string`

    Admin-chosen slug identifier.

  - `poll_status: FederationIssuerPollStatus or null`

    Live state of Anthropic's JWKS polling for this issuer. Populated on both single-issuer retrieval and list responses, including archived issuers. Typically null for inline-key issuers (no polling), or when poll status is temporarily unavailable or polling has not started yet.

    - `consecutive_failures: number`

      Consecutive fetch failures since the last success.

    - `last_fetched_at: string or null`

      When the last successful fetch completed.

      format: date-time

    - `next_poll_at: string or null`

      When the next fetch is scheduled. Null if paused.

      format: date-time

  - `updated_at: string`

    When this issuer was last updated.

    format: date-time

  - `updated_by_actor_id: string or null`

    Tagged ID (`user_`/`svac_`) of the actor that last updated this issuer.
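
Two of the fields above map to small client-side tasks: checking an assertion against `max_jwt_lifetime_seconds`, and resuming polling after `jwks_polling_disabled_at` is set. This is a sketch, not the server's logic. Both helper names are hypothetical, the inclusive upper bound is an assumption, and the issuer update path is assumed to be `/v1/organizations/federation_issuers/{federation_issuer_id}`.

```bash
# Hypothetical helper: exits 0 when exp - iat fits within the issuer's limit.
# Arguments: iat, exp (Unix seconds), max_jwt_lifetime_seconds.
assertion_lifetime_ok() {
  local iat="$1" exp="$2" max="$3"
  # Both claims are required.
  if [ -z "$iat" ] || [ -z "$exp" ]; then
    return 1
  fi
  # Assumption: a spread equal to the limit is accepted.
  [ $((exp - iat)) -le "$max" ]
}

# Hypothetical helper: re-enables JWKS polling for the given issuer ID.
# Assumption: this is the issuer update path. Using -d makes curl send POST.
resume_jwks_polling() {
  curl -sS --fail "https://api.anthropic.com/v1/organizations/federation_issuers/$1" \
    -H 'Content-Type: application/json' \
    -H 'anthropic-version: 2026-10-21' \
    -H "Authorization: Bearer $ANTHROPIC_API_KEY" \
    -d '{"jwks_polling_disabled": false}'
}

assertion_lifetime_ok 1700000000 1700003600 7200 && echo "within limit"  # prints "within limit"
```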

#### Errors

Any method can also return the general [HTTP errors](https://platform.claude.com/docs/en/api/errors?sdk=http).

Each code below is the value of `error.details.error_code` in the response body.

- `sandbox_egress_restricted` (HTTP status 403)

  The request came from a Claude sandbox with restricted network access, and such sandboxes cannot call this endpoint. Send the request from outside the sandbox, or from a sandbox with unrestricted network access.
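
To tell this error apart from other 403 responses, a client can inspect `error.details.error_code`. A minimal sketch, assuming `jq` is installed; the helper name is hypothetical.

```bash
# Hypothetical helper: exits 0 when the response is the sandbox egress error.
# Argument: HTTP status code. The response body is read from stdin.
# Assumes jq is installed.
is_sandbox_restricted() {
  local code
  # "// empty" yields an empty string when the field is absent or null.
  code=$(jq -r '.error.details.error_code // empty')
  [ "$1" = "403" ] && [ "$code" = "sandbox_egress_restricted" ]
}
```

With curl, `-o body.json -w '%{http_code}'` saves the body to a file and prints the status code, which can then be passed as `is_sandbox_restricted "$status" < body.json`.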

#### Example

```bash
# ANTHROPIC_API_KEY must hold an org:admin OAuth access token; Admin API keys are not accepted.
curl "https://api.anthropic.com/v1/organizations/federation_issuers/$FEDERATION_ISSUER_ID/archive" \
    -X POST \
    -H 'Content-Length: 0' \
    -H 'anthropic-version: 2026-10-21' \
    -H "Authorization: Bearer $ANTHROPIC_API_KEY"
```

##### Response (200)

```json
{
  "id": "fdis_01SDCCSbTxrXDpWc1phhtcfK",
  "archived_at": "2019-12-27T18:11:19.117Z",
  "archived_by_actor_id": "archived_by_actor_id",
  "check_jti": true,
  "created_at": "2024-10-30T23:58:27.427722Z",
  "created_by_actor_id": "created_by_actor_id",
  "issuer_url": "https://token.actions.githubusercontent.com",
  "jwks": {
    "type": "discovery",
    "ca_cert_pem": "ca_cert_pem",
    "discovery_base": "discovery_base"
  },
  "jwks_polling_disabled_at": "2019-12-27T18:11:19.117Z",
  "max_jwt_lifetime_seconds": 0,
  "name": "github-actions",
  "poll_status": {
    "consecutive_failures": 0,
    "last_fetched_at": "2019-12-27T18:11:19.117Z",
    "next_poll_at": "2019-12-27T18:11:19.117Z"
  },
  "type": "federation_issuer",
  "updated_at": "2024-10-30T23:58:27.427722Z",
  "updated_by_actor_id": "updated_by_actor_id"
}
```

## Federation › Rules

### Create Federation Rule

**POST** `/v1/organizations/federation_rules`

**Requires an OAuth access token with the `org:admin` scope**, from `ant auth login --scope org:admin` or a workload identity federation rule; Admin API keys are not accepted. See [Manage WIF with the Admin API](https://platform.claude.com/docs/en/manage-claude/wif-admin-api?sdk=http).

Create a federation rule owned by your organization.

The referenced issuer and the target service account must already exist
in the same organization; invalid references are rejected with a 400
error. The workspace reference is also validated.

Workspace membership is not checked at rule creation. Token exchange
resolves a single enabled workspace per call and is rejected unless the
target service account is a member of that workspace (every service
account is implicitly a member of the default workspace).

Rules on well-known shared issuers (GitHub Actions, GitLab, Buildkite,
Terraform Cloud, Google) must constrain tenant identity via an
identity-bearing claim, a tenant-pinning subject prefix (such as
`repo:YOUR_ORG/...`), or a CEL condition referencing one of those
identity claims (e.g. `claims.repository_owner`).

With an OAuth token, you can manage rules whose `oauth_scope` is
`workspace:developer` or `workspace:inference`. For other scopes, you may
need a Console session. See
[Permissions and constraints](https://platform.claude.com/docs/en/manage-claude/wif-admin-api?sdk=http#permissions-and-constraints).
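
The three ways of constraining tenant identity might look like the following `match` objects for a GitHub Actions issuer. The organization name `my-org` and the variable names are placeholders, and treat these as illustrative shapes rather than a full list of what the API accepts.

```bash
# 1. Identity-bearing claim: exact match on the repository owner (placeholder value).
match_claims='{"claims": {"repository_owner": "my-org"}}'

# 2. Tenant-pinning subject prefix: the trailing * makes it a prefix match.
match_subject='{"subject_prefix": "repo:my-org/*"}'

# 3. CEL condition on an identity claim, further narrowed to one branch.
#    Inner double quotes are escaped because the expression is a JSON string.
match_condition='{"condition": "claims.repository_owner == \"my-org\" && claims.ref == \"refs/heads/main\""}'

printf '%s\n' "$match_claims" "$match_subject" "$match_condition"
```

GitHub's numeric `repository_owner_id` claim, used in this endpoint's request example, stays the same when an organization is renamed, which can make it a steadier pin than the owner name.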

#### Headers

- `"anthropic-version": optional string`

  The version of the Claude API you want to use.

  Read more about versioning and our version history [here](https://platform.claude.com/docs/en/api/versioning?sdk=http).

#### Body parameters

- `issuer_id: string`

  Tagged ID of the federation issuer.

- `match: FederationRuleMatch`

  Conditions the verified JWT must satisfy for this rule to apply. At least one of `subject_prefix` (other than a wildcard-only value like `*`), `claims`, or `condition` is required; `audience` alone is not sufficient, and neither is an `iss` entry in `claims` that equals the issuer's own `issuer_url`.

  - `audience: optional string or null`

    Exact match against the `aud` claim (any element if array). When omitted, the JWT's `aud` must still equal Anthropic's expected audience for the issuer; setting this field overrides that default.

    maxLength: 1024

  - `claims: optional map[string] or null`

    Exact-match `{claim: value}` pairs against top-level claims. Only string-valued claims can be matched; use `condition` for non-string claims.

  - `condition: optional string or null`

    CEL expression over claims for logic the structural fields can't express. Must evaluate to a boolean and may reference only the `claims` variable; a constant-true expression (such as `true`) is rejected with 400.

    maxLength: 4096

  - `subject_prefix: optional string or null`

    Match the verified JWT `sub` claim. Exact match unless the value ends with `*`, in which case it is a prefix match. Example: `repo:my-org/my-repo:ref:refs/heads/main`.

    maxLength: 1024

- `name: string`

  Slug identifier (lowercase, digits, hyphens). Unique within the organization; a duplicate name returns 409.

  minLength: 1, maxLength: 255

- `oauth_scope: string`

  Space-separated OAuth scopes. With an OAuth token, you can set `workspace:developer` or `workspace:inference`. To set other scopes, such as `org:admin`, you may need a Console session. See [Permissions and constraints](https://platform.claude.com/docs/en/manage-claude/wif-admin-api?sdk=http#permissions-and-constraints).

  minLength: 1

- `target: ServiceAccountTarget`

  Identity that tokens minted via this rule act as. Currently always a `service_account` target.

  - `type: "service_account"`

  - `service_account_id: string`

    Tagged ID of the service account to mint tokens for.

  - `service_account_name: optional string or null`

    Service account's display name at read time. Ignored on writes.

- `applies_to_all_workspaces: optional boolean`

  When true, enables this rule for every workspace in the org (including workspaces created later).

- `attributes: optional map[string] or null`

  CEL expressions `{name: expr}` extracting named values from claims. Not yet supported; any non-empty value is rejected with 400.

- `description: optional string or null`

  Optional free-text description.

  maxLength: 2000

- `token_lifetime_seconds: optional number`

  Lifetime in seconds for access tokens minted via this rule (60-86400). Defaults to 3600 (1h). Minted tokens are capped at `max(60, min(this value, 2 × remaining assertion validity))` seconds.

  minimum: 60, maximum: 86400

- `workspace_id: optional string or null`

  Tagged ID of the workspace to enable this rule for. Required unless `applies_to_all_workspaces` is true. Additional workspaces can be added via the `/federation_rules/{federation_rule_id}/workspaces` sub-resource.
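
The `subject_prefix` semantics described above (exact match, or prefix match when the value ends with `*`) can be sketched locally to test a value before creating a rule. The helper name and the sample subjects are hypothetical, and the sketch assumes a `*` anywhere other than the end is a literal character.

```bash
# Hypothetical helper: exits 0 when the sub claim satisfies subject_prefix.
# Arguments: subject_prefix value, sub claim.
subject_matches() {
  local pattern="$1" sub="$2" prefix
  case "$pattern" in
    *\*)
      # Drop the trailing * and compare the rest as a literal prefix.
      prefix=${pattern%?}
      case "$sub" in
        "$prefix"*) return 0 ;;
        *) return 1 ;;
      esac
      ;;
    *)
      # Assumption: without a trailing *, the whole value must match exactly.
      [ "$sub" = "$pattern" ]
      ;;
  esac
}

subject_matches 'repo:my-org/my-repo:*' 'repo:my-org/my-repo:ref:refs/heads/main' && echo "match"  # prints "match"
subject_matches 'repo:my-org/*' 'repo:my-org-other/app:ref:refs/heads/main' || echo "no match"     # prints "no match"
```

End the prefix on a delimiter such as `/` or `:`. A value like `repo:my-org*` would also match subjects from `my-org-other`.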

#### Returns

- `FederationRule object`

  Authorization rule binding an external OIDC identity to Anthropic.

  Evaluates the match conditions and mints an OAuth access token for the
  resolved target, scoped to a single workspace where the rule is enabled
  (chosen by the caller at exchange time when the rule is enabled for more
  than one). For rules enabled via `workspace_ids` or
  `applies_to_all_workspaces`, the target service account must be a member
  of that workspace (it is implicitly a member of the default workspace);
  rules carrying only the legacy `workspace_id` binding do not enforce
  this.

  - `type: "federation_rule"`

    default: federation_rule

  - `id: string`

    Tagged ID of the federation rule.

  - `applies_to_all_workspaces: boolean`

    When true, this rule is enabled for every workspace in the org (including ones created after the rule). `workspace_ids` is ignored at exchange time.

  - `archived_at: string or null`

    If set, this rule is archived and rejects token exchange.

    format: date-time

  - `archived_by_actor_id: string or null`

    Tagged ID (`user_`/`svac_`) of the actor that archived this rule.

  - `attributes: map[string] or null`

    CEL expressions extracting named values from claims. Not yet supported; always null.

  - `created_at: string`

    When this rule was created.

    format: date-time

  - `created_by_actor_id: string or null`

    Tagged ID (`user_`/`svac_`) of the actor that created this rule.

  - `description: string or null`

    Optional free-text description.

  - `issuer_id: string`

    Tagged ID of the issuer whose tokens this rule accepts.

  - `issuer_name: string or null`

    Issuer's display name at read time.

  - `match: FederationRuleMatch`

    Conditions the verified JWT must satisfy for this rule to apply. All populated matcher fields must pass.

    - `audience: optional string or null`

      Exact match against the `aud` claim (any element if array). When omitted, the JWT's `aud` must still equal Anthropic's expected audience for the issuer; setting this field overrides that default.

      maxLength: 1024

    - `claims: optional map[string] or null`

      Exact-match `{claim: value}` pairs against top-level claims. Only string-valued claims can be matched; use `condition` for non-string claims.

    - `condition: optional string or null`

      CEL expression over claims for logic the structural fields can't express. Must evaluate to a boolean and may reference only the `claims` variable; a constant-true expression (such as `true`) is rejected with 400.

      maxLength: 4096

    - `subject_prefix: optional string or null`

      Match the verified JWT `sub` claim. Exact match unless the value ends with `*`, in which case it is a prefix match. Example: `repo:my-org/my-repo:ref:refs/heads/main`.

      maxLength: 1024

  - `name: string`

    Admin-chosen slug identifier.

  - `oauth_scope: string`

    Space-separated OAuth scopes granted on the minted token.

  - `target: ServiceAccountTarget`

    What this rule targets. Check `type` before reading the other fields. Tokens minted via a rule whose target `type` is `service_account` act as that service account.

    - `type: "service_account"`

    - `service_account_id: string`

      Tagged ID of the service account to mint tokens for.

    - `service_account_name: optional string or null`

      Service account's display name at read time. Ignored on writes.

  - `token_lifetime_seconds: number`

    Lifetime in seconds of access tokens minted via this rule. Minted tokens are capped at `max(60, min(this value, 2 × remaining assertion validity))` seconds.

  - `updated_at: string`

    When this rule was last updated.

    format: date-time

  - `updated_by_actor_id: string or null`

    Tagged ID (`user_`/`svac_`) of the actor that last updated this rule.

  - `workspace_id: string or null`

    Legacy single-workspace binding. Prefer `workspace_ids` and the `/federation_rules/{federation_rule_id}/workspaces` sub-resource for managing workspace enablement.

  - `workspace_ids: array of string`

    Tagged IDs of the workspaces this rule is enabled for. May be empty for older rules that only carry the legacy `workspace_id` binding. Ignored at exchange time when `applies_to_all_workspaces` is true (the list may still be non-empty).
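
The cap on `token_lifetime_seconds` means a short-lived assertion yields a shorter token than the rule's configured lifetime. The sketch below evaluates the formula; the helper name is hypothetical, and it assumes "remaining assertion validity" is the assertion's `exp` minus the time of the exchange.

```bash
# Hypothetical helper: prints max(60, min(lifetime, 2 * remaining)).
# Arguments: token_lifetime_seconds, remaining assertion validity in seconds
# (assumed to be exp minus the exchange time).
minted_ttl() {
  local lifetime="$1" remaining="$2" ttl
  ttl=$((2 * remaining))
  # Never exceed the rule's configured lifetime.
  if [ "$lifetime" -lt "$ttl" ]; then ttl=$lifetime; fi
  # Never drop below the 60-second floor.
  if [ "$ttl" -lt 60 ]; then ttl=60; fi
  echo "$ttl"
}

minted_ttl 3600 7200  # prints 3600 (configured lifetime applies)
minted_ttl 3600 300   # prints 600  (twice the remaining validity applies)
minted_ttl 3600 10    # prints 60   (floor applies)
```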

#### Errors

Any method can also return the general [HTTP errors](https://platform.claude.com/docs/en/api/errors?sdk=http).

Each code below is the value of `error.details.error_code` in the response body.

- `sandbox_egress_restricted` (HTTP status 403)

  The request came from a Claude sandbox with restricted network access, and such sandboxes cannot call this endpoint. Send the request from outside the sandbox, or from a sandbox with unrestricted network access.

#### Example

```bash
# ANTHROPIC_API_KEY must hold an org:admin OAuth access token; Admin API keys are not accepted.
curl https://api.anthropic.com/v1/organizations/federation_rules \
    -H 'Content-Type: application/json' \
    -H 'anthropic-version: 2026-10-21' \
    -H "Authorization: Bearer $ANTHROPIC_API_KEY" \
    -d '{
          "issuer_id": "fdis_01SDCCSbTxrXDpWc1phhtcfK",
          "match": {
            "claims": {
              "event_name": "push",
              "ref": "refs/heads/main",
              "repository_id": "123456789",
              "repository_owner_id": "987654321"
            }
          },
          "name": "prod-deploy-pipeline",
          "oauth_scope": "workspace:developer",
          "target": {
            "service_account_id": "svac_01SDCCSbTxrXDpWc1phhtcfK",
            "type": "service_account"
          },
          "workspace_id": "wrkspc_01AbCdEfGhJkLmNpQrStUvWx"
        }'
```

##### Response (200)

```json
{
  "id": "fdrl_01SDCCSbTxrXDpWc1phhtcfK",
  "applies_to_all_workspaces": true,
  "archived_at": "2019-12-27T18:11:19.117Z",
  "archived_by_actor_id": "archived_by_actor_id",
  "attributes": {
    "foo": "string"
  },
  "created_at": "2024-10-30T23:58:27.427722Z",
  "created_by_actor_id": "created_by_actor_id",
  "description": "description",
  "issuer_id": "issuer_id",
  "issuer_name": "issuer_name",
  "match": {
    "audience": "audience",
    "claims": {
      "foo": "string"
    },
    "condition": "condition",
    "subject_prefix": "subject_prefix"
  },
  "name": "prod-deploy-pipeline",
  "oauth_scope": "oauth_scope",
  "target": {
    "service_account_id": "svac_01SDCCSbTxrXDpWc1phhtcfK",
    "type": "service_account",
    "service_account_name": "service_account_name"
  },
  "token_lifetime_seconds": 0,
  "type": "federation_rule",
  "updated_at": "2024-10-30T23:58:27.427722Z",
  "updated_by_actor_id": "updated_by_actor_id",
  "workspace_id": "workspace_id",
  "workspace_ids": [
    "string"
  ]
}
```
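
When `applies_to_all_workspaces` is true, `workspace_id` can be omitted. A sketch of that variant with a subject prefix and a shorter token lifetime follows; the helper name, rule name, repository, and 900-second lifetime are placeholders, and `ANTHROPIC_API_KEY` is assumed to hold an `org:admin` OAuth access token.

```bash
# Hypothetical helper: creates a rule enabled for every workspace in the org.
# Arguments: issuer ID, service account ID.
# The name, subject_prefix, and lifetime values are placeholders.
create_org_wide_rule() {
  # -d @- reads the JSON body from the here-document on stdin.
  curl -sS --fail https://api.anthropic.com/v1/organizations/federation_rules \
    -H 'Content-Type: application/json' \
    -H 'anthropic-version: 2026-10-21' \
    -H "Authorization: Bearer $ANTHROPIC_API_KEY" \
    -d @- <<EOF
{
  "issuer_id": "$1",
  "match": {"subject_prefix": "repo:my-org/my-repo:*"},
  "name": "org-wide-ci",
  "oauth_scope": "workspace:inference",
  "target": {"type": "service_account", "service_account_id": "$2"},
  "applies_to_all_workspaces": true,
  "token_lifetime_seconds": 900
}
EOF
}
```

The service account must still be a member of whichever workspace the caller selects at exchange time.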

### List Federation Rules

**GET** `/v1/organizations/federation_rules`

**Requires an OAuth access token with the `org:admin` scope**, from `ant auth login --scope org:admin` or a workload identity federation rule; Admin API keys are not accepted. See [Manage WIF with the Admin API](https://platform.claude.com/docs/en/manage-claude/wif-admin-api?sdk=http).

List federation rules in your organization.

Optionally filter by issuer with `issuer_id`. Archived rules are excluded
unless `include_archived=true`.

#### Query parameters

- `include_archived: optional boolean`

  Include archived resources. Defaults to false.

  default: false

- `issuer_id: optional string`

  Filter to rules referencing this federation issuer.

- `limit: optional number`

  Number of results per page.

  default: 20, minimum: 1, maximum: 100

- `page: optional string`

  Opaque cursor from a previous response's `next_page`.

#### Headers

- `"anthropic-version": optional string`

  The version of the Claude API you want to use.

  Read more about versioning and our version history [here](https://platform.claude.com/docs/en/api/versioning?sdk=http).

#### Returns

- `data: array of FederationRule`

  - `type: "federation_rule"`

    default: federation_rule

  - `id: string`

    Tagged ID of the federation rule.

  - `applies_to_all_workspaces: boolean`

    When true, this rule is enabled for every workspace in the org (including ones created after the rule). `workspace_ids` is ignored at exchange time.

  - `archived_at: string or null`

    If set, this rule is archived and rejects token exchange.

    format: date-time

  - `archived_by_actor_id: string or null`

    Tagged ID (`user_`/`svac_`) of the actor that archived this rule.

  - `attributes: map[string] or null`

    CEL expressions extracting named values from claims. Not yet supported; always null.

  - `created_at: string`

    When this rule was created.

    format: date-time

  - `created_by_actor_id: string or null`

    Tagged ID (`user_`/`svac_`) of the actor that created this rule.

  - `description: string or null`

    Optional free-text description.

  - `issuer_id: string`

    Tagged ID of the issuer whose tokens this rule accepts.

  - `issuer_name: string or null`

    Issuer's display name at read time.

  - `match: FederationRuleMatch`

    Conditions the verified JWT must satisfy for this rule to apply. All populated matcher fields must pass.

    - `audience: optional string or null`

      Exact match against the `aud` claim (any element if array). When omitted, the JWT's `aud` must still equal Anthropic's expected audience for the issuer; setting this field overrides that default.

      maxLength: 1024

    - `claims: optional map[string] or null`

      Exact-match `{claim: value}` pairs against top-level claims. Only string-valued claims can be matched; use `condition` for non-string claims.

    - `condition: optional string or null`

      CEL expression over claims for logic the structural fields can't express. Must evaluate to a boolean and may reference only the `claims` variable; a constant-true expression (such as `true`) is rejected with 400.

      maxLength: 4096

    - `subject_prefix: optional string or null`

      Match the verified JWT `sub` claim. Exact match unless the value ends with `*`, in which case it is a prefix match. Example: `repo:my-org/my-repo:ref:refs/heads/main`.

      maxLength: 1024

  - `name: string`

    Admin-chosen slug identifier.

  - `oauth_scope: string`

    Space-separated OAuth scopes granted on the minted token.

  - `target: ServiceAccountTarget`

    What this rule targets. Check `type` before reading the other fields. Tokens minted via a rule whose target `type` is `service_account` act as that service account.

    - `type: "service_account"`

    - `service_account_id: string`

      Tagged ID of the service account to mint tokens for.

    - `service_account_name: optional string or null`

      Service account's display name at read time. Ignored on writes.

  - `token_lifetime_seconds: number`

    Lifetime in seconds of access tokens minted via this rule. Minted tokens are capped at `max(60, min(this value, 2 × remaining assertion validity))` seconds.

  - `updated_at: string`

    When this rule was last updated.

    format: date-time

  - `updated_by_actor_id: string or null`

    Tagged ID (`user_`/`svac_`) of the actor that last updated this rule.

  - `workspace_id: string or null`

    Legacy single-workspace binding. Prefer `workspace_ids` and the `/federation_rules/{federation_rule_id}/workspaces` sub-resource for managing workspace enablement.

  - `workspace_ids: array of string`

    Tagged IDs of the workspaces this rule is enabled for. May be empty for older rules that only carry the legacy `workspace_id` binding. Ignored at exchange time when `applies_to_all_workspaces` is true (the list may still be non-empty).

- `next_page: string or null`

  Opaque cursor for the next page, or null if no more results.
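
To fetch every rule, pass each response's `next_page` back as `page` until it is null. A minimal sketch of that loop, assuming `jq` is installed and `ANTHROPIC_API_KEY` holds an `org:admin` OAuth access token; the helper name is hypothetical.

```bash
# Hypothetical helper: prints the ID of every matching rule, one per line.
# Extra arguments are forwarded to curl, which allows adding filters.
# Assumes jq is installed.
list_rule_ids() {
  local page="" response
  while :; do
    # The page parameter is only sent once a cursor has been received.
    response=$(curl -sS --fail -G https://api.anthropic.com/v1/organizations/federation_rules \
      --data-urlencode "limit=100" \
      ${page:+--data-urlencode "page=$page"} \
      -H 'anthropic-version: 2026-10-21' \
      -H "Authorization: Bearer $ANTHROPIC_API_KEY" \
      "$@") || return 1
    printf '%s\n' "$response" | jq -r '.data[].id'
    # A null next_page becomes an empty string and ends the loop.
    page=$(printf '%s\n' "$response" | jq -r '.next_page // empty')
    [ -n "$page" ] || break
  done
}
```

For example, `list_rule_ids --data-urlencode "issuer_id=$FEDERATION_ISSUER_ID" --data-urlencode "include_archived=true"` lists both live and archived rules for one issuer.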

#### Example

```bash
# ANTHROPIC_API_KEY must hold an org:admin OAuth access token; Admin API keys are not accepted.
curl https://api.anthropic.com/v1/organizations/federation_rules \
    -H 'anthropic-version: 2026-10-21' \
    -H "Authorization: Bearer $ANTHROPIC_API_KEY"
```

##### Response (200)

```json
{
  "data": [
    {
      "id": "fdrl_01SDCCSbTxrXDpWc1phhtcfK",
      "applies_to_all_workspaces": true,
      "archived_at": "2019-12-27T18:11:19.117Z",
      "archived_by_actor_id": "archived_by_actor_id",
      "attributes": {
        "foo": "string"
      },
      "created_at": "2024-10-30T23:58:27.427722Z",
      "created_by_actor_id": "created_by_actor_id",
      "description": "description",
      "issuer_id": "issuer_id",
      "issuer_name": "issuer_name",
      "match": {
        "audience": "audience",
        "claims": {
          "foo": "string"
        },
        "condition": "condition",
        "subject_prefix": "subject_prefix"
      },
      "name": "prod-deploy-pipeline",
      "oauth_scope": "oauth_scope",
      "target": {
        "service_account_id": "svac_01SDCCSbTxrXDpWc1phhtcfK",
        "type": "service_account",
        "service_account_name": "service_account_name"
      },
      "token_lifetime_seconds": 0,
      "type": "federation_rule",
      "updated_at": "2024-10-30T23:58:27.427722Z",
      "updated_by_actor_id": "updated_by_actor_id",
      "workspace_id": "workspace_id",
      "workspace_ids": [
        "string"
      ]
    }
  ],
  "next_page": "next_page"
}
```

### Get Federation Rule

**GET** `/v1/organizations/federation_rules/{federation_rule_id}`

**Requires an OAuth access token with the `org:admin` scope**, from `ant auth login --scope org:admin` or a workload identity federation rule; Admin API keys are not accepted. See [Manage WIF with the Admin API](https://platform.claude.com/docs/en/manage-claude/wif-admin-api?sdk=http).

Retrieve a federation rule by its ID (`fdrl_...`).

#### Path parameters

- `federation_rule_id: string`

  ID of the federation rule.

#### Headers

- `"anthropic-version": optional string`

  The version of the Claude API you want to use.

  Read more about versioning and our version history [here](https://platform.claude.com/docs/en/api/versioning?sdk=http).

#### Returns

- `FederationRule object`

  Authorization rule binding an external OIDC identity to Anthropic.

  Evaluates the match conditions and mints an OAuth access token for the
  resolved target, scoped to a single workspace where the rule is enabled
  (chosen by the caller at exchange time when the rule is enabled for more
  than one). For rules enabled via `workspace_ids` or
  `applies_to_all_workspaces`, the target service account must be a member
  of that workspace (it is implicitly a member of the default workspace);
  rules carrying only the legacy `workspace_id` binding do not enforce
  this.

  - `type: "federation_rule"`

    default: federation_rule

  - `id: string`

    Tagged ID of the federation rule.

  - `applies_to_all_workspaces: boolean`

    When true, this rule is enabled for every workspace in the org (including ones created after the rule). `workspace_ids` is ignored at exchange time.

  - `archived_at: string or null`

    If set, this rule is archived and rejects token exchange.

    format: date-time

  - `archived_by_actor_id: string or null`

    Tagged ID (`user_`/`svac_`) of the actor that archived this rule.

  - `attributes: map[string] or null`

    CEL expressions extracting named values from claims. Not yet supported; always null.

  - `created_at: string`

    When this rule was created.

    format: date-time

  - `created_by_actor_id: string or null`

    Tagged ID (`user_`/`svac_`) of the actor that created this rule.

  - `description: string or null`

    Optional free-text description.

  - `issuer_id: string`

    Tagged ID of the issuer whose tokens this rule accepts.

  - `issuer_name: string or null`

    Issuer's display name at read time.

  - `match: FederationRuleMatch`

    Conditions the verified JWT must satisfy for this rule to apply. All populated matcher fields must pass.

    - `audience: optional string or null`

      Exact match against the `aud` claim (any element if array). When omitted, the JWT's `aud` must still equal Anthropic's expected audience for the issuer; setting this field overrides that default.

      maxLength: 1024

    - `claims: optional map[string] or null`

      Exact-match `{claim: value}` pairs against top-level claims. Only string-valued claims can be matched; use `condition` for non-string claims.

    - `condition: optional string or null`

      CEL expression over claims for logic the structural fields can't express. Must evaluate to a boolean and may reference only the `claims` variable; a constant-true expression (such as `true`) is rejected with 400.

      maxLength: 4096

    - `subject_prefix: optional string or null`

      Match the verified JWT `sub` claim. Exact match unless the value ends with `*`, in which case it is a prefix match. Example: `repo:my-org/my-repo:ref:refs/heads/main`.

      maxLength: 1024

  - `name: string`

    Admin-chosen slug identifier.

  - `oauth_scope: string`

    Space-separated OAuth scopes granted on the minted token.

  - `target: ServiceAccountTarget`

    What this rule targets. Check `type` before reading the other fields. Tokens minted via a rule whose target `type` is `service_account` act as that service account.

    - `type: "service_account"`

    - `service_account_id: string`

      Tagged ID of the service account to mint tokens for.

    - `service_account_name: optional string or null`

      Service account's display name at read time. Ignored on writes.

  - `token_lifetime_seconds: number`

    Lifetime in seconds of access tokens minted via this rule. Minted tokens are capped at `max(60, min(this value, 2 × remaining assertion validity))` seconds.

  - `updated_at: string`

    When this rule was last updated.

    format: date-time

  - `updated_by_actor_id: string or null`

    Tagged ID (`user_`/`svac_`) of the actor that last updated this rule.

  - `workspace_id: string or null`

    Legacy single-workspace binding. Prefer `workspace_ids` and the `/federation_rules/{federation_rule_id}/workspaces` sub-resource for managing workspace enablement.

  - `workspace_ids: array of string`

    Tagged IDs of the workspaces this rule is enabled for. May be empty for older rules that only carry the legacy `workspace_id` binding. Ignored at exchange time when `applies_to_all_workspaces` is true (the list may still be non-empty).
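
Three fields together determine where a retrieved rule is enabled: `applies_to_all_workspaces`, `workspace_ids`, and the legacy `workspace_id`. The sketch below follows the field descriptions above and is not the server's logic. The helper name, output labels, and workspace IDs are hypothetical, and it does not cover a rule that has a legacy `workspace_id` alongside a non-empty `workspace_ids`.

```bash
# Hypothetical helper: prints how a rule applies to one workspace.
# Arguments: workspace to check, applies_to_all_workspaces,
# legacy workspace_id ("" for null), then each entry of workspace_ids.
rule_enablement() {
  local target="$1" all="$2" legacy="$3" ws
  shift 3
  # workspace_ids is ignored when the rule applies to all workspaces.
  if [ "$all" = "true" ]; then
    echo "enabled, membership required"
    return
  fi
  for ws in "$@"; do
    if [ "$ws" = "$target" ]; then
      echo "enabled, membership required"
      return
    fi
  done
  # Rules carrying only the legacy binding do not enforce membership.
  if [ "$#" -eq 0 ] && [ "$legacy" = "$target" ]; then
    echo "enabled, membership not enforced"
    return
  fi
  echo "not enabled"
}

rule_enablement wrkspc_A false "" wrkspc_A wrkspc_B  # prints "enabled, membership required"
rule_enablement wrkspc_A false wrkspc_A              # prints "enabled, membership not enforced"
rule_enablement wrkspc_C false "" wrkspc_A           # prints "not enabled"
```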

#### Example

```bash
# ANTHROPIC_API_KEY must hold an org:admin OAuth access token; Admin API keys are not accepted.
curl "https://api.anthropic.com/v1/organizations/federation_rules/$FEDERATION_RULE_ID" \
    -H 'anthropic-version: 2026-10-21' \
    -H "Authorization: Bearer $ANTHROPIC_API_KEY"
```

##### Response (200)

```json
{
  "id": "fdrl_01SDCCSbTxrXDpWc1phhtcfK",
  "applies_to_all_workspaces": true,
  "archived_at": "2019-12-27T18:11:19.117Z",
  "archived_by_actor_id": "archived_by_actor_id",
  "attributes": {
    "foo": "string"
  },
  "created_at": "2024-10-30T23:58:27.427722Z",
  "created_by_actor_id": "created_by_actor_id",
  "description": "description",
  "issuer_id": "issuer_id",
  "issuer_name": "issuer_name",
  "match": {
    "audience": "audience",
    "claims": {
      "foo": "string"
    },
    "condition": "condition",
    "subject_prefix": "subject_prefix"
  },
  "name": "prod-deploy-pipeline",
  "oauth_scope": "oauth_scope",
  "target": {
    "service_account_id": "svac_01SDCCSbTxrXDpWc1phhtcfK",
    "type": "service_account",
    "service_account_name": "service_account_name"
  },
  "token_lifetime_seconds": 0,
  "type": "federation_rule",
  "updated_at": "2024-10-30T23:58:27.427722Z",
  "updated_by_actor_id": "updated_by_actor_id",
  "workspace_id": "workspace_id",
  "workspace_ids": [
    "string"
  ]
}
```

### Update Federation Rule

**POST** `/v1/organizations/federation_rules/{federation_rule_id}`

**Requires an OAuth access token with the `org:admin` scope**, from `ant auth login --scope org:admin` or a workload identity federation rule; Admin API keys are not accepted. See [Manage WIF with the Admin API](https://platform.claude.com/docs/en/manage-claude/wif-admin-api?sdk=http).

Partially update a federation rule.

`issuer_id` is immutable. `match` and `target` are replaced as whole
objects when set. Referenced service accounts and workspaces must exist
in your organization; invalid references are rejected with a 400 error.
Updating an archived rule also returns 400; create a new rule instead.

Rules on well-known shared issuers (GitHub Actions, GitLab, Buildkite,
Terraform Cloud, Google) must constrain tenant identity via an
identity-bearing claim, a tenant-pinning subject prefix (such as
`repo:YOUR_ORG/...`), or a CEL condition referencing one of those
identity claims (e.g. `claims.repository_owner`). On these issuers the
requirement is re-checked on every update: if an existing rule's stored
match does not yet constrain tenant identity, any update (even a rename
or description change) must also supply a conforming `match` in the same
request.

With an OAuth token, you can manage rules whose `oauth_scope` is
`workspace:developer` or `workspace:inference`. For other scopes, you may
need a Console session. See
[Permissions and constraints](https://platform.claude.com/docs/en/manage-claude/wif-admin-api?sdk=http#permissions-and-constraints).
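
For an older GitHub Actions rule whose stored match does not pin a tenant, a rename has to carry a conforming `match`. A minimal sketch of such a request, assuming `ANTHROPIC_API_KEY` holds an `org:admin` OAuth access token; the helper name and the choice of claims are placeholders.

```bash
# Hypothetical helper: renames a rule and supplies a tenant-pinning match.
# Arguments: rule ID, new name, repository owner.
# The ref claim is a placeholder for conditions the old match already had.
rename_and_pin_rule() {
  # -d @- reads the JSON body from stdin and makes curl send POST.
  curl -sS --fail "https://api.anthropic.com/v1/organizations/federation_rules/$1" \
    -H 'Content-Type: application/json' \
    -H 'anthropic-version: 2026-10-21' \
    -H "Authorization: Bearer $ANTHROPIC_API_KEY" \
    -d @- <<EOF
{
  "name": "$2",
  "match": {
    "claims": {
      "repository_owner": "$3",
      "ref": "refs/heads/main"
    }
  }
}
EOF
}
```

Because `match` is replaced as a whole object, resend every existing condition you want to keep; anything left out is dropped.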

#### Path parameters

- `federation_rule_id: string`

  ID of the federation rule to update.

#### Headers

- `"anthropic-version": optional string`

  The version of the Claude API you want to use.

  Read more about versioning and our version history [here](https://platform.claude.com/docs/en/api/versioning?sdk=http).

#### Body parameters

- `applies_to_all_workspaces: optional boolean or null`

  When true, enables this rule for every workspace in the org (including workspaces created later). Setting `false` is rejected with 400 if no workspace would remain enabled; a rule with only a legacy `workspace_id` binding continues to mint tokens.

- `attributes: optional map[string] or null`

  Replaces the CEL expressions `{name: expr}` extracting named values from claims. Send `null` to clear them. Not yet supported; any non-empty value is rejected with 400.

- `description: optional string or null`

  Replaces the description. Omit to leave unchanged; send `null` to clear (the field is stored as an empty string).

  maxLength: 2000

- `match: optional FederationRuleMatch or null`

  Replaces the entire match object. All populated matcher fields must pass.

  - `audience: optional string or null`

    Exact match against the `aud` claim (any element if array). When omitted, the JWT's `aud` must still equal Anthropic's expected audience for the issuer; setting this field overrides that default.

    maxLength: 1024

  - `claims: optional map[string] or null`

    Exact-match `{claim: value}` pairs against top-level claims. Only string-valued claims can be matched; use `condition` for non-string claims.

  - `condition: optional string or null`

    CEL expression over claims for logic the structural fields can't express. Must evaluate to a boolean and may reference only the `claims` variable; a constant-true expression (such as `true`) is rejected with 400.

    maxLength: 4096

  - `subject_prefix: optional string or null`

    Match the verified JWT `sub` claim. Exact match unless the value ends with `*`, in which case it is a prefix match. Example: `repo:my-org/my-repo:ref:refs/heads/main`.

    maxLength: 1024

- `name: optional string or null`

  Replaces the slug identifier (lowercase, digits, hyphens). Unique within the organization; a duplicate name returns 409.

  minLength: 1, maxLength: 255

- `oauth_scope: optional string or null`

  Replaces the space-separated OAuth scopes granted on minted tokens. With an OAuth token, you can set `workspace:developer` or `workspace:inference`. To set other scopes, such as `org:admin`, you may need a Console session. See [Permissions and constraints](https://platform.claude.com/docs/en/manage-claude/wif-admin-api?sdk=http#permissions-and-constraints).

  minLength: 1

- `target: optional ServiceAccountTarget or null`

  Replaces the entire target object. Currently always a `service_account` target.

  - `type: "service_account"`

  - `service_account_id: string`

    Tagged ID of the service account to mint tokens for.

  - `service_account_name: optional string or null`

    Service account's display name at read time. Ignored on writes.

- `token_lifetime_seconds: optional number or null`

  Replaces the lifetime in seconds for access tokens minted via this rule (60-86400). Minted tokens are capped at `max(60, min(this value, 2 × remaining assertion validity))` seconds.

  minimum: 60, maximum: 86400

- `workspace_id: optional string or null`

  Replaces the existing single workspace enablement (the previous one is removed). Rejected with 400 if the rule is enabled for more than one workspace; use the `/federation_rules/{federation_rule_id}/workspaces` sub-resource instead.
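The `subject_prefix` rule above can be checked locally before you send an update. This is a minimal sketch: `subject_matches` is a hypothetical helper, and it assumes that only a trailing `*` is special and that any other `*` is compared literally.

```bash
# Hypothetical helper: approximates the documented subject_prefix matching.
# Usage: subject_matches PATTERN SUB (exit status 0 means a match).
subject_matches() {
  local pattern="$1" sub="$2" prefix
  case $pattern in
    *\*)
      # Trailing "*": drop it and compare the rest as a literal prefix.
      # Assumption: a "*" anywhere else in the pattern is not a wildcard.
      prefix=${pattern%\*}
      case $sub in
        "$prefix"*) return 0 ;;
        *) return 1 ;;
      esac
      ;;
    *)
      # No trailing "*": the subject must match exactly.
      [ "$sub" = "$pattern" ]
      ;;
  esac
}

if subject_matches 'repo:my-org/my-repo:*' 'repo:my-org/my-repo:ref:refs/heads/main'; then
  echo match   # prints "match"
fi
```

Ending the prefix at a delimiter keeps it narrow: `repo:my-org/my-repo*` would also match a subject that starts with `repo:my-org/my-repo-fork`, while `repo:my-org/my-repo:*` would not.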

#### Returns

- `FederationRule object`

  Authorization rule binding an external OIDC identity to Anthropic.

  At token exchange, the rule evaluates its match conditions and mints an
  OAuth access token for the resolved target. The token is scoped to a single
  workspace where the rule is enabled; when the rule is enabled for more than
  one, the caller chooses the workspace at exchange time. For rules enabled
  via `workspace_ids` or `applies_to_all_workspaces`, the target service
  account must be a member of that workspace (it is implicitly a member of
  the default workspace); rules carrying only the legacy `workspace_id`
  binding do not enforce this membership check.

  - `type: "federation_rule"`

    default: federation_rule

  - `id: string`

    Tagged ID of the federation rule.

  - `applies_to_all_workspaces: boolean`

    When true, this rule is enabled for every workspace in the org (including ones created after the rule). `workspace_ids` is ignored at exchange time.

  - `archived_at: string or null`

    If set, this rule is archived and rejects token exchange.

    format: date-time

  - `archived_by_actor_id: string or null`

    Tagged ID (`user_`/`svac_`) of the actor that archived this rule.

  - `attributes: map[string] or null`

    CEL expressions extracting named values from claims. Not yet supported; always null.

  - `created_at: string`

    When this rule was created.

    format: date-time

  - `created_by_actor_id: string or null`

    Tagged ID (`user_`/`svac_`) of the actor that created this rule.

  - `description: string or null`

    Optional free-text description.

  - `issuer_id: string`

    Tagged ID of the issuer whose tokens this rule accepts.

  - `issuer_name: string or null`

    Issuer's display name at read time.

  - `match: FederationRuleMatch`

    Conditions the verified JWT must satisfy for this rule to apply. All populated matcher fields must pass.

    - `audience: optional string or null`

      Exact match against the `aud` claim (if `aud` is an array, any element may match). When omitted, the JWT's `aud` must still equal Anthropic's expected audience for the issuer; setting this field overrides that default.

      maxLength: 1024

    - `claims: optional map[string] or null`

      Exact-match `{claim: value}` pairs against top-level claims. Only string-valued claims can be matched; use `condition` for non-string claims.

    - `condition: optional string or null`

      CEL expression over claims for logic the structural fields can't express. Must evaluate to a boolean and may reference only the `claims` variable; a constant-true expression (such as `true`) is rejected with 400.

      maxLength: 4096

    - `subject_prefix: optional string or null`

      Matches the verified JWT's `sub` claim. Exact match unless the value ends with `*`, in which case it is a prefix match. Example: `repo:my-org/my-repo:ref:refs/heads/main`.

      maxLength: 1024

  - `name: string`

    Admin-chosen slug identifier.

  - `oauth_scope: string`

    Space-separated OAuth scopes granted on the minted token.

  - `target: ServiceAccountTarget`

    What this rule targets. Check `type` before reading the other fields. Tokens minted via a rule whose target `type` is `service_account` act as that service account.

    - `type: "service_account"`

    - `service_account_id: string`

      Tagged ID of the service account to mint tokens for.

    - `service_account_name: optional string or null`

      Service account's display name at read time. Ignored on writes.

  - `token_lifetime_seconds: number`

    Lifetime in seconds of access tokens minted via this rule. Minted tokens are capped at `max(60, min(this value, 2 × remaining assertion validity))` seconds.

  - `updated_at: string`

    When this rule was last updated.

    format: date-time

  - `updated_by_actor_id: string or null`

    Tagged ID (`user_`/`svac_`) of the actor that last updated this rule.

  - `workspace_id: string or null`

    Legacy single-workspace binding. Prefer `workspace_ids` and the `/federation_rules/{federation_rule_id}/workspaces` sub-resource for managing workspace enablement.

  - `workspace_ids: array of string`

    Tagged IDs of the workspaces this rule is enabled for. May be empty for older rules that only carry the legacy `workspace_id` binding. Ignored at exchange time when `applies_to_all_workspaces` is true (the list may still be non-empty).
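Four of the fields above together decide whether a rule is enabled for a given workspace. The sketch below follows their descriptions. `rule_enabled_for` and the workspace IDs are hypothetical. It does not model match conditions, service account membership, or a rule that has a legacy `workspace_id` alongside a non-empty `workspace_ids`.

```bash
# Hypothetical helper: is the rule enabled for WORKSPACE?
# Usage: rule_enabled_for WORKSPACE ARCHIVED_AT APPLIES_TO_ALL "IDS" LEGACY_ID
# Pass "" for null values; IDS is a space-separated list.
rule_enabled_for() {
  local workspace="$1" archived_at="$2" all="$3" ids="$4" legacy="$5" id

  # Archived rules reject token exchange.
  if [ -n "$archived_at" ]; then return 1; fi

  # applies_to_all_workspaces causes workspace_ids to be ignored.
  if [ "$all" = "true" ]; then return 0; fi

  # Explicit per-workspace enablements (unquoted on purpose, to split the list).
  for id in $ids; do
    if [ "$id" = "$workspace" ]; then return 0; fi
  done

  # A rule with only a legacy workspace_id binding continues to mint.
  [ -z "$ids" ] && [ -n "$legacy" ] && [ "$legacy" = "$workspace" ]
}

if rule_enabled_for wrkspc_b "" false "wrkspc_a wrkspc_b" ""; then
  echo enabled   # prints "enabled"
fi
```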

#### Errors

Any method can also return the general [HTTP errors](https://platform.claude.com/docs/en/api/errors?sdk=http).

Each code below is the value of `error.details.error_code` in the response body.

- `sandbox_egress_restricted` (HTTP status 403)

  The request came from a Claude sandbox with restricted network access, and such sandboxes are not allowed to make this request. Send it from outside the sandbox, or from a sandbox with unrestricted network access.
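A script can branch on `error.details.error_code` rather than on the status code alone. In this minimal sketch, `error_code` is a hypothetical helper and the sample body is trimmed to the one documented path; real error bodies likely carry more fields, so a JSON parser such as `jq` is a sturdier choice than `sed`.

```bash
# Hypothetical helper: print the error_code value from a JSON body on stdin.
error_code() {
  sed -n 's/.*"error_code": *"\([^"]*\)".*/\1/p'
}

# Assumed, trimmed error body containing only the documented path.
body='{"error": {"details": {"error_code": "sandbox_egress_restricted"}}}'

case $(printf '%s\n' "$body" | error_code) in
  sandbox_egress_restricted)
    # Retrying from the same sandbox will not help; change where it runs.
    echo "rerun outside the restricted sandbox"
    ;;
  *)
    echo "see the general HTTP errors"
    ;;
esac
```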

#### Example

```bash
# ANTHROPIC_API_KEY must hold an OAuth access token with the org:admin scope.
curl "https://api.anthropic.com/v1/organizations/federation_rules/$FEDERATION_RULE_ID" \
    -H 'Content-Type: application/json' \
    -H 'anthropic-version: 2026-10-21' \
    -H "Authorization: Bearer $ANTHROPIC_API_KEY" \
    -d '{}'
```
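The request above sends an empty body. The sketch below shows a more typical update: it replaces the match object, clears the description, and sets a shorter lifetime. The helper names, the `environment` and `groups` claims, and all values are hypothetical, and `ANTHROPIC_API_KEY` is assumed to hold an `org:admin` OAuth access token.

```bash
# Hypothetical body. "match" is replaced as a whole, so every matcher you
# want to keep must be sent again. The claim names are placeholders.
update_body() {
  cat <<'JSON'
{
  "description": null,
  "match": {
    "subject_prefix": "repo:my-org/my-repo:*",
    "claims": {"environment": "production"},
    "condition": "'deploy' in claims.groups"
  },
  "token_lifetime_seconds": 900
}
JSON
}

# Hypothetical helper: POST the JSON body in $2 to the rule whose ID is $1.
update_rule() {
  curl -sS --fail "https://api.anthropic.com/v1/organizations/federation_rules/$1" \
    -H 'Content-Type: application/json' \
    -H 'anthropic-version: 2026-10-21' \
    -H "Authorization: Bearer $ANTHROPIC_API_KEY" \
    -d "$2"
}

# Usage: update_rule "$FEDERATION_RULE_ID" "$(update_body)"
```

The string-valued claim goes in `claims`, while the list-valued claim needs `condition`, since `claims` matches only strings.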

##### Response (200)

```json
{
  "id": "fdrl_01SDCCSbTxrXDpWc1phhtcfK",
  "applies_to_all_workspaces": true,
  "archived_at": "2019-12-27T18:11:19.117Z",
  "archived_by_actor_id": "archived_by_actor_id",
  "attributes": {
    "foo": "string"
  },
  "created_at": "2024-10-30T23:58:27.427722Z",
  "created_by_actor_id": "created_by_actor_id",
  "description": "description",
  "issuer_id": "issuer_id",
  "issuer_name": "issuer_name",
  "match": {
    "audience": "audience",
    "claims": {
      "foo": "string"
    },
    "condition": "condition",
    "subject_prefix": "subject_prefix"
  },
  "name": "prod-deploy-pipeline",
  "oauth_scope": "oauth_scope",
  "target": {
    "service_account_id": "svac_01SDCCSbTxrXDpWc1phhtcfK",
    "type": "service_account",
    "service_account_name": "service_account_name"
  },
  "token_lifetime_seconds": 0,
  "type": "federation_rule",
  "updated_at": "2024-10-30T23:58:27.427722Z",
  "updated_by_actor_id": "updated_by_actor_id",
  "workspace_id": "workspace_id",
  "workspace_ids": [
    "string"
  ]
}
```

### Archive Federation Rule

**POST** `/v1/organizations/federation_rules/{federation_rule_id}/archive`

**Requires an OAuth access token with the `org:admin` scope**, from `ant auth login --scope org:admin` or a workload identity federation rule; Admin API keys are not accepted. See [Manage WIF with the Admin API](https://platform.claude.com/docs/en/manage-claude/wif-admin-api?sdk=http).

Archive a federation rule.

Token exchange through this rule stops immediately, but tokens minted
before archiving remain valid until they expire. Idempotent;
re-archiving returns the rule with its original `archived_at`. Archiving
clears the rule's workspace targeting (`workspace_id` and
`workspace_ids` are emptied). With an OAuth token, you can
manage rules whose `oauth_scope` is `workspace:developer` or
`workspace:inference`. For other scopes, you may need a Console session. See
[Permissions and
constraints](https://platform.claude.com/docs/en/manage-claude/wif-admin-api?sdk=http#permissions-and-constraints).
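Because archiving is idempotent, the call should be safe to retry automatically. This minimal sketch retries on transient failures and prints `archived_at`. `archive_rule` and the retry count are hypothetical, the `sed` extraction stands in for a JSON parser, and `ANTHROPIC_API_KEY` is assumed to hold an `org:admin` OAuth access token.

```bash
# Hypothetical helper: archive the rule whose ID is $1 and print archived_at.
archive_rule() {
  local response
  # --retry repeats the request on transient errors; 3 is an arbitrary choice.
  response=$(curl -sS --fail --retry 3 \
    "https://api.anthropic.com/v1/organizations/federation_rules/$1/archive" \
    -X POST \
    -H 'Content-Length: 0' \
    -H 'anthropic-version: 2026-10-21' \
    -H "Authorization: Bearer $ANTHROPIC_API_KEY") || return 1
  printf '%s\n' "$response" | sed -n 's/.*"archived_at": *"\([^"]*\)".*/\1/p'
}

# Usage: archive_rule "$FEDERATION_RULE_ID"
```

Running it twice should print the same timestamp both times.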

#### Path parameters

- `federation_rule_id: string`

  ID of the federation rule to archive.

#### Headers

- `"anthropic-version": optional string`

  The version of the Claude API you want to use.

  Read more about versioning and our version history [here](https://platform.claude.com/docs/en/api/versioning?sdk=http).

#### Returns

- `FederationRule object`

  Authorization rule binding an external OIDC identity to Anthropic.

  At token exchange, the rule evaluates its match conditions and mints an
  OAuth access token for the resolved target. The token is scoped to a single
  workspace where the rule is enabled; when the rule is enabled for more than
  one, the caller chooses the workspace at exchange time. For rules enabled
  via `workspace_ids` or `applies_to_all_workspaces`, the target service
  account must be a member of that workspace (it is implicitly a member of
  the default workspace); rules carrying only the legacy `workspace_id`
  binding do not enforce this membership check.

  - `type: "federation_rule"`

    default: federation_rule

  - `id: string`

    Tagged ID of the federation rule.

  - `applies_to_all_workspaces: boolean`

    When true, this rule is enabled for every workspace in the org (including ones created after the rule). `workspace_ids` is ignored at exchange time.

  - `archived_at: string or null`

    If set, this rule is archived and rejects token exchange.

    format: date-time

  - `archived_by_actor_id: string or null`

    Tagged ID (`user_`/`svac_`) of the actor that archived this rule.

  - `attributes: map[string] or null`

    CEL expressions extracting named values from claims. Not yet supported; always null.

  - `created_at: string`

    When this rule was created.

    format: date-time

  - `created_by_actor_id: string or null`

    Tagged ID (`user_`/`svac_`) of the actor that created this rule.

  - `description: string or null`

    Optional free-text description.

  - `issuer_id: string`

    Tagged ID of the issuer whose tokens this rule accepts.

  - `issuer_name: string or null`

    Issuer's display name at read time.

  - `match: FederationRuleMatch`

    Conditions the verified JWT must satisfy for this rule to apply. All populated matcher fields must pass.

    - `audience: optional string or null`

      Exact match against the `aud` claim (if `aud` is an array, any element may match). When omitted, the JWT's `aud` must still equal Anthropic's expected audience for the issuer; setting this field overrides that default.

      maxLength: 1024

    - `claims: optional map[string] or null`

      Exact-match `{claim: value}` pairs against top-level claims. Only string-valued claims can be matched; use `condition` for non-string claims.

    - `condition: optional string or null`

      CEL expression over claims for logic the structural fields can't express. Must evaluate to a boolean and may reference only the `claims` variable; a constant-true expression (such as `true`) is rejected with 400.

      maxLength: 4096

    - `subject_prefix: optional string or null`

      Matches the verified JWT's `sub` claim. Exact match unless the value ends with `*`, in which case it is a prefix match. Example: `repo:my-org/my-repo:ref:refs/heads/main`.

      maxLength: 1024

  - `name: string`

    Admin-chosen slug identifier.

  - `oauth_scope: string`

    Space-separated OAuth scopes granted on the minted token.

  - `target: ServiceAccountTarget`

    What this rule targets. Check `type` before reading the other fields. Tokens minted via a rule whose target `type` is `service_account` act as that service account.

    - `type: "service_account"`

    - `service_account_id: string`

      Tagged ID of the service account to mint tokens for.

    - `service_account_name: optional string or null`

      Service account's display name at read time. Ignored on writes.

  - `token_lifetime_seconds: number`

    Lifetime in seconds of access tokens minted via this rule. Minted tokens are capped at `max(60, min(this value, 2 × remaining assertion validity))` seconds.

  - `updated_at: string`

    When this rule was last updated.

    format: date-time

  - `updated_by_actor_id: string or null`

    Tagged ID (`user_`/`svac_`) of the actor that last updated this rule.

  - `workspace_id: string or null`

    Legacy single-workspace binding. Prefer `workspace_ids` and the `/federation_rules/{federation_rule_id}/workspaces` sub-resource for managing workspace enablement.

  - `workspace_ids: array of string`

    Tagged IDs of the workspaces this rule is enabled for. May be empty for older rules that only carry the legacy `workspace_id` binding. Ignored at exchange time when `applies_to_all_workspaces` is true (the list may still be non-empty).
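The cap on `token_lifetime_seconds` bounds how long a token minted just before archiving can stay valid. The sketch below evaluates the documented formula; `token_lifetime_cap` and the sample inputs are hypothetical, and both arguments are assumed to be whole seconds.

```bash
# Hypothetical helper: max(60, min(LIFETIME, 2 * REMAINING)).
# Usage: token_lifetime_cap LIFETIME REMAINING_ASSERTION_VALIDITY
token_lifetime_cap() {
  local cap="$1" doubled=$(( 2 * $2 ))
  if [ "$doubled" -lt "$cap" ]; then cap=$doubled; fi   # min(...)
  if [ "$cap" -lt 60 ]; then cap=60; fi                 # max(60, ...)
  echo "$cap"
}

token_lifetime_cap 3600 7200   # prints 3600 (configured lifetime wins)
token_lifetime_cap 3600 300    # prints 600 (twice the remaining validity)
token_lifetime_cap 3600 10     # prints 60 (floor)
```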

#### Errors

Any method can also return the general [HTTP errors](https://platform.claude.com/docs/en/api/errors?sdk=http).

Each code below is the value of `error.details.error_code` in the response body.

- `sandbox_egress_restricted` (HTTP status 403)

  The request came from a Claude sandbox with restricted network access, and such sandboxes are not allowed to make this request. Send it from outside the sandbox, or from a sandbox with unrestricted network access.

#### Example

```bash
# ANTHROPIC_API_KEY must hold an OAuth access token with the org:admin scope.
curl "https://api.anthropic.com/v1/organizations/federation_rules/$FEDERATION_RULE_ID/archive" \
    -X POST \
    -H 'Content-Length: 0' \
    -H 'anthropic-version: 2026-10-21' \
    -H "Authorization: Bearer $ANTHROPIC_API_KEY"
```

##### Response (200)

```json
{
  "id": "fdrl_01SDCCSbTxrXDpWc1phhtcfK",
  "applies_to_all_workspaces": true,
  "archived_at": "2019-12-27T18:11:19.117Z",
  "archived_by_actor_id": "archived_by_actor_id",
  "attributes": {
    "foo": "string"
  },
  "created_at": "2024-10-30T23:58:27.427722Z",
  "created_by_actor_id": "created_by_actor_id",
  "description": "description",
  "issuer_id": "issuer_id",
  "issuer_name": "issuer_name",
  "match": {
    "audience": "audience",
    "claims": {
      "foo": "string"
    },
    "condition": "condition",
    "subject_prefix": "subject_prefix"
  },
  "name": "prod-deploy-pipeline",
  "oauth_scope": "oauth_scope",
  "target": {
    "service_account_id": "svac_01SDCCSbTxrXDpWc1phhtcfK",
    "type": "service_account",
    "service_account_name": "service_account_name"
  },
  "token_lifetime_seconds": 0,
  "type": "federation_rule",
  "updated_at": "2024-10-30T23:58:27.427722Z",
  "updated_by_actor_id": "updated_by_actor_id",
  "workspace_id": "workspace_id",
  "workspace_ids": [
    "string"
  ]
}
```

## Federation › Rules › Workspaces

### Add Federation Rule Workspace

**POST** `/v1/organizations/federation_rules/{federation_rule_id}/workspaces`

**Requires an OAuth access token with the `org:admin` scope**, from `ant auth login --scope org:admin` or a workload identity federation rule; Admin API keys are not accepted. See [Manage WIF with the Admin API](https://platform.claude.com/docs/en/manage-claude/wif-admin-api?sdk=http).

Enable a federation rule for a workspace.

Idempotent; re-enabling returns the existing enablement. The rule and
workspace must both belong to your organization. Membership of the
rule's target service account in this workspace is not checked at
enablement; instead, token exchange into this workspace is rejected unless
the target is a member (it is implicitly a member of the default workspace).
Archived rules are rejected with 400. With an OAuth token, you can
manage rules whose `oauth_scope` is `workspace:developer` or
`workspace:inference`. For other scopes, you may need a Console session. See
[Permissions and
constraints](https://platform.claude.com/docs/en/manage-claude/wif-admin-api?sdk=http#permissions-and-constraints).

#### Path parameters

- `federation_rule_id: string`

  ID of the federation rule.

#### Headers

- `"anthropic-version": optional string`

  The version of the Claude API you want to use.

  Read more about versioning and our version history [here](https://platform.claude.com/docs/en/api/versioning?sdk=http).

#### Body parameters

- `workspace_id: string`

  Tagged ID of the workspace to enable this rule for.

#### Returns

- `FederationRuleWorkspace object`

  - `type: "federation_rule_workspace"`

    default: federation_rule_workspace

  - `created_at: string`

    When this workspace was enabled for the rule.

    format: date-time

  - `created_by_actor_id: string or null`

    Tagged ID (`user_...` or `svac_...`) of the actor that enabled this workspace for the rule, if known.

  - `federation_rule_id: string`

    Tagged ID of the federation rule.

  - `workspace_id: string`

    Tagged ID of the workspace this rule is enabled for.

  - `workspace_name: string or null`

    Workspace display name. Populated when listing; null in the enable response.

#### Errors

Any method can also return the general [HTTP errors](https://platform.claude.com/docs/en/api/errors?sdk=http).

Each code below is the value of `error.details.error_code` in the response body.

- `sandbox_egress_restricted` (HTTP status 403)

  The request came from a Claude sandbox with restricted network access, and such sandboxes are not allowed to make this request. Send it from outside the sandbox, or from a sandbox with unrestricted network access.

#### Example

```bash
# ANTHROPIC_API_KEY must hold an OAuth access token with the org:admin scope.
curl "https://api.anthropic.com/v1/organizations/federation_rules/$FEDERATION_RULE_ID/workspaces" \
    -H 'Content-Type: application/json' \
    -H 'anthropic-version: 2026-10-21' \
    -H "Authorization: Bearer $ANTHROPIC_API_KEY" \
    -d '{
          "workspace_id": "wrkspc_01AbCdEfGhJkLmNpQrStUvWx"
        }'
```

##### Response (200)

```json
{
  "created_at": "2024-10-30T23:58:27.427722Z",
  "created_by_actor_id": "created_by_actor_id",
  "federation_rule_id": "federation_rule_id",
  "type": "federation_rule_workspace",
  "workspace_id": "workspace_id",
  "workspace_name": "workspace_name"
}
```
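Each request enables one workspace, so enabling several takes a loop. The sketch below keeps going after a failure and reports it in the exit status. `enable_workspaces` is a hypothetical helper, and `ANTHROPIC_API_KEY` is assumed to hold an `org:admin` OAuth access token.

```bash
# Hypothetical helper: enable rule $1 for every remaining argument.
enable_workspaces() {
  local rule_id="$1" workspace_id rc=0
  shift
  for workspace_id in "$@"; do
    curl -sS --fail \
      "https://api.anthropic.com/v1/organizations/federation_rules/$rule_id/workspaces" \
      -H 'Content-Type: application/json' \
      -H 'anthropic-version: 2026-10-21' \
      -H "Authorization: Bearer $ANTHROPIC_API_KEY" \
      -d "{\"workspace_id\": \"$workspace_id\"}" ||
      { echo "failed: $workspace_id" >&2; rc=1; }   # record it and continue
  done
  return "$rc"
}

# Usage (placeholder IDs): enable_workspaces "$FEDERATION_RULE_ID" wrkspc_a wrkspc_b
```

Since re-enabling returns the existing enablement, rerunning the whole list after a partial failure should be harmless.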

### List Federation Rule Workspaces

**GET** `/v1/organizations/federation_rules/{federation_rule_id}/workspaces`

**Requires an OAuth access token with the `org:admin` scope**, from `ant auth login --scope org:admin` or a workload identity federation rule; Admin API keys are not accepted. See [Manage WIF with the Admin API](https://platform.claude.com/docs/en/manage-claude/wif-admin-api?sdk=http).

List workspaces where this federation rule is enabled.

Returns all workspace enablements in a single response; the `limit` and
`page` parameters are accepted but have no effect, and `next_page` is
always `null`. Returns explicit per-workspace enablements only; for
rules with `applies_to_all_workspaces` or a legacy single
`workspace_id`, check those fields on the rule itself.
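Because every enablement arrives in one response, no pagination loop is needed. This minimal sketch prints one workspace ID per line. `list_workspace_ids` is a hypothetical helper, the `grep` and `sed` pair stands in for a JSON parser, and `ANTHROPIC_API_KEY` is assumed to hold an `org:admin` OAuth access token.

```bash
# Hypothetical helper: print the explicitly enabled workspace IDs for rule $1.
list_workspace_ids() {
  local response
  response=$(curl -sS --fail \
    "https://api.anthropic.com/v1/organizations/federation_rules/$1/workspaces" \
    -H 'anthropic-version: 2026-10-21' \
    -H "Authorization: Bearer $ANTHROPIC_API_KEY") || return 1
  # Keep each "workspace_id": "..." pair, then strip it down to the value.
  printf '%s\n' "$response" |
    grep -o '"workspace_id": *"[^"]*"' |
    sed 's/.*"\([^"]*\)"$/\1/'
}

# Usage: list_workspace_ids "$FEDERATION_RULE_ID"
```

Empty output means only that the rule has no explicit enablements; it may still be active through `applies_to_all_workspaces` or the legacy `workspace_id`.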

#### Path parameters

- `federation_rule_id: string`

  ID of the federation rule.

#### Query parameters

- `limit: optional number`

  Number of results per page. Accepted but has no effect on this endpoint.

  default: 20, minimum: 1, maximum: 100

- `page: optional string`

  Opaque cursor from a previous response's `next_page`. Accepted but has no effect on this endpoint.

#### Headers

- `"anthropic-version": optional string`

  The version of the Claude API you want to use.

  Read more about versioning and our version history [here](https://platform.claude.com/docs/en/api/versioning?sdk=http).

#### Returns

- `data: array of FederationRuleWorkspace`

  - `type: "federation_rule_workspace"`

    default: federation_rule_workspace

  - `created_at: string`

    When this workspace was enabled for the rule.

    format: date-time

  - `created_by_actor_id: string or null`

    Tagged ID (`user_...` or `svac_...`) of the actor that enabled this workspace for the rule, if known.

  - `federation_rule_id: string`

    Tagged ID of the federation rule.

  - `workspace_id: string`

    Tagged ID of the workspace this rule is enabled for.

  - `workspace_name: string or null`

    Workspace display name. Populated when listing; null in the enable response.

- `next_page: string or null`

  Opaque cursor for the next page. Always `null` on this endpoint, since all results are returned in a single response.

#### Example

```bash
# ANTHROPIC_API_KEY must hold an OAuth access token with the org:admin scope.
curl "https://api.anthropic.com/v1/organizations/federation_rules/$FEDERATION_RULE_ID/workspaces" \
    -H 'anthropic-version: 2026-10-21' \
    -H "Authorization: Bearer $ANTHROPIC_API_KEY"
```

##### Response (200)

```json
{
  "data": [
    {
      "created_at": "2024-10-30T23:58:27.427722Z",
      "created_by_actor_id": "created_by_actor_id",
      "federation_rule_id": "federation_rule_id",
      "type": "federation_rule_workspace",
      "workspace_id": "workspace_id",
      "workspace_name": "workspace_name"
    }
  ],
  "next_page": "next_page"
}
```

### Remove Federation Rule Workspace

**DELETE** `/v1/organizations/federation_rules/{federation_rule_id}/workspaces/{workspace_id}`

**Requires an OAuth access token with the `org:admin` scope**, from `ant auth login --scope org:admin` or a workload identity federation rule; Admin API keys are not accepted. See [Manage WIF with the Admin API](https://platform.claude.com/docs/en/manage-claude/wif-admin-api?sdk=http).

Disable a federation rule for a workspace.

Idempotent; succeeds even if the enablement was already removed. With an
OAuth token, you can manage rules whose `oauth_scope` is
`workspace:developer` or `workspace:inference`. For other scopes, you may
need a Console session. See [Permissions and
constraints](https://platform.claude.com/docs/en/manage-claude/wif-admin-api?sdk=http#permissions-and-constraints).
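Combined with the add endpoint, this call can move a rule from one workspace to another. The sketch below adds the new workspace before removing the old one, so the rule keeps at least one enablement throughout. `move_rule` is a hypothetical helper, and `ANTHROPIC_API_KEY` is assumed to hold an `org:admin` OAuth access token.

```bash
# Hypothetical helper: move rule $1 from workspace $2 to workspace $3.
move_rule() {
  local base="https://api.anthropic.com/v1/organizations/federation_rules/$1/workspaces"

  # Enable the new workspace first; stop if that fails.
  curl -sS --fail "$base" \
    -H 'Content-Type: application/json' \
    -H 'anthropic-version: 2026-10-21' \
    -H "Authorization: Bearer $ANTHROPIC_API_KEY" \
    -d "{\"workspace_id\": \"$3\"}" || return 1

  # Then disable the old workspace.
  curl -sS --fail "$base/$2" \
    -X DELETE \
    -H 'anthropic-version: 2026-10-21' \
    -H "Authorization: Bearer $ANTHROPIC_API_KEY"
}

# Usage (placeholder IDs): move_rule "$FEDERATION_RULE_ID" wrkspc_old wrkspc_new
```

Both calls are idempotent, so an interrupted move can be rerun from the start.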

#### Path parameters

- `federation_rule_id: string`

  ID of the federation rule.

- `workspace_id: string`

  ID of the workspace to disable the rule for.

#### Headers

- `"anthropic-version": optional string`

  The version of the Claude API you want to use.

  Read more about versioning and our version history [here](https://platform.claude.com/docs/en/api/versioning?sdk=http).

#### Returns

- `type: "federation_rule_workspace_deleted"`

  default: federation_rule_workspace_deleted

- `federation_rule_id: string`

  Tagged ID of the federation rule.

- `workspace_id: string`

  Tagged ID of the workspace named in the delete request. Removal is idempotent.

#### Errors

Any method can also return the general [HTTP errors](https://platform.claude.com/docs/en/api/errors?sdk=http).

Each code below is the value of `error.details.error_code` in the response body.

- `sandbox_egress_restricted` (HTTP status 403)

  The request came from a Claude sandbox with restricted network access, and such sandboxes are not allowed to make this request. Send it from outside the sandbox, or from a sandbox with unrestricted network access.

#### Example

```bash
# ANTHROPIC_API_KEY must hold an OAuth access token with the org:admin scope.
curl "https://api.anthropic.com/v1/organizations/federation_rules/$FEDERATION_RULE_ID/workspaces/$WORKSPACE_ID" \
    -X DELETE \
    -H 'anthropic-version: 2026-10-21' \
    -H "Authorization: Bearer $ANTHROPIC_API_KEY"
```

##### Response (200)

```json
{
  "federation_rule_id": "federation_rule_id",
  "type": "federation_rule_workspace_deleted",
  "workspace_id": "workspace_id"
}
```