---
title: Get Activity Summaries
url: https://platform.claude.com/docs/en/api/organization/analytics/summaries/list
---

# Get Activity Summaries

**GET** `/v1/organizations/analytics/summaries`

Get organization-wide activity summaries for a date range.

Returns one entry per day in `data`, from `starting_date` (inclusive) to
`ending_date` (exclusive), using the same `data` / `next_page` envelope as the
other analytics list endpoints. The series is currently returned in full, so
`next_page` is always null.

Data is typically available with a 1-day lag and may be revised by a few
percent over the following days. When `ending_date` is omitted, it defaults to
the day after the most recent available day, so the last entry covers the most
recent available day. The series can be scoped to an RBAC group via
`filter[]=rbac_group_id:{id}`.

Available to organizations on a Claude Enterprise plan. Requires an API key
with the `read:analytics` scope.
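
Because the range includes `starting_date` but excludes `ending_date`, it is easy to be off by one day. This minimal sketch lists the days a given range should cover. `expected_days` is a hypothetical helper rather than part of the API, and it assumes GNU `date` (for the `-d` option).

```bash
# Hypothetical helper; assumes GNU date.
# Prints each UTC day in the half-open range [starting_date, ending_date).
expected_days() {
  t=$(date -u -d "$1" +%s)    # UTC midnight of starting_date (inclusive)
  end=$(date -u -d "$2" +%s)  # UTC midnight of ending_date (exclusive)
  while [ "$t" -lt "$end" ]; do
    date -u -d "@$t" +%F
    t=$((t + 86400))          # advance by one UTC day
  done
}

expected_days 2026-09-01 2026-09-04
# 2026-09-01
# 2026-09-02
# 2026-09-03
```

To include a particular day as the last entry, set `ending_date` to the day after it.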

## Query parameters

- `starting_date: string`

  UTC date in YYYY-MM-DD format. Start of the date range (inclusive). Must be no earlier than 2026-01-01. Data is typically available with a 1-day lag and may be revised by a few percent over the following days. The lag varies by query; the error for a too-recent date names the latest available day.

  format: date

- `ending_date: optional string`

  UTC date in YYYY-MM-DD format. End of the date range (exclusive). Data is typically available with a 1-day lag, so this can be at most today. When omitted, it defaults to the day after the most recent available day (typically today), so the last entry covers the most recent available day. Data may be revised by a few percent over the following days. The range may span at most 366 days.

  format: date

- `"filter[]": optional array of string`

  Filters in the form `dimension:value`. Only `rbac_group_id` is supported (e.g. `filter[]=rbac_group_id:{id}`); repeat the parameter to OR across groups. Scopes the whole day series to members of the matching group(s), re-aggregated from member-level activity. Org-wide seat and invite fields, and the adoption rates derived from them, are null on scoped rows. `rbac_group_id` accepts either the tagged ID (`rbac_group_...`, as emitted in responses and by the spend-limits API) or a bare group UUID, and matches users who held the group at any point during each UTC day (time-of-usage attribution). At most 100 entries.

  maxItems: 100

- `limit: optional number`

  Number of results per page (1-1000, default 100). The day series (at most 366 entries) is currently returned in full in a single page, so `limit` does not yet shorten it.

  minimum: 1, maximum: 1000

- `page: optional string`

  Opaque cursor from a previous response's `next_page` field. `next_page` is currently always null, so there is never a cursor to send.
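
The documented limits on these parameters can be checked before sending a request. This is a rough client-side sketch: `check_summaries_params` is a hypothetical helper, and it assumes GNU `date`.

```bash
# Hypothetical helper; assumes GNU date.
# Usage: check_summaries_params STARTING_DATE ENDING_DATE [GROUP_ID...]
check_summaries_params() {
  start_s=$(date -u -d "$1" +%s) || return 1
  end_s=$(date -u -d "$2" +%s) || return 1
  shift 2
  min_s=$(date -u -d 2026-01-01 +%s)
  span=$(( (end_s - start_s) / 86400 ))  # number of days in [start, end)

  if [ "$start_s" -lt "$min_s" ]; then
    echo "starting_date is earlier than 2026-01-01" >&2
    return 1
  fi
  # The range may span at most 366 days.
  if [ "$span" -gt 366 ]; then
    echo "range may span at most 366 days, got $span" >&2
    return 1
  fi
  # Remaining arguments are group IDs, one filter[] entry each.
  if [ "$#" -gt 100 ]; then
    echo "at most 100 filter[] entries are allowed" >&2
    return 1
  fi
  echo ok
}

check_summaries_params 2026-09-01 2026-09-08  # ok
```

The sketch leaves too-recent dates to the server, since the lag varies by query and the error names the latest available day.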

## Headers

- `"anthropic-version": optional string`

  The version of the Claude API you want to use.

  Read more in the [versioning and version history documentation](https://platform.claude.com/docs/en/api/versioning?sdk=http).

## Returns

- `data: array of AnalyticsSingleDayActivitySummary`

  One entry per day in the requested range, ascending by date.

  - `assigned_seat_count: number or null`

    Number of seats currently assigned to members. Null when the response is scoped to an RBAC group, because seat assignment is org-wide and has no per-group analogue.

  - `cowork_daily_active_user_count: number`

    Number of users with Cowork activity on the requested day.

  - `cowork_monthly_active_user_count: number`

    Number of users with Cowork activity in the 30-day rolling window.

  - `cowork_weekly_active_user_count: number`

    Number of users with Cowork activity in the 7-day rolling window.

  - `daily_active_user_count: number`

    Number of users with token consumption on the requested day.

  - `daily_adoption_rate: number or null`

    Percentage of assigned seats with activity on the requested day (`DAU / assigned_seat_count * 100`). Null when the response is scoped to an RBAC group.

  - `ending_at: string`

    End of the aggregation period (exclusive), UTC midnight in RFC 3339 format (e.g. `2026-01-16T00:00:00Z`).

    format: date-time

  - `monthly_active_user_count: number`

    Number of users with token consumption in the 30-day rolling window.

  - `monthly_adoption_rate: number or null`

    Percentage of assigned seats with activity in the 30-day rolling window (`MAU / assigned_seat_count * 100`). Null when the response is scoped to an RBAC group.

  - `pending_invite_count: number or null`

    Number of pending invitations to join the organization. Null when the response is scoped to an RBAC group.

  - `starting_at: string`

    Start of the aggregation period (inclusive), UTC midnight in RFC 3339 format (e.g. `2026-01-15T00:00:00Z`).

    format: date-time

  - `weekly_active_user_count: number`

    Number of users with token consumption in the 7-day rolling window.

  - `weekly_adoption_rate: number or null`

    Percentage of assigned seats with activity in the 7-day rolling window (`WAU / assigned_seat_count * 100`). Null when the response is scoped to an RBAC group.

  - `chat_cowork_unified_daily_active_user_count: optional number or null`

    Number of users with activity in Chat and Cowork unified on the requested day. Omitted from the response where Chat and Cowork unified is not available.

  - `chat_cowork_unified_monthly_active_user_count: optional number or null`

    Number of users with activity in Chat and Cowork unified in the 28-day rolling window (30 days when the request filters by `rbac_group_id`). Omitted from the response where Chat and Cowork unified is not available.

  - `chat_cowork_unified_weekly_active_user_count: optional number or null`

    Number of users with activity in Chat and Cowork unified in the 7-day rolling window. Omitted from the response where Chat and Cowork unified is not available.

  - `chat_daily_active_user_count: optional number or null`

    Number of users with claude.ai (chat) activity on the requested day. Omitted from the response while the per-product breakdown is not enabled for this organization.

  - `chat_monthly_active_user_count: optional number or null`

    Number of users with claude.ai (chat) activity in the 30-day rolling window. Omitted from the response while the per-product breakdown is not enabled for this organization.

  - `chat_weekly_active_user_count: optional number or null`

    Number of users with claude.ai (chat) activity in the 7-day rolling window. Omitted from the response while the per-product breakdown is not enabled for this organization.

  - `claude_code_daily_active_user_count: optional number or null`

    Number of users with Claude Code activity on the requested day. Omitted from the response while the per-product breakdown is not enabled for this organization.

  - `claude_code_monthly_active_user_count: optional number or null`

    Number of users with Claude Code activity in the 30-day rolling window. Omitted from the response while the per-product breakdown is not enabled for this organization.

  - `claude_code_weekly_active_user_count: optional number or null`

    Number of users with Claude Code activity in the 7-day rolling window. Omitted from the response while the per-product breakdown is not enabled for this organization.

  - `claude_design_daily_active_user_count: optional number or null`

    Number of users with Claude Design activity on the requested day. Omitted from the response while the per-product breakdown is not enabled for this organization.

  - `claude_design_monthly_active_user_count: optional number or null`

    Number of users with Claude Design activity in the 30-day rolling window. Omitted from the response while the per-product breakdown is not enabled for this organization.

  - `claude_design_weekly_active_user_count: optional number or null`

    Number of users with Claude Design activity in the 7-day rolling window. Omitted from the response while the per-product breakdown is not enabled for this organization.

  - `claude_tag_daily_active_user_count: optional number or null`

    Number of Slack users active in Claude Tag on the requested day. Counts distinct Slack users, including users who have not linked a Claude account, so it can exceed `daily_active_user_count` and `assigned_seat_count`. Null on a day with no measured value, when Claude Tag data cannot be read for the request, and when the response is scoped to an RBAC group, because an unlinked user belongs to no group. Omitted from the response on deployments that do not offer Claude Tag reporting.

  - `claude_tag_monthly_active_user_count: optional number or null`

    Number of Slack users active in Claude Tag in the 28-day rolling window. Counts distinct Slack users, including users who have not linked a Claude account, so it can exceed `daily_active_user_count` and `assigned_seat_count`. Null on a day with no measured value, when Claude Tag data cannot be read for the request, and when the response is scoped to an RBAC group, because an unlinked user belongs to no group. Omitted from the response on deployments that do not offer Claude Tag reporting.

  - `claude_tag_weekly_active_user_count: optional number or null`

    Number of Slack users active in Claude Tag in the 7-day rolling window. Counts distinct Slack users, including users who have not linked a Claude account, so it can exceed `daily_active_user_count` and `assigned_seat_count`. Null on a day with no measured value, when Claude Tag data cannot be read for the request, and when the response is scoped to an RBAC group, because an unlinked user belongs to no group. Omitted from the response on deployments that do not offer Claude Tag reporting.

  - `office_agent_daily_active_user_count: optional number or null`

    Number of users with Claude in Office activity on the requested day. Omitted from the response while the per-product breakdown is not enabled for this organization.

  - `office_agent_monthly_active_user_count: optional number or null`

    Number of users with Claude in Office activity in the 30-day rolling window. Omitted from the response while the per-product breakdown is not enabled for this organization.

  - `office_agent_weekly_active_user_count: optional number or null`

    Number of users with Claude in Office activity in the 7-day rolling window. Omitted from the response while the per-product breakdown is not enabled for this organization.

  - `science_daily_active_user_count: optional number or null`

    Number of users with Claude Science activity on the requested day. Omitted from the response while the per-product breakdown is not enabled for this organization.

  - `science_entitled_user_count: optional number or null`

    Number of users with a Claude Science seat entitlement (per-seat RBAC) at the time of the daily snapshot. This count is the top of the Claude Science usage funnel and is independent of the org-level Claude Science toggle. Null when the response is scoped to an RBAC group, because entitlement is org-wide and has no per-group analogue. Omitted from the response while the per-product breakdown is not enabled for this organization.

  - `science_monthly_active_user_count: optional number or null`

    Number of users with Claude Science activity in the 30-day rolling window. Omitted from the response while the per-product breakdown is not enabled for this organization.

  - `science_weekly_active_user_count: optional number or null`

    Number of users with Claude Science activity in the 7-day rolling window. Omitted from the response while the per-product breakdown is not enabled for this organization.

- `next_page: string or null`

  Opaque cursor for the next page, or null if no more results. Currently always null: the day series is returned in full.
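
The three adoption rates share one formula: active users divided by `assigned_seat_count`, times 100. This minimal sketch reproduces that arithmetic and the null case for RBAC-scoped rows. `adoption_rate` is a hypothetical helper; the sample numbers are for illustration.

```bash
# Hypothetical helper. Usage: adoption_rate ACTIVE_USERS ASSIGNED_SEAT_COUNT
adoption_rate() {
  active=$1
  seats=$2
  # Scoped rows have a null seat count.
  if [ "$seats" = "null" ]; then
    echo null
    return 0
  fi
  awk -v a="$active" -v s="$seats" 'BEGIN { print a / s * 100 }'
}

# Illustrative values, not real data.
adoption_rate 45 120   # 37.5
adoption_rate 45 null  # null
```

Passing the daily, weekly, or monthly active user count as the first argument gives the corresponding rate.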

## Example

```bash
curl -G https://api.anthropic.com/v1/organizations/analytics/summaries \
    -H 'anthropic-version: 2026-10-21' \
    -H "Authorization: Bearer $ANTHROPIC_API_KEY" \
    -d 'starting_date=2026-09-01'
```
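
To scope the series to one or more RBAC groups, repeat `filter[]` once per group. A minimal sketch, reusing the URL and headers from the request above; `get_group_summaries` is a hypothetical helper and the group IDs in the usage comment are placeholders.

```bash
# Hypothetical helper.
# Usage: get_group_summaries STARTING_DATE ENDING_DATE GROUP_ID...
get_group_summaries() {
  start=$1
  end=$2
  shift 2
  # Replace each group ID argument with a --data-urlencode pair.
  # curl encodes only the value, so the name filter[] is pre-encoded here.
  for group in "$@"; do
    set -- "$@" --data-urlencode "filter%5B%5D=rbac_group_id:$group"
    shift
  done
  curl -G --fail --silent --show-error \
    https://api.anthropic.com/v1/organizations/analytics/summaries \
    -H 'anthropic-version: 2026-10-21' \
    -H "Authorization: Bearer $ANTHROPIC_API_KEY" \
    -d "starting_date=$start" \
    -d "ending_date=$end" \
    "$@"
}

# Placeholder group IDs; members of either group are counted (OR):
# get_group_summaries 2026-09-01 2026-09-08 rbac_group_AAA rbac_group_BBB
```

On these scoped rows, expect the seat, invite, and adoption rate fields to be null.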

### Response (200)

```json
{
  "data": [
    {
      "assigned_seat_count": 0,
      "cowork_daily_active_user_count": 0,
      "cowork_monthly_active_user_count": 0,
      "cowork_weekly_active_user_count": 0,
      "daily_active_user_count": 0,
      "daily_adoption_rate": 0,
      "ending_at": "2019-12-27T18:11:19.117Z",
      "monthly_active_user_count": 0,
      "monthly_adoption_rate": 0,
      "pending_invite_count": 0,
      "starting_at": "2019-12-27T18:11:19.117Z",
      "weekly_active_user_count": 0,
      "weekly_adoption_rate": 0,
      "chat_cowork_unified_daily_active_user_count": 0,
      "chat_cowork_unified_monthly_active_user_count": 0,
      "chat_cowork_unified_weekly_active_user_count": 0,
      "chat_daily_active_user_count": 0,
      "chat_monthly_active_user_count": 0,
      "chat_weekly_active_user_count": 0,
      "claude_code_daily_active_user_count": 0,
      "claude_code_monthly_active_user_count": 0,
      "claude_code_weekly_active_user_count": 0,
      "claude_design_daily_active_user_count": 0,
      "claude_design_monthly_active_user_count": 0,
      "claude_design_weekly_active_user_count": 0,
      "claude_tag_daily_active_user_count": 0,
      "claude_tag_monthly_active_user_count": 0,
      "claude_tag_weekly_active_user_count": 0,
      "office_agent_daily_active_user_count": 0,
      "office_agent_monthly_active_user_count": 0,
      "office_agent_weekly_active_user_count": 0,
      "science_daily_active_user_count": 0,
      "science_entitled_user_count": 0,
      "science_monthly_active_user_count": 0,
      "science_weekly_active_user_count": 0
    }
  ],
  "next_page": "next_page"
}
```
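
Some fields can be null and the per-product fields can be omitted entirely, so consumers should tolerate both. This sketch flattens the response into CSV, assuming `jq` is installed; `summaries_to_csv`, the column names, and `response.json` are hypothetical.

```bash
# Hypothetical helper; assumes jq. Reads a response body on stdin, writes CSV.
summaries_to_csv() {
  jq -r '
    ["date", "dau", "daily_adoption_rate", "claude_code_dau"],
    (.data[] | [
      .starting_at[0:10],                   # YYYY-MM-DD part of the timestamp
      .daily_active_user_count,
      .daily_adoption_rate,                 # null on RBAC-scoped rows
      .claude_code_daily_active_user_count  # null here if the key is omitted
    ])
    | @csv'
}

# Example with a saved response body (hypothetical file name):
# summaries_to_csv < response.json
```

Both null and omitted fields become empty cells. To tell them apart, test the key with `has("claude_code_daily_active_user_count")` inside the filter.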