---
title: Get Artifact Activity
url: https://platform.claude.com/docs/en/api/organization/analytics/artifacts/list
---

# Get Artifact Activity

**GET** `/v1/organizations/analytics/artifacts`

Get artifact-creation activity for a given day, broken out by MIME type.

Returns the organization's full (`artifact_type`, `is_shared`) cube: rows of
counts bucketed by those two fields. Use `group_by[]` to break the cube out
per product, per member, or per RBAC group, and `filter[]` to scope it. Only
grouped queries paginate; for ungrouped queries `next_page` is null. Requires
an API key with the `read:analytics` scope.
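
As a minimal sketch of working with the cube, the function below collapses the `artifact_type` dimension and totals an ungrouped response by `is_shared`. The name `totals_by_sharing` is hypothetical, `jq` is assumed to be installed, and the sums assume each artifact is counted in exactly one (`artifact_type`, `is_shared`) bucket.

```bash
# Hypothetical helper (assumes jq). Reads an ungrouped response on stdin and
# prints one tab-separated line per sharing state: label, created, published.
# Assumption: each artifact falls in exactly one bucket, so these counts add up.
totals_by_sharing() {
  jq -r '
    .data
    | group_by(.is_shared)
    | .[]
    | [ (if .[0].is_shared then "shared" else "unshared" end),
        (map(.artifacts_created_count) | add),
        (map(.published_artifacts_created_count) | add) ]
    | @tsv'
}
```

The sketch leaves `distinct_user_count` out of the totals on purpose: one user can create artifacts in several buckets, so adding those values could count that user more than once.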

## Query parameters

- `date: string`

  The day to get artifact activity for, as a UTC date in YYYY-MM-DD format, no earlier than 2026-01-01. Data is typically available with a 1-day lag and may be revised by a few percent over the following days. The lag varies by query; the error for a too-recent date names the latest available day.

  format: date

- `"filter[]": optional array of string`

  Filters in the form `dimension:value`, e.g. `filter[]=rbac_group_id:{id}`. Repeat the parameter to combine filters: values for the same dimension are ORed, and different dimensions are ANDed. An unsupported dimension returns 400. At most 100 entries. Supported dimensions on this endpoint and their value forms:

  - `artifact_type`: a canonical artifact MIME type (e.g. `text/markdown`) or `other`.

  - `is_shared`: `true` or `false`.

  - `product`: `chat_cowork_unified`, `chat`, `claude_code`, or `cowork` (the surfaces that create artifacts). `chat_cowork_unified` is accepted only where Chat and Cowork unified is available.

  - `rbac_group_id`: the tagged id (`rbac_group_...`, as emitted in responses and by the spend-limits API) or a bare group UUID. Matches users who held the group at any point during each covered UTC day (time-of-usage attribution).

  - `user_id`: a tagged user id (`user_...`), as emitted in responses.

  maxItems: 100

- `"group_by[]": optional array of AnalyticsArtifactGroupBy`

  Dimensions to break results out by: any combination of `product`, `user_id`, and `rbac_group_id`. The ungrouped artifact-type cube is finite and returned in full; grouped queries multiply the cube by each requested dimension and paginate via `next_page`. `product` takes the values `chat_cowork_unified`, `chat`, `claude_code`, or `cowork` (the surfaces that create artifacts). `rbac_group_id` attributes a user to every group they held at any point during the requested UTC day, so grouped rows are not an exclusive partition: a user in two groups is counted under both. At most 100 entries.

  maxItems: 100

  - `"product"`

  - `"rbac_group_id"`

  - `"user_id"`

- `limit: optional number`

  Maximum rows to return (1-1000, default 100). The ungrouped artifact-type cube is finite and returned in full; `limit` is the page size only when `group_by[]` multiplies the cube.

  minimum: 1, maximum: 1000

- `page: optional string`

  Opaque cursor from a previous response's `next_page` field. Valid only with `group_by[]`, because the ungrouped cube is never paginated.
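
The parameters above can be combined as in this minimal sketch, which requests shared artifacts from either `chat` or `cowork`, grouped by product. The function names `artifact_activity` and `shared_by_product` are hypothetical, the client-side date check is an optional convenience, and the URL and headers are copied from this page's example request.

```bash
# Hypothetical wrapper. Usage: artifact_activity DATE [extra curl arguments...]
artifact_activity() {
  local day=$1
  shift
  # Same-format ISO dates sort as strings, so a string comparison is enough.
  if [[ ! $day =~ ^[0-9]{4}-[0-9]{2}-[0-9]{2}$ || $day < 2026-01-01 ]]; then
    echo "date must be YYYY-MM-DD and no earlier than 2026-01-01" >&2
    return 2
  fi
  curl -sS -G https://api.anthropic.com/v1/organizations/analytics/artifacts \
    -H 'anthropic-version: 2026-10-21' \
    -H "Authorization: Bearer $ANTHROPIC_API_KEY" \
    --data-urlencode "date=$day" \
    "$@"
}

# Hypothetical query: (product = chat OR product = cowork) AND is_shared = true,
# broken out by product. Returns only the first page of up to 1000 rows.
shared_by_product() {
  artifact_activity "$1" \
    --data-urlencode 'filter[]=product:chat' \
    --data-urlencode 'filter[]=product:cowork' \
    --data-urlencode 'filter[]=is_shared:true' \
    --data-urlencode 'group_by[]=product' \
    --data-urlencode 'limit=1000'
}
```

Call it as `shared_by_product 2026-09-01`. With `-G`, curl appends the data to the query string, and `--data-urlencode` escapes the value part, which matters for MIME types such as `image/svg+xml`, where a raw `+` may be read as a space.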

## Headers

- `"anthropic-version": optional string`

  The version of the Claude API you want to use.

  Read more about [versioning and our version history](https://platform.claude.com/docs/en/api/versioning?sdk=http).

## Returns

- `data: array of AnalyticsArtifactActivity`

  - `artifact_type: string`

    Canonical artifact MIME type (e.g. `text/markdown`, `application/vnd.ant.react`, `image/svg+xml`), or `other`. Claude Code and Cowork artifacts report as `text/html`.

  - `artifacts_created_count: number`

    Number of artifacts created in this bucket on the requested day.

  - `distinct_user_count: number`

    Number of distinct users who created artifacts in this bucket on the requested day.

  - `is_shared: boolean`

    Whether the artifacts in this bucket have ever been shared. A Claude Code or Cowork artifact counts as shared once anyone beyond its creator may open it: named members, the whole organization, or anyone with the link.

  - `published_artifacts_created_count: number`

    Number of the artifacts counted in `artifacts_created_count` that have been published (for Claude Code and Cowork artifacts: open to anyone with the link). Never exceeds `artifacts_created_count`.

  - `product: optional string or null`

    Product that produced this row's activity. Present only when the request grouped by `product`. One of the canonical Cost & Usage product names: `chat`, `claude_code`, `cowork`, `office_agent`, or `chat_cowork_unified` (Chat and Cowork unified). An `office_agent` row's per-surface breakdown is in its `office_metrics`. The values that occur depend on the endpoint:

    - On `/artifacts`, only `chat`, `claude_code`, `cowork`, and `chat_cowork_unified` occur (the surfaces that create artifacts).

    - On `/plugins`, only `cowork`, `claude_code`, and `chat_cowork_unified` occur (the only surfaces with plugin attribution).

    - `/apps/chat/projects` does not support the product dimension; a `product` entry in `group_by[]` or `filter[]` there is rejected.

  - `rbac_group_id: optional string or null`

    Tagged RBAC group identifier (`rbac_group_...`), matching the spend-limits API spelling. Present only when the request grouped by `rbac_group_id`.

  - `rbac_group_name: optional string or null`

    Resolved RBAC group display name, alongside `rbac_group_id` when name resolution is available. Null if the group has been deleted or its name could not be resolved; `rbac_group_id` remains the stable key.

  - `user_id: optional string or null`

    Tagged user identifier (e.g. `user_...`). Present only when the request grouped by `user_id`.

- `next_page: string or null`

  Cursor for the next page of a grouped query; always null for the ungrouped artifact-type cube, which is returned in full.
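
For a response grouped by `rbac_group_id`, one reasonable approach is to key on the stable id and use the display name only as a label. This minimal sketch assumes `jq` is installed; the name `totals_by_group` and the `(no group id)` label are hypothetical, and it covers only the rows in a single response page.

```bash
# Hypothetical helper (assumes jq). Reads one page of a response grouped by
# rbac_group_id on stdin and prints: label, artifacts created (tab-separated).
# Rows are keyed by rbac_group_id; the label falls back to the id when
# rbac_group_name is null, and to a placeholder when the id is null too.
totals_by_group() {
  jq -r '
    .data
    | group_by(.rbac_group_id)
    | .[]
    | [ (.[0].rbac_group_name // .[0].rbac_group_id // "(no group id)"),
        (map(.artifacts_created_count) | add) ]
    | @tsv'
}
```

Because a user is attributed to every group they held that day, the per-group totals may add up to more than the organization total. An ungrouped query is the safer source for organization-wide numbers.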

## Example

```bash
# ANTHROPIC_API_KEY must hold a key with the read:analytics scope.
curl -G https://api.anthropic.com/v1/organizations/analytics/artifacts \
    -H 'anthropic-version: 2026-10-21' \
    -H "Authorization: Bearer $ANTHROPIC_API_KEY" \
    -d 'date=2026-09-01'
```

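### Response (200)

The values are placeholders that show every field. For the ungrouped request above, the group-by fields (`product`, `rbac_group_id`, `rbac_group_name`, `user_id`) are not present and `next_page` is null.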

```json
{
  "data": [
    {
      "artifact_type": "artifact_type",
      "artifacts_created_count": 0,
      "distinct_user_count": 0,
      "is_shared": true,
      "published_artifacts_created_count": 0,
      "product": "product",
      "rbac_group_id": "rbac_group_id",
      "rbac_group_name": "rbac_group_name",
      "user_id": "user_id"
    }
  ],
  "next_page": "next_page"
}
```
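
A non-null `next_page` means a grouped query has more rows. The loop below is a minimal sketch of following the cursor until it is null. The name `fetch_grouped_rows` is hypothetical, `jq` is assumed to be installed, and each request sends `date` and `group_by[]` alongside `page`, since `date` is required and `page` is only valid with `group_by[]`.

```bash
# Hypothetical helper (assumes jq). Usage: fetch_grouped_rows DATE DIMENSION
# Prints every row of a grouped query as one compact JSON object per line.
fetch_grouped_rows() {
  local day=$1 dimension=$2 page="" body
  while :; do
    # date is required and page is only valid with group_by[], so each request sends both.
    # The page parameter is omitted on the first request, while $page is empty.
    body=$(curl -fsS -G https://api.anthropic.com/v1/organizations/analytics/artifacts \
      -H 'anthropic-version: 2026-10-21' \
      -H "Authorization: Bearer $ANTHROPIC_API_KEY" \
      --data-urlencode "date=$day" \
      --data-urlencode "group_by[]=$dimension" \
      --data-urlencode 'limit=1000' \
      ${page:+--data-urlencode "page=$page"}) || return 1
    jq -c '.data[]' <<<"$body"
    # A null next_page becomes an empty string, which ends the loop.
    page=$(jq -r '.next_page // empty' <<<"$body")
    [ -n "$page" ] || break
  done
}
```

Call it as `fetch_grouped_rows 2026-09-01 user_id`. The cursor is opaque, so the sketch passes it back unchanged, and `-f` makes curl exit non-zero on an HTTP error such as a 400 so the loop stops.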