---
title: Get Chat Project Usage
url: https://platform.claude.com/docs/en/api/organization/analytics/apps/chat/projects/list
---

# Get Chat Project Usage

**GET** `/v1/organizations/analytics/apps/chat/projects`

Get per-project activity for a given day or date range, with cursor-based pagination.

Returns activity metrics for each project in the organization, sorted by
project ID. Use `group_by[]` to break projects out per member or per RBAC
group, and `filter[]` to scope results; the parameter descriptions list the
supported dimensions. Available to organizations on a Claude Enterprise
plan. Requires an API key with the `read:analytics` scope.

## Query parameters

- `date: optional string`

  UTC date in YYYY-MM-DD format. The day to get project activity for. Data is typically available with a 1-day lag (varies by query; the error for a too-recent date names the latest available day) and may be revised by a few percent over the following days. No earlier than 2026-01-01.

  format: date

- `ending_date: optional string`

  UTC date in YYYY-MM-DD format. End of the date range (exclusive); only valid with `starting_date`, and at most 366 days after it. Data is typically available with a 1-day lag (varies by query; the error for a too-recent date names the latest available day), so this exclusive bound can be at most today. When omitted, it defaults to today; that default is resolved once when the first page is served and reused for the rest of the pagination sequence.

  format: date

- `"filter[]": optional array of string`

  Filters in the form `dimension:value`, e.g. `filter[]=rbac_group_id:{id}`. Repeat the parameter to combine filters: values for the same dimension are combined with OR, and different dimensions are combined with AND. An unsupported dimension returns 400. At most 100 entries.

  Supported dimensions on this endpoint and their value forms:

  - `project_id` takes a tagged project ID (`claude_proj_...`).

  - `rbac_group_id` takes the tagged ID (`rbac_group_...`, as emitted in responses and by the spend-limits API) or a bare group UUID. It matches users who held the group at any point during each covered UTC day (time-of-usage attribution).

  - `user_id` takes a tagged user ID (`user_...`), as emitted in responses.

  maxItems: 100

- `"group_by[]": optional array of AnalyticsProjectGroupBy`

  Dimensions to break results out by (e.g. `group_by[]=user_id`). Supported on this endpoint: `rbac_group_id`, `user_id`; an unsupported dimension returns 400. At most 100 entries.

  Grouped rows carry the requested dimension values as additional fields and paginate like ungrouped responses via `next_page`. `rbac_group_id` attributes a user to every group they held at any point during each covered UTC day, so grouped rows are not an exclusive partition and can sum above org-level totals.

  maxItems: 100

  - `"rbac_group_id"`

  - `"user_id"`

- `limit: optional number`

  Number of results per page (1-1000, default 100).

  minimum: 1, maximum: 1000

- `order: optional AnalyticsOrder`

  Sort direction: `asc` or `desc`. Applies to `order_by`, or to the endpoint's default sort field when `order_by` is omitted. Defaults to `asc` for the endpoint's sort column and to `desc` when `order_by` names a metric (a top-N ranking); on this endpoint `order_by` accepts only `project_id`.

  - `"asc"`

  - `"desc"`

- `order_by: optional string`

  Sort field. The only supported value on this endpoint is `project_id`, which is also the default; any other value returns 400. If the request has `group_by[]` or a filter on `rbac_group_id` or `user_id`, sending `order_by` (or `order` without `order_by`) returns 400.

- `page: optional string`

  Opaque cursor from a previous response's `next_page` field.

- `starting_date: optional string`

  UTC date in YYYY-MM-DD format. Start of a date range (inclusive). Use either `date` or `starting_date`, not both. Data is typically available with a 1-day lag (varies by query; the error for a too-recent date names the latest available day) and may be revised by a few percent over the following days. No earlier than 2026-01-01.

  Enables rollup mode: one row per entity, aggregated over the whole range. Additive counters are summed across days. A distinct count is never summed where summing could double-count; its range value is one of the following, and each field's own description says which:

  - recomputed exactly over the window

  - approximate, with typical error under 2%

  - null

  - a per-day sum that is itself exact (only for creation-event counts, whose per-day values cannot overlap)

  format: date
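
The way `filter[]` and `group_by[]` combine is easier to see in a request. The following is a minimal sketch, assuming `ANTHROPIC_API_KEY` holds a key with the `read:analytics` scope; the function name `projects_by_member` and its arguments are hypothetical. It selects rows for either of two projects (OR within `project_id`) that also match one RBAC group (AND across dimensions), broken out per member.

```bash
# Hypothetical helper: one day of activity for two projects, limited to one
# RBAC group and grouped by member.
projects_by_member() {
  local day="$1" project_a="$2" project_b="$3" group="$4"
  # -G moves the --data-urlencode pairs into the query string of a GET request.
  # `order` and `order_by` are left out: with group_by[] or an rbac_group_id
  # filter they would return 400.
  curl -sS -G https://api.anthropic.com/v1/organizations/analytics/apps/chat/projects \
      -H 'anthropic-version: 2026-10-21' \
      -H "Authorization: Bearer $ANTHROPIC_API_KEY" \
      --data-urlencode "date=$day" \
      --data-urlencode "filter[]=project_id:$project_a" \
      --data-urlencode "filter[]=project_id:$project_b" \
      --data-urlencode "filter[]=rbac_group_id:$group" \
      --data-urlencode "group_by[]=user_id"
}
```

Call it as `projects_by_member <date> <project_id> <project_id> <rbac_group_id>`. Passing the parameters through `--data-urlencode` rather than writing them into the URL keeps curl from reading the `[]` as a URL glob pattern.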

## Headers

- `"anthropic-version": optional string`

  The version of the Claude API you want to use.

  Read more about [versioning and our version history](https://platform.claude.com/docs/en/api/versioning?sdk=http).

## Returns

- `data: array of AnalyticsProjectActivity`

  - `created_at: string or null`

    Project creation timestamp in RFC 3339 format. Null if the project was deleted before attribution was recorded.

    format: date-time

  - `created_by: AnalyticsUser or null`

    User who created the project. Null if the project was deleted before attribution was recorded, or if the creator's account no longer exists.

    - `type: "user"`

      Object type. Always `user`.

      default: user

    - `id: string`

      Tagged user identifier (e.g. `user_...`).

    - `email_address: string`

      Email address of the user.

  - `distinct_conversation_count: number or null`

    Number of distinct conversations in the project. Null on aggregated rows where a distinct count cannot be computed.

  - `distinct_user_count: number`

    Number of distinct users who used the project on the requested day or, in date-range mode, over the requested window. The range value is recomputed as an exact distinct count over the window, never a sum of per-day values.

  - `message_count: number`

    Number of messages sent in the project on the requested day.

  - `project_id: string`

    Tagged project identifier (e.g. `claude_proj_...`).

  - `project_name: string`

    Name of the project.

  - `rbac_group_id: optional string or null`

    Tagged RBAC group identifier (`rbac_group_...`), matching the spend-limits API spelling. Present only when the request grouped by `rbac_group_id`.

  - `rbac_group_name: optional string or null`

    Resolved RBAC group display name, alongside `rbac_group_id` when name resolution is available. Null if the group has been deleted or its name could not be resolved; `rbac_group_id` remains the stable key.

  - `user_id: optional string or null`

    Tagged user identifier (e.g. `user_...`). Present only when the request grouped by `user_id`.

- `next_page: string or null`

  Opaque cursor for the next page, or null if there are no more results. Pass it as the `page` query parameter.
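
To collect every row, feed `next_page` back in as `page` until it is null. A minimal sketch of that loop, assuming `jq` is installed, `ANTHROPIC_API_KEY` is set, and the other query parameters are resent unchanged with each page; the function name `fetch_all_projects` is hypothetical.

```bash
# Hypothetical helper: print every row for one day, one JSON object per line.
fetch_all_projects() {
  local day="$1" cursor="" body
  while :; do
    # Assumption: date and limit are repeated on every request. `page` is only
    # sent once a cursor exists. --fail makes HTTP errors stop the loop.
    body=$(curl -sS --fail -G \
        https://api.anthropic.com/v1/organizations/analytics/apps/chat/projects \
        -H 'anthropic-version: 2026-10-21' \
        -H "Authorization: Bearer $ANTHROPIC_API_KEY" \
        --data-urlencode "date=$day" \
        --data-urlencode "limit=1000" \
        ${cursor:+--data-urlencode "page=$cursor"}) || return 1

    printf '%s\n' "$body" | jq -c '.data[]'

    # A null next_page becomes an empty string, which ends the loop.
    cursor=$(printf '%s\n' "$body" | jq -r '.next_page // empty')
    [ -n "$cursor" ] || break
  done
}
```

For example, `fetch_all_projects 2026-02-01 > projects.jsonl` writes one day of rows to a file. The cursor is opaque, so the sketch passes it through without parsing it.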

## Example

```bash
curl https://api.anthropic.com/v1/organizations/analytics/apps/chat/projects \
    -H 'anthropic-version: 2026-10-21' \
    -H "Authorization: Bearer $ANTHROPIC_API_KEY"
```
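
A date-range request swaps `date` for `starting_date` and `ending_date` and returns one rolled-up row per project. A minimal sketch, assuming the same headers as the request above; the function name `projects_for_range` is hypothetical.

```bash
# Hypothetical helper: rollup mode over [start, end_exclusive).
projects_for_range() {
  local start="$1" end_exclusive="$2"
  # `date` is not sent: it cannot be combined with starting_date.
  curl -sS -G https://api.anthropic.com/v1/organizations/analytics/apps/chat/projects \
      -H 'anthropic-version: 2026-10-21' \
      -H "Authorization: Bearer $ANTHROPIC_API_KEY" \
      --data-urlencode "starting_date=$start" \
      --data-urlencode "ending_date=$end_exclusive"
}
```

Because the start is inclusive and the end is exclusive, `projects_for_range 2026-01-01 2026-02-01` covers January 1 through January 31.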

### Response (200)

```json
{
  "data": [
    {
      "created_at": "2019-12-27T18:11:19.117Z",
      "created_by": {
        "id": "id",
        "email_address": "email_address",
        "type": "user"
      },
      "distinct_conversation_count": 0,
      "distinct_user_count": 0,
      "message_count": 0,
      "project_id": "project_id",
      "project_name": "project_name",
      "rbac_group_id": "rbac_group_id",
      "rbac_group_name": "rbac_group_name",
      "user_id": "user_id"
    }
  ],
  "next_page": "next_page"
}
```
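
Since `order_by` supports only `project_id` here, a ranking by activity has to be computed on the client. One way to do that with a response shaped like the one above, sketched under the assumption that `jq` is installed; the function name `top_projects` and the `unknown` placeholder are hypothetical.

```bash
# Hypothetical helper: read one response body on stdin and print the N busiest
# projects as tab-separated name, message count, and creator email.
top_projects() {
  local n="$1"
  # created_by can be null, so a placeholder stands in for the missing email.
  jq -r --argjson n "$n" '
    .data
    | sort_by(.message_count)
    | reverse
    | .[:$n][]
    | [.project_name, .message_count, (.created_by.email_address // "unknown")]
    | @tsv'
}
```

Pipe a response into it, e.g. `top_projects 10 < response.json`. It ranks only the rows in that response, so when `next_page` is not null, merge all pages into one `data` array first.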