---
title: Get Compliance Settings
url: https://platform.claude.com/docs/en/api/organization/compliance_settings/retrieve
---

# Get Compliance Settings

**GET** `/v1/organizations/compliance_settings`

Retrieve your organization's Compliance Settings.

Compliance Settings is a singleton resource: there is exactly one per
organization, addressed without an identifier. The `state` field reflects
whether the Compliance API is enabled. For an organization with a parent
organization, `state` is inherited from the parent's configuration, unless the
Compliance API is enabled for the organization itself, in which case `state`
is `enabled`.
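
The API resolves inheritance on the server, so clients only need to read
`state`. The following minimal sketch models one reading of the rule. The
`effective_state` helper and its arguments are hypothetical, and it assumes
that an organization without a parent reports its own setting.

```bash
# Hypothetical helper, not part of the API.
# $1: the organization's own setting ("enabled" or "disabled")
# $2: the parent's state, omitted when there is no parent
effective_state() {
  own="$1"
  parent="${2:-}"
  # Assumption: with no parent, the organization's own setting is reported.
  if [ "$own" = "enabled" ] || [ -z "$parent" ]; then
    echo "$own"
  else
    echo "$parent"
  fi
}

effective_state disabled enabled   # prints: enabled (inherited from the parent)
effective_state enabled disabled   # prints: enabled (on for the organization itself)
effective_state disabled disabled  # prints: disabled
```

Under this reading, a response of `enabled` alone does not tell you whether the
setting came from the parent or from the organization itself.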

## Headers

- `"anthropic-version": optional string`

  The version of the Claude API you want to use.

  For details, see [API versioning and version history](https://platform.claude.com/docs/en/api/versioning?sdk=http).

## Returns

- `OrganizationComplianceSettings object`

  - `type: "compliance_settings"`

    default: compliance_settings

  - `state: ComplianceSettingsState`

    Whether the Compliance API is enabled for this organization.

    - `ComplianceSettingsStateEnabled object`

      - `type: "enabled"`

        default: enabled

    - `ComplianceSettingsStateDisabled object`

      - `type: "disabled"`

        default: disabled
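
`state` is an object identified by its `type` field, not a boolean, so a client
branches on `state.type`. The following is a minimal sketch with a hypothetical
`describe_compliance_state` helper. It assumes `type` is the first field inside
`state`, which holds for the schema above, where it is the only field.

```bash
# Hypothetical helper: reads a response body on stdin and reports the state.
describe_compliance_state() {
  # Strip whitespace, then capture state.type.
  # Assumption: "type" is the first key inside "state".
  state=$(tr -d '[:space:]' | sed -n 's/.*"state":{"type":"\([^"]*\)".*/\1/p')
  case "$state" in
    enabled)  echo "Compliance API is enabled" ;;
    disabled) echo "Compliance API is disabled" ;;
    *)        echo "unrecognized state: $state" >&2; return 1 ;;
  esac
}

echo '{"state": {"type": "disabled"}, "type": "compliance_settings"}' \
  | describe_compliance_state
# prints: Compliance API is disabled
```

The fallback branch fails instead of treating an unexpected value as
`disabled`. If `jq` is available, `jq -r '.state.type'` extracts the value
without depending on key order.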

## Example

```bash
curl https://api.anthropic.com/v1/organizations/compliance_settings \
    -H 'anthropic-version: 2026-10-21' \
    -H "Authorization: Bearer $ANTHROPIC_API_KEY"
```

### Response (200)

```json
{
  "state": {
    "type": "enabled"
  },
  "type": "compliance_settings"
}
```
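
This body is the response for HTTP 200, so a script should check the status
code before parsing it. The following minimal sketch wraps the same request in
a hypothetical `get_compliance_settings` helper and assumes that any status
other than 200 is a failure.

```bash
# Hypothetical helper: prints the response body only on HTTP 200.
get_compliance_settings() {
  # -w appends the status code on its own line after the body.
  response=$(curl -sS -w '\n%{http_code}' \
      https://api.anthropic.com/v1/organizations/compliance_settings \
      -H 'anthropic-version: 2026-10-21' \
      -H "Authorization: Bearer $ANTHROPIC_API_KEY") || return 1

  http_code=$(printf '%s\n' "$response" | tail -n 1)  # last line: status code
  body=$(printf '%s\n' "$response" | sed '$d')        # everything before it

  # Assumption: only 200 counts as success.
  if [ "$http_code" != "200" ]; then
    printf 'request failed with HTTP %s: %s\n' "$http_code" "$body" >&2
    return 1
  fi
  printf '%s\n' "$body"
}
```

With `ANTHROPIC_API_KEY` set, run `settings=$(get_compliance_settings) || exit 1`
to capture the JSON or stop on error.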

## Example (Claude Platform on AWS)

```bash
curl "https://aws-external-anthropic.$AWS_REGION.api.aws/v1/organizations/compliance_settings" \
    -H 'anthropic-version: 2026-10-21' \
    --aws-sigv4 "aws:amz:$AWS_REGION:aws-external-anthropic" \
    --user "$AWS_ACCESS_KEY_ID:$AWS_SECRET_ACCESS_KEY" \
    -H "x-amz-security-token: $AWS_SESSION_TOKEN" \
    -H "anthropic-workspace-id: $ANTHROPIC_AWS_WORKSPACE_ID"
```
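
This request depends on several environment variables, and only temporary AWS
credentials include a session token. The following minimal sketch uses a
hypothetical `get_compliance_settings_aws` helper that fails early when a
variable is missing. It assumes the `x-amz-security-token` header can be
omitted when no session token is set.

```bash
# Hypothetical helper. The body runs in a subshell, so a failed check
# does not exit the calling shell.
get_compliance_settings_aws() (
  # Abort with an error message if a required variable is unset or empty.
  : "${AWS_REGION:?}" "${AWS_ACCESS_KEY_ID:?}" "${AWS_SECRET_ACCESS_KEY:?}"
  : "${ANTHROPIC_AWS_WORKSPACE_ID:?}"

  # Collect the curl arguments in the positional parameters.
  set -- -H 'anthropic-version: 2026-10-21' \
      --aws-sigv4 "aws:amz:$AWS_REGION:aws-external-anthropic" \
      --user "$AWS_ACCESS_KEY_ID:$AWS_SECRET_ACCESS_KEY" \
      -H "anthropic-workspace-id: $ANTHROPIC_AWS_WORKSPACE_ID"

  # Assumption: the token header is needed only with temporary credentials.
  if [ -n "${AWS_SESSION_TOKEN:-}" ]; then
    set -- "$@" -H "x-amz-security-token: $AWS_SESSION_TOKEN"
  fi

  curl "https://aws-external-anthropic.$AWS_REGION.api.aws/v1/organizations/compliance_settings" "$@"
)
```

The `--aws-sigv4` option requires curl 7.75.0 or later.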