---
title: Get Connector Usage
url: https://platform.claude.com/docs/en/api/organization/analytics/connectors/list
---

# Get Connector Usage

**GET** `/v1/organizations/analytics/connectors`

Get per-connector usage for a given day or date range, with cursor-based pagination.

Returns connector usage metrics for the organization, sorted by connector
name by default. Connector names from different sources are normalized: for
example, "Atlassian MCP server" and "mcp-atlassian" both appear as
"atlassian". Use `group_by[]` to break usage out per member, per RBAC
group, or per product surface, and `filter[]` to scope results; the
parameter descriptions list the supported dimensions. Available to
organizations on a Claude Enterprise plan. Requires an API key with the
`read:analytics` scope.
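
To show how grouping and filtering combine, here is a minimal sketch of a per-member breakdown for one connector on one day. The function name `connector_usage_by_member` and the choice of products are assumptions made for illustration; the URL, headers, and parameter names come from this page.

```bash
# Hypothetical helper (not part of the API).
# Usage: connector_usage_by_member DATE CONNECTOR
connector_usage_by_member() {
  # -G appends the --data-urlencode pairs to the URL as a query string.
  # The two product filters are ORed with each other and ANDed with the
  # connector_name filter; chat and claude_code are example choices.
  curl -sS -G https://api.anthropic.com/v1/organizations/analytics/connectors \
      -H 'anthropic-version: 2026-10-21' \
      -H "Authorization: Bearer $ANTHROPIC_API_KEY" \
      --data-urlencode "date=$1" \
      --data-urlencode 'group_by[]=user_id' \
      --data-urlencode "filter[]=connector_name:$2" \
      --data-urlencode 'filter[]=product:chat' \
      --data-urlencode 'filter[]=product:claude_code'
}
```

Calling `connector_usage_by_member 2026-06-10 atlassian` should return rows that each carry a `user_id` field.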

## Query parameters

- `date: optional string`

  UTC date in YYYY-MM-DD format. The day to get connector usage for. Data is typically available with a 1-day lag (varies by query; the error for a too-recent date names the latest available day) and may be revised by a few percent over the following days. No earlier than 2026-01-01.

  format: date

- `ending_date: optional string`

  UTC date in YYYY-MM-DD format. End of the date range (exclusive); only valid with `starting_date`. Data is typically available with a 1-day lag (varies by query; the error for a too-recent date names the latest available day), so this can be at most today. Defaults to today when omitted; that default is resolved once, when the first page is served, and reused for the rest of the pagination sequence. At most 366 days after `starting_date`.

  format: date

- `"filter[]": optional array of string`

  Filters in the form `dimension:value`, e.g. `filter[]=rbac_group_id:{id}`. Repeat the parameter to combine filters: values within one dimension are ORed, and different dimensions are ANDed. Supported dimensions on this endpoint: `connector_name`, `product`, `rbac_group_id`, `user_id`. An unsupported dimension returns 400. At most 100 entries.

  `connector_name` matches case-insensitively. A display name such as 'GitHub MCP' also matches its normalized stored form ('github'). For rows whose `connector_name` is an opaque connector id, the connector's display name (`connector_display_name`) also matches.

  `product` is one of `chat_cowork_unified`, `chat`, `claude_code`, `cowork`, or `office_agent`. `chat_cowork_unified` is accepted only where Chat and Cowork unified is available.

  `rbac_group_id` takes the tagged id (`rbac_group_...`, as emitted in responses and by the spend-limits API) or a bare group UUID. It matches users who held the group at any point during each covered UTC day (time-of-usage attribution).

  `user_id` takes a tagged user id (`user_...`), as emitted in responses.

  maxItems: 100

- `"group_by[]": optional array of AnalyticsConnectorGroupBy`

  Dimensions to break results out by (e.g. `group_by[]=user_id`). Supported on this endpoint: `product`, `rbac_group_id`, `user_id`. An unsupported dimension returns 400. Grouped rows carry the requested dimension values as additional fields and paginate like ungrouped responses via `next_page`. `rbac_group_id` attributes a user to every group they held at any point during each covered UTC day, so grouped rows are not an exclusive partition and can sum to more than the org-level totals. At most 100 entries.

  maxItems: 100

  - `"product"`

  - `"rbac_group_id"`

  - `"user_id"`

- `limit: optional number`

  Number of results per page (1-1000, default 100).

  minimum: 1, maximum: 1000

- `order: optional AnalyticsOrder`

  Sort direction: `asc` or `desc`. Applies to `order_by`, or to the endpoint's default sort field when `order_by` is omitted. Defaults to `asc` for the endpoint's default sort field and to `desc` when `order_by` names a metric (a top-N ranking).

  - `"asc"`

  - `"desc"`

- `order_by: optional string`

  Sort field. Supported on this endpoint: `connector_name`, `distinct_user_count`, `read_call_count`, `unclassified_call_count`, `write_call_count`. An unsupported value returns 400. The default is `connector_name`. Sending it, or `order` without `order_by`, returns 400 if the request also has `group_by[]` or a filter on `product`, `rbac_group_id`, or `user_id`. `read_call_count`, `write_call_count`, and `unclassified_call_count` return 400 when the requested dates include a day before 2026-05-29.

- `page: optional string`

  Opaque cursor from a previous response's `next_page` field.

- `starting_date: optional string`

  UTC date in YYYY-MM-DD format. Start of a date range (inclusive). Use either `date` or `starting_date`, not both. Data is typically available with a 1-day lag (varies by query; the error for a too-recent date names the latest available day) and may be revised by a few percent over the following days. No earlier than 2026-01-01.

  Enables rollup mode: one row per entity, aggregated over the whole range. Addable counters are summed across days, and a distinct count is never summed where summing could double-count. Depending on the field, the range value is recomputed exactly over the window, approximate (typical error under 2%), null, or, for creation-event counts whose per-day values cannot overlap, a per-day sum that is itself exact. Each field's own description says which applies.

  format: date
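
Rollup mode and metric sorting can be combined into a top-N query. The following is a sketch under stated assumptions: the helper name `top_connectors`, the page size of 10, and the client-side date check are illustrative choices, not API features.

```bash
# Hypothetical helper (not part of the API).
# Usage: top_connectors STARTING_DATE ENDING_DATE METRIC
top_connectors() {
  start=$1
  end=$2
  metric=$3

  # Call-count sorts return 400 for days before 2026-05-29, so fail early.
  # Removing the dashes lets the date be compared as an integer.
  case $metric in
    read_call_count | write_call_count | unclassified_call_count)
      if [ "$(printf '%s' "$start" | tr -d '-')" -lt 20260529 ]; then
        echo "$metric needs a starting_date of 2026-05-29 or later" >&2
        return 1
      fi
      ;;
  esac

  # order is omitted because it defaults to desc for a metric.
  # limit=10 is an assumed page size for the ranking.
  curl -sS -G https://api.anthropic.com/v1/organizations/analytics/connectors \
      -H 'anthropic-version: 2026-10-21' \
      -H "Authorization: Bearer $ANTHROPIC_API_KEY" \
      --data-urlencode "starting_date=$start" \
      --data-urlencode "ending_date=$end" \
      --data-urlencode "order_by=$metric" \
      --data-urlencode 'limit=10'
}
```

Because `ending_date` is exclusive, `top_connectors 2026-06-01 2026-07-01 write_call_count` covers all of June. The request sends no `group_by[]`.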

## Headers

- `"anthropic-version": optional string`

  The version of the Claude API you want to use.

  Read more about [versioning and our version history](https://platform.claude.com/docs/en/api/versioning?sdk=http).

## Returns

- `data: array of AnalyticsConnectorActivity`

  - `chat_metrics: AnalyticsConnectorChatMetrics`

    Claude.ai activity metrics for a single connector on a given day.

    - `distinct_conversation_connector_used_count: number or null`

      Number of distinct conversations in which the connector was used. Approximate (typical error <2%) in date-range mode. Null on aggregated rows where a distinct count cannot be computed.

  - `claude_code_metrics: AnalyticsConnectorClaudeCodeMetrics`

    Claude Code activity metrics for a single connector on a given day.

    - `distinct_session_connector_used_count: number or null`

      Number of distinct Claude Code sessions in which the connector was used. Approximate (typical error <2%) in date-range mode. Null on aggregated rows where a distinct count cannot be computed.

  - `connector_display_name: string or null`

    Human-readable display name for rows whose `connector_name` is an opaque connector id rather than a readable name, resolved at request time from the organization's connectors (including connectors that have since been removed). `connector_name` remains the row's stable key for sorting and pagination, and `filter[]=connector_name:{value}` also matches these rows by display name. Display names are not unique, and the same connector's claude.ai usage can appear under a separate row with a readable `connector_name`. Null when `connector_name` is already a readable name, when the id cannot be resolved to one of the organization's connectors, or when display-name resolution is not enabled for this organization.

  - `connector_name: string`

    Name of the connector. Some rows carry an opaque connector id here instead of a readable name; `connector_display_name` holds the resolved name for those rows.

  - `cowork_metrics: AnalyticsConnectorCoworkMetrics`

    Cowork activity metrics for a single connector on a given day.

    - `distinct_session_connector_used_count: number or null`

      Number of distinct Cowork sessions in which the connector was used. Approximate (typical error <2%) in date-range mode. Null on aggregated rows where a distinct count cannot be computed.

  - `distinct_user_count: number`

    Number of distinct users who used the connector on the requested day or, in date-range mode, over the requested window. The date-range value is recomputed as an exact distinct count over the window, never a sum of per-day values.

  - `individual_auth_distinct_user_count: number or null`

    Number of distinct users whose use of this connector on the requested day ran on their own individual credential, connected through their own consent flow. Companion bucket to `managed_auth_distinct_user_count`; see that field for the measurement, attribution, and null rules. Users whose requests used no stored credential count in neither bucket.

  - `managed_auth_distinct_user_count: number or null`

    Number of distinct users whose use of this connector on the requested day ran on Enterprise Managed Auth (an organization-managed credential provisioned through the organization's identity provider), read from the token record each request used.

    Null, never 0, in any of these cases: managed-auth reporting is not enabled for the organization; the value cannot be attributed to the row; no credentialed requests and no managed-token mint events (a managed credential being provisioned for a user's use of the connector) were observed that day; or the day predates 2026-07-01, the first day the backing data exists (forward-only data, no backfill).

    When credentialed requests or mint events were observed and attributed, both managed-auth fields are populated, reporting 0 for a bucket with no users. The two counts are independent, not a partition: a user whose requests that day used both kinds of credential counts in both. Mint events carry user attribution but not surface attribution. They count as observed auth activity on `user_id` and `rbac_group_id` cuts (attributed to the user the credential was provisioned for), but never on a cut that references `product` (group or filter).

    When the whole window starts on or after 2026-07-01, date-range rollup mode (`starting_date`/`ending_date`) computes both fields exactly over the window, as distinct users with at least one qualifying day. The null-versus-0 and mint-event rules then apply to the window in place of the day. A range starting earlier reports every managed-auth field as null, never a partial-window value.

  - `office_metrics: AnalyticsConnectorOfficeMetrics`

    Office Agent activity metrics for a single connector on a given day, broken out by Office product.

    - `excel: AnalyticsConnectorOfficeProductMetrics`

      Office Agent activity metrics for a single connector on a given day within one Office product.

      - `distinct_session_connector_used_count: number or null`

        Number of distinct Office Agent sessions in which the connector was used. Approximate (typical error <2%) in date-range mode. Null on aggregated rows where a distinct count cannot be computed.

    - `outlook: AnalyticsConnectorOfficeProductMetrics`

      Office Agent activity metrics for a single connector on a given day within one Office product.

    - `powerpoint: AnalyticsConnectorOfficeProductMetrics`

      Office Agent activity metrics for a single connector on a given day within one Office product.

    - `word: AnalyticsConnectorOfficeProductMetrics`

      Office Agent activity metrics for a single connector on a given day within one Office product.

  - `read_call_count: number or null`

    Number of connector tool calls on the requested day whose trusted read-only annotation marked them read-only. Call count, not distinct users. Every call recorded on a classified surface lands in exactly one of `read_call_count`, `write_call_count`, or `unclassified_call_count`, so the three sum to the day's classified calls.

    Classification is forward-only per surface: claude.ai from 2026-06-01, Claude Code from 2026-05-30, Claude in Office from 2026-05-29, and Cowork from 2026-06-02 (calls from Cowork clients that predate annotation forwarding land in `unclassified_call_count`). Null, never 0, when the value cannot be stated: the read/write split is not enabled for this organization, or the day predates 2026-05-29.

    For a date-range total, sum the per-day values, but treat a window that extends before 2026-05-29 as null rather than summing only its covered days. Date-range rollup mode (`starting_date`/`ending_date`) applies both rules server-side.

  - `unclassified_call_count: number or null`

    Number of connector tool calls on the requested day with no trusted read-only annotation. The annotation is optional in the MCP spec and is discarded when connector access controls are active, so unclassified calls are common. Compare this field with `read_call_count` and `write_call_count` to see how much of the day's classified activity the read/write split actually covers. Call count, not distinct users. One of the three call-classification buckets; see `read_call_count` for the per-surface data-start dates, null conditions, and date-range guidance.

  - `write_call_count: number or null`

    Number of connector tool calls on the requested day whose trusted read-only annotation marked them not read-only. Call count, not distinct users. One of the three call-classification buckets; see `read_call_count` for the per-surface data-start dates, null conditions, and date-range guidance.

  - `chat_cowork_unified_metrics: optional AnalyticsConnectorChatCoworkUnifiedMetrics or null`

    Connector use recorded while members had Chat and Cowork unified (Cowork's features inside claude.ai chat) turned on, split into chat conversations and Cowork sessions. A count is null in date-range mode where it cannot be computed. Omitted from the response where Chat and Cowork unified is not available.

    - `chat: AnalyticsConnectorChatCoworkUnifiedChatMetrics`

      A connector's use in chat conversations recorded while members had
      Chat and Cowork unified turned on.

      - `distinct_conversation_connector_used_count: number or null`

        Same measure as `chat_metrics.distinct_conversation_connector_used_count`, for activity recorded while members had Chat and Cowork unified turned on. Approximate (typical error <2%) in date-range mode. Null on aggregated rows where a distinct count cannot be computed.

    - `sessions: AnalyticsConnectorChatCoworkUnifiedSessionsMetrics`

      A connector's use in Cowork sessions recorded while members had
      Chat and Cowork unified turned on.

      - `distinct_session_connector_used_count: number or null`

        Same measure as `cowork_metrics.distinct_session_connector_used_count`, for activity recorded while members had Chat and Cowork unified turned on. Approximate (typical error <2%) in date-range mode. Null on aggregated rows where a distinct count cannot be computed.

  - `product: optional string or null`

    Product that produced this row's activity: one of `chat`, `claude_code`, `cowork`, `office_agent`, or `chat_cowork_unified` (Chat and Cowork unified). Present only when the request grouped by `product`. These are the canonical Cost & Usage product names; an `office_agent` row's per-surface breakdown is in its `office_metrics`. On `/plugins`, only `cowork`, `claude_code`, and `chat_cowork_unified` occur (the only surfaces with plugin attribution). On `/artifacts`, only `chat`, `claude_code`, `cowork`, and `chat_cowork_unified` occur (the surfaces that create artifacts). `/apps/chat/projects` does not support the product dimension (a `product` entry in `group_by[]` or `filter[]` there is rejected).

  - `rbac_group_id: optional string or null`

    Tagged RBAC group identifier (`rbac_group_...`), matching the spend-limits API spelling. Present only when the request grouped by `rbac_group_id`.

  - `rbac_group_name: optional string or null`

    Resolved RBAC group display name, returned alongside `rbac_group_id` when name resolution is available. Null if the group has been deleted or its name could not be resolved; `rbac_group_id` remains the stable key.

  - `user_id: optional string or null`

    Tagged user identifier (e.g. `user_...`). Present only when the request grouped by `user_id`.

- `next_page: string or null`

  Opaque cursor for the next page, or null if there are no more results.
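
The null rules for the three call-count fields are easy to lose when post-processing rows. This minimal sketch applies them client-side. The helper names, the one-value-per-line input, the sample numbers, and the choice to let any null day make the total null are all assumptions for illustration.

```bash
# Hypothetical helper: total one call-count field over a window.
# Reads one per-day value (a number or "null") per line from stdin.
# Usage: sum_call_counts WINDOW_START
sum_call_counts() {
  awk -v start="$1" '
    # Assumption: a single null day makes the whole total unknown.
    $1 == "null" { unknown = 1; next }
    NF { total += $1 }
    END {
      # ISO dates order correctly under string comparison.
      if (unknown || start < "2026-05-29") print "null"
      else printf "%.0f\n", total
    }'
}

# Hypothetical helper: percentage of classified calls marked read or write.
# Usage: split_coverage READ WRITE UNCLASSIFIED
split_coverage() {
  awk -v r="$1" -v w="$2" -v u="$3" 'BEGIN {
    if (r == "null" || w == "null" || u == "null" || r + w + u == 0) print "null"
    else printf "%.1f\n", 100 * (r + w) / (r + w + u)
  }'
}

# Sample values, made up for illustration.
printf '3\n5\n' | sum_call_counts 2026-06-10   # prints 8
printf '3\n5\n' | sum_call_counts 2026-05-28   # prints null
split_coverage 60 15 25                        # prints 75.0
```

The window start is passed explicitly so that the 2026-05-29 cutoff applies even when the input has no value for the early days.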

## Example

```bash
curl https://api.anthropic.com/v1/organizations/analytics/connectors \
    -H 'anthropic-version: 2026-10-21' \
    -H "Authorization: Bearer $ANTHROPIC_API_KEY"
```

### Response (200)

```json
{
  "data": [
    {
      "chat_metrics": {
        "distinct_conversation_connector_used_count": 0
      },
      "claude_code_metrics": {
        "distinct_session_connector_used_count": 0
      },
      "connector_display_name": "connector_display_name",
      "connector_name": "connector_name",
      "cowork_metrics": {
        "distinct_session_connector_used_count": 0
      },
      "distinct_user_count": 0,
      "individual_auth_distinct_user_count": 0,
      "managed_auth_distinct_user_count": 0,
      "office_metrics": {
        "excel": {
          "distinct_session_connector_used_count": 0
        },
        "outlook": {
          "distinct_session_connector_used_count": 0
        },
        "powerpoint": {
          "distinct_session_connector_used_count": 0
        },
        "word": {
          "distinct_session_connector_used_count": 0
        }
      },
      "read_call_count": 0,
      "unclassified_call_count": 0,
      "write_call_count": 0,
      "chat_cowork_unified_metrics": {
        "chat": {
          "distinct_conversation_connector_used_count": 0
        },
        "sessions": {
          "distinct_session_connector_used_count": 0
        }
      },
      "product": "product",
      "rbac_group_id": "rbac_group_id",
      "rbac_group_name": "rbac_group_name",
      "user_id": "user_id"
    }
  ],
  "next_page": "next_page"
}
```
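
To read every page, pass each response's `next_page` back as `page` until it is null. The loop below is a sketch: the name `list_connectors` is hypothetical, it assumes the original query parameters should be resent with each cursor, and its `sed` extraction assumes the cursor contains no escaped quotes.

```bash
# Hypothetical helper (not part of the API): print every page for one day.
# Usage: list_connectors DATE
list_connectors() {
  day=$1
  cursor=""
  while :; do
    # Assumption: the same query parameters are resent on every page.
    set -- --data-urlencode "date=$day" --data-urlencode 'limit=1000'
    if [ -n "$cursor" ]; then
      set -- "$@" --data-urlencode "page=$cursor"
    fi

    # -f makes curl exit non-zero on HTTP errors, which stops the loop.
    body=$(curl -sSf -G https://api.anthropic.com/v1/organizations/analytics/connectors \
        -H 'anthropic-version: 2026-10-21' \
        -H "Authorization: Bearer $ANTHROPIC_API_KEY" \
        "$@") || return 1
    printf '%s\n' "$body"

    # A null next_page has no quoted value, so the match comes back empty.
    cursor=$(printf '%s\n' "$body" |
      sed -n 's/.*"next_page" *: *"\([^"]*\)".*/\1/p')
    [ -n "$cursor" ] || break
  done
}
```

The cursor is opaque, so the loop URL-encodes it and passes it along unchanged. A JSON parser such as `jq` would be a sturdier choice than `sed` where it is available.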