---
title: Get Current Organization
url: https://platform.claude.com/docs/en/api/organization/retrieve
---

# Get Current Organization

**GET** `/v1/organizations/me`

Retrieve information about the organization associated with the authenticated API key.

## Headers

- `"anthropic-version": optional string`

  The version of the Claude API you want to use.

  For details, see [API versioning and version history](https://platform.claude.com/docs/en/api/versioning?sdk=http).
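
Because `anthropic-version` is optional, a script may want to send it only when a version is configured. The following is a minimal sketch of that logic. The `build_headers` helper and its parameters are hypothetical, and the `Authorization: Bearer` form is copied from the curl request in the Example section.

```bash
# Hypothetical helper: print request headers, one per line.
# Usage: build_headers API_KEY [VERSION]
build_headers() {
  local api_key="$1"
  local version="${2:-}"

  # Authentication header, in the form used by this page's curl example.
  printf 'Authorization: Bearer %s\n' "$api_key"

  # The version header is optional, so emit it only when a value is given.
  if [ -n "$version" ]; then
    printf 'anthropic-version: %s\n' "$version"
  fi
}
```

Assuming curl 7.55.0 or later, `-H @-` reads headers from standard input, which keeps the key out of curl's argument list: `build_headers "$ANTHROPIC_API_KEY" 2026-10-21 | curl -H @- https://api.anthropic.com/v1/organizations/me`.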

## Returns

- `OrganizationInfo object`

  - `type: "organization"`

    Object type.

    For Organizations, this is always `"organization"`.

    default: `"organization"`

  - `id: string`

    ID of the Organization.

    format: `uuid`

  - `name: string`

    Name of the Organization.
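
Two of these fields carry constraints a client can check: `type` is always `"organization"`, and `id` is a UUID. The sketch below checks both on values already extracted from the response. The `is_organization_info` helper is hypothetical, and it assumes the UUID uses the hyphenated 8-4-4-4-12 hexadecimal text form shown in the example response.

```bash
# Hypothetical helper: succeed only if TYPE and ID match the documented schema.
# Usage: is_organization_info TYPE ID
is_organization_info() {
  local obj_type="$1"
  local org_id="$2"
  local hex='[0-9a-fA-F]'

  # The object type is a fixed literal for Organizations.
  [ "$obj_type" = "organization" ] || return 1

  # Assumption: the ID is a hyphenated 8-4-4-4-12 hexadecimal UUID.
  # -x requires the whole line to match; -q reports via exit status only.
  printf '%s\n' "$org_id" |
    grep -Eqx "${hex}{8}-${hex}{4}-${hex}{4}-${hex}{4}-${hex}{12}"
}
```

The sketch does not check `name`, since the schema only describes it as a string.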

## Example

```bash
curl https://api.anthropic.com/v1/organizations/me \
    -H 'anthropic-version: 2026-10-21' \
    -H "Authorization: Bearer $ANTHROPIC_API_KEY"
```

### Response (200)

```json
{
  "id": "12345678-1234-5678-1234-567812345678",
  "name": "Organization Name",
  "type": "organization"
}
```
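
A script may need only the organization ID from this response. The following minimal sketch wraps the request above, stops on HTTP errors, and prints `id`. The `get_organization_id` helper is hypothetical, and the `sed` extraction assumes the flat, three-field JSON body shown here.

```bash
# Hypothetical helper: print the ID of the organization that owns the API key.
# Expects ANTHROPIC_API_KEY to be set in the environment.
get_organization_id() {
  local body

  # --fail makes curl exit non-zero on HTTP status 400 or above.
  body=$(curl --silent --show-error --fail \
    https://api.anthropic.com/v1/organizations/me \
    -H 'anthropic-version: 2026-10-21' \
    -H "Authorization: Bearer $ANTHROPIC_API_KEY") || return 1

  # Assumption: the body is flat JSON with a single "id" key holding a UUID.
  printf '%s\n' "$body" |
    sed -n 's/.*"id"[[:space:]]*:[[:space:]]*"\([0-9a-fA-F-]*\)".*/\1/p'
}
```

Call it as `org_id=$(get_organization_id) || exit 1`. Where `jq` is available, `jq -r '.id'` is a more robust replacement for the `sed` step because it parses the JSON rather than matching text.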