---
title: Get External Key
url: https://platform.claude.com/docs/en/api/organization/external_keys/retrieve
---

# Get External Key

**GET** `/v1/organizations/external_keys/{external_key_id}`

Retrieve a single external key config in the caller's organization by ID.

## Path parameters

- `external_key_id: string`

  ID of the external key config to retrieve.

  maxLength: 2048

## Headers

- `"anthropic-version": optional string`

  The version of the Claude API you want to use.

  See [versioning and version history](https://platform.claude.com/docs/en/api/versioning?sdk=http) for details.

## Returns

- `ExternalKey object`

  Customer-managed encryption key (CMEK) config belonging to the caller's organization.

  Configs are organization-scoped, and workspaces attach to them. Once any
  workspace references a config, its provider fields become effectively immutable,
  because existing encrypted data needs the config for decryption.

  - `type: "external_key"`

    default: external_key

  - `id: string`

    Identifier of the external key config: a tagged ID prefixed `ekey_`, or, on Claude Platform on AWS, an AWS KMS key's ARN.

  - `attachment: ExternalKeyAttachedAttachment or ExternalKeyUnattachedAttachment`

    Whether any workspace uses this config to encrypt its data. Live and archived workspaces count (an archived workspace's data remains encrypted under the config); deleted workspaces do not. The encryption path uses only `attached` configs; an `unattached` config is inert and can be deleted.

    - `ExternalKeyAttachedAttachment object`

      - `type: "attached"`

        default: attached

    - `ExternalKeyUnattachedAttachment object`

      - `type: "unattached"`

        default: unattached

  - `created_at: string`

    format: date-time

  - `display_name: string or null`

    Human-friendly display name. Null if none was set.

  - `geo: string`

    Data residency geo. Selects the region this key is used in.

  - `provider_config: AWSExternalKeyConfig or GCPExternalKeyConfig or AzureExternalKeyConfig`

    KMS provider identity and authentication details. The `type` field indicates which variant is present.

    - `AWSExternalKeyConfig object`

      - `type: "aws"`

      - `kms_arn: string`

        Full ARN of the AWS KMS key. On Claude Platform on AWS, alias ARNs are rejected, and your organization's own key must be a single-Region key.

        maxLength: 2048

      - `region: optional string or null`

        AWS region. Derived from `kms_arn` if omitted.

      - `role_arn: optional string or null`

        **Deprecated**: Leave this field out.

        IAM role ARN. This field is ignored.

    - `GCPExternalKeyConfig object`

      - `type: "gcp"`

      - `key_name: string`

        Full resource name of the Cloud KMS key.

    - `AzureExternalKeyConfig object`

      - `type: "azure"`

      - `key_name: string`

        Name of the key within the vault.

      - `tenant_id: string`

        Azure AD tenant ID.

      - `vault_uri: string`

        Key Vault data-plane URI: `https://{vault-name}.vault.azure.net` or `https://{hsm-name}.managedhsm.azure.net`.

      - `client_id: optional string or null`

        Azure AD application (client) ID. Omit to use Anthropic's multitenant app. Provide only if using a single-tenant app registration in the customer's directory.

  - `updated_at: string`

    format: date-time

  - `user_profile_id: string or null`

    ID of the user profile the key is bound to, or null if the key is unbound. A bound key can be attached only to a workspace that has the same user profile. An unbound key can be attached only to a workspace that has no user profile.
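
The two `user_profile_id` rules reduce to one comparison: the key's profile and the workspace's profile must match, with "no profile" matching only "no profile". The following is a minimal sketch of that check, assuming null is represented as an empty string; `check_profile_binding` and `uprof_other` are hypothetical names.

```bash
# Hypothetical helper. $1 = key's user_profile_id, $2 = workspace's user profile ID.
# Assumption: an empty string stands in for null (no profile).
check_profile_binding() {
  if [ "${1:-}" = "${2:-}" ]; then
    echo allowed
  else
    echo rejected
  fi
}

profile='uprof_01SDCCSbTxrXDpWc1phhtcfK'
check_profile_binding "$profile" "$profile"     # allowed: same profile
check_profile_binding "$profile" 'uprof_other'  # rejected: different profile (hypothetical ID)
check_profile_binding "$profile" ''             # rejected: bound key, workspace has no profile
check_profile_binding '' "$profile"             # rejected: unbound key, workspace has a profile
check_profile_binding '' ''                     # allowed: neither has a profile
```

This models only the user profile condition; it is not a guarantee that the API will accept an attachment.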

## Example

```bash
curl "https://api.anthropic.com/v1/organizations/external_keys/$EXTERNAL_KEY_ID" \
    -H 'anthropic-version: 2026-10-21' \
    -H "Authorization: Bearer $ANTHROPIC_API_KEY"
```

### Response (200)

```json
{
  "id": "ekey_01SDCCSbTxrXDpWc1phhtcfK",
  "attachment": {
    "type": "attached"
  },
  "created_at": "2024-10-30T23:58:27.427722Z",
  "display_name": "prod-us-key",
  "geo": "us",
  "provider_config": {
    "kms_arn": "arn:aws:kms:us-east-1:111122223333:key/abcd1234-5678-90ab-cdef-000011112222",
    "type": "aws",
    "region": "us-east-1",
    "role_arn": "arn:aws:iam::111122223333:role/anthropic-cmek"
  },
  "type": "external_key",
  "updated_at": "2024-10-30T23:58:27.427722Z",
  "user_profile_id": "uprof_01SDCCSbTxrXDpWc1phhtcfK"
}
```
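
Because `provider_config` has a different shape for each provider, a client needs to branch on its `type` before reading provider-specific fields. The following is a minimal sketch, assuming `jq` is installed; `summarize_key` and its output format are hypothetical, and the input is a trimmed copy of the response above.

```bash
# Hypothetical helper: reads an ExternalKey JSON object on stdin, prints one line.
# Assumption: jq is available on PATH.
summarize_key() {
  jq -r '
    .provider_config as $p
    # Pick the fields that identify the key for each provider type.
    | (if $p.type == "aws" then $p.kms_arn
       elif $p.type == "gcp" then $p.key_name
       elif $p.type == "azure" then "\($p.vault_uri) \($p.key_name)"
       else "unknown provider" end) as $key
    # display_name may be null, so fall back to a placeholder.
    | [.id, (.display_name // "(unnamed)"), $p.type, $key, .attachment.type]
    | join(" | ")
  '
}

summarize_key <<'EOF'
{
  "id": "ekey_01SDCCSbTxrXDpWc1phhtcfK",
  "attachment": { "type": "attached" },
  "display_name": "prod-us-key",
  "provider_config": {
    "type": "aws",
    "kms_arn": "arn:aws:kms:us-east-1:111122223333:key/abcd1234-5678-90ab-cdef-000011112222"
  }
}
EOF
# ekey_01SDCCSbTxrXDpWc1phhtcfK | prod-us-key | aws | arn:aws:kms:us-east-1:111122223333:key/abcd1234-5678-90ab-cdef-000011112222 | attached
```

To summarize a live response, pipe the `curl` output into `summarize_key`. The last column shows whether the config is in use (`attached`) or can be deleted (`unattached`).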

## Example (Claude Platform on AWS)

```bash
curl "https://aws-external-anthropic.${AWS_REGION}.api.aws/v1/organizations/external_keys/$EXTERNAL_KEY_ID" \
    -H 'anthropic-version: 2026-10-21' \
    --aws-sigv4 "aws:amz:$AWS_REGION:aws-external-anthropic" \
    --user "$AWS_ACCESS_KEY_ID:$AWS_SECRET_ACCESS_KEY" \
    -H "x-amz-security-token: $AWS_SESSION_TOKEN" \
    -H "anthropic-workspace-id: $ANTHROPIC_AWS_WORKSPACE_ID"
```
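
The `kms_arn` rules for Claude Platform on AWS (no alias ARNs, a single-Region key for your organization's own key) and the derivation of `region` can be checked from the ARN itself. The following is a minimal sketch, assuming the standard `arn:partition:kms:region:account:resource` layout and the AWS convention that multi-Region key IDs start with `mrk-`; `inspect_kms_arn` is a hypothetical helper, not the service's validation logic.

```bash
# Hypothetical helper: prints a verdict for a KMS ARN.
# Assumption: the ARN has the form arn:partition:kms:region:account:resource.
inspect_kms_arn() {
  service=$(printf '%s\n' "$1" | cut -d: -f3)
  region=$(printf '%s\n' "$1" | cut -d: -f4)
  resource=$(printf '%s\n' "$1" | cut -d: -f6-)

  if [ "$service" != 'kms' ]; then
    echo 'rejected: not a KMS ARN'
    return
  fi

  # Order matters: the mrk- pattern must precede the general key pattern.
  case $resource in
    alias/*)   echo 'rejected: alias ARN' ;;
    key/mrk-*) echo 'rejected: multi-Region key' ;;
    key/?*)    echo "ok: region $region" ;;
    *)         echo 'rejected: not a key ARN' ;;
  esac
}

inspect_kms_arn 'arn:aws:kms:us-east-1:111122223333:key/abcd1234-5678-90ab-cdef-000011112222'
# ok: region us-east-1
inspect_kms_arn 'arn:aws:kms:us-east-1:111122223333:alias/example'  # hypothetical alias
# rejected: alias ARN
```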

## Example (Google Cloud, Anthropic managed)

```bash
curl "https://claude.googleapis.com/v1/projects/$ANTHROPIC_GOOGLE_CLOUD_PROJECT/locations/global/claudeOrganization/invoke/v1/organizations/external_keys/$EXTERNAL_KEY_ID" \
    -H 'anthropic-version: 2026-10-21' \
    -H "Authorization: Bearer $(gcloud auth application-default print-access-token)"
```