---
title: Get Federation Issuer
url: https://platform.claude.com/docs/en/api/organization/federation/issuers/retrieve
---

# Get Federation Issuer

**GET** `/v1/organizations/federation_issuers/{federation_issuer_id}`

**Requires an OAuth access token with the `org:admin` scope.** Obtain the token from `ant auth login --scope org:admin` or through a workload identity federation (WIF) rule. Admin API keys are not accepted. See [Manage WIF with the Admin API](https://platform.claude.com/docs/en/manage-claude/wif-admin-api?sdk=http).

Retrieve a federation issuer by its ID (`fdis_...`).

## Path parameters

- `federation_issuer_id: string`

  ID of the federation issuer to retrieve (`fdis_...`).

## Headers

- `"anthropic-version": optional string`

  The version of the Claude API you want to use.

  Read more about [versioning and our version history](https://platform.claude.com/docs/en/api/versioning?sdk=http).

## Returns

- `FederationIssuer object`

  Registered external OIDC identity provider.

  Records an external identity provider (IdP) that the organization trusts for the RFC 7523 jwt-bearer grant. The `issuer_url` must match the JWT `iss` claim exactly.

  - `type: "federation_issuer"`

    default: federation_issuer

  - `id: string`

    Tagged ID of the federation issuer.

  - `archived_at: string or null`

    When this issuer was archived. If set, all rules referencing this issuer reject token exchange.

    format: date-time

  - `archived_by_actor_id: string or null`

    Tagged ID (`user_`/`svac_`) of the actor that archived this issuer.

  - `check_jti: boolean`

    Whether the jwt-bearer exchange accepts each `jti` value only once (replay protection) for tokens from this issuer. Applies only to assertions carrying a `jti` claim; assertions without one are accepted without single-use enforcement.

  - `created_at: string`

    When this issuer was created.

    format: date-time

  - `created_by_actor_id: string or null`

    Tagged ID (`user_`/`svac_`) of the actor that created this issuer.

  - `issuer_url: string`

    The expected `iss` claim value. The `iss` claim of an incoming JWT must match it exactly.

  - `jwks: JWKSDiscovery or JWKSExplicitURL or JWKSInline`

    How signing keys are obtained for signature verification.

    - `JWKSDiscovery object`

      JWKS via the issuer's OIDC discovery document.

      - `type: "discovery"`

      - `ca_cert_pem: optional string or null`

        Optional custom CA (PEM) for TLS verification of the JWKS fetch.

        maxLength: 8192

      - `discovery_base: optional string or null`

        Set when the discovery URL differs from `issuer_url`.

    - `JWKSExplicitURL object`

      JWKS fetched from a fixed endpoint.

      - `type: "explicit_url"`

      - `url: string`

        JWKS endpoint.

        minLength: 1

      - `ca_cert_pem: optional string or null`

        Optional custom CA (PEM) for TLS verification of the JWKS fetch.

        maxLength: 8192

    - `JWKSInline object`

      JWKS supplied directly; no network fetch.

      - `type: "inline"`

      - `keys: array of map[unknown]`

        Inline JWK objects.

        minItems: 1

  - `jwks_polling_disabled_at: string or null`

    If set, Anthropic's JWKS poller has paused polling for this issuer after repeated fetch failures. Once the upstream JWKS endpoint is fixed, re-enable polling by sending `jwks_polling_disabled: false` to the issuer update endpoint (POST). You may need a Console session for this update if the issuer backs a rule with any scope other than `workspace:developer` or `workspace:inference`. See [Permissions and constraints](https://platform.claude.com/docs/en/manage-claude/wif-admin-api?sdk=http#permissions-and-constraints).

    format: date-time

  - `max_jwt_lifetime_seconds: number`

    Maximum allowed iat→exp spread for assertions from this issuer (1-176400 seconds, i.e. up to 49h). Assertions must carry both `iat` and `exp`; a missing `iat` is rejected.

  - `name: string`

    Admin-chosen slug identifier.

  - `poll_status: FederationIssuerPollStatus or null`

    Live state of Anthropic's JWKS polling for this issuer. Populated in both single-issuer and list responses, including for archived issuers. Typically null for inline-key issuers (which are not polled), when poll status is temporarily unavailable, or before polling has started.

    - `consecutive_failures: number`

      Consecutive fetch failures since the last success.

    - `last_fetched_at: string or null`

      When the last successful fetch completed.

      format: date-time

    - `next_poll_at: string or null`

      When the next fetch is scheduled. Null if paused.

      format: date-time

  - `updated_at: string`

    When this issuer was last updated.

    format: date-time

  - `updated_by_actor_id: string or null`

    Tagged ID (`user_`/`svac_`) of the actor that last updated this issuer.
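
The fields `archived_at`, `issuer_url`, `max_jwt_lifetime_seconds`, and `check_jti` each constrain which assertions are accepted. A minimal sketch of how those rules combine is shown here. The `check_assertion` helper, the order of the checks, the inclusive lifetime limit, the temp-file `jti` store, and the sample values are all assumptions for illustration, not Anthropic's implementation. Signature verification and other claim checks are omitted.

```bash
# Issuer settings, as they might be copied from a FederationIssuer object (sample values).
ISSUER_URL="https://token.actions.githubusercontent.com"
ARCHIVED_AT=""                 # empty stands in for null
MAX_JWT_LIFETIME_SECONDS=3600  # assumed value within the 1 to 176400 range
CHECK_JTI=true

# Assumption: a temp file stands in for the store of previously seen jti values.
SEEN_JTI_FILE=$(mktemp)
trap 'rm -f "$SEEN_JTI_FILE"' EXIT

# Hypothetical helper: prints "accept" or "reject: <reason>".
# Usage: check_assertion ISS IAT EXP [JTI]
check_assertion() {
  local iss="$1" iat="$2" exp="$3" jti="${4:-}"
  if [ -n "$ARCHIVED_AT" ]; then
    echo "reject: issuer archived"; return
  fi
  # Exact string comparison: no normalization of trailing slashes or case.
  if [ "$iss" != "$ISSUER_URL" ]; then
    echo "reject: iss mismatch"; return
  fi
  if [ -z "$iat" ] || [ -z "$exp" ]; then
    echo "reject: missing iat or exp"; return
  fi
  # Assumption: a lifetime equal to the maximum is still allowed.
  if [ $((exp - iat)) -gt "$MAX_JWT_LIFETIME_SECONDS" ]; then
    echo "reject: lifetime too long"; return
  fi
  # Single-use enforcement applies only when a jti claim is present.
  if [ "$CHECK_JTI" = true ] && [ -n "$jti" ]; then
    if grep -qxF -- "$jti" "$SEEN_JTI_FILE"; then
      echo "reject: jti already used"; return
    fi
    printf '%s\n' "$jti" >> "$SEEN_JTI_FILE"
  fi
  echo "accept"
}

check_assertion "$ISSUER_URL" 1000 1600 run-1   # accept
check_assertion "$ISSUER_URL" 1000 1600 run-1   # reject: jti already used
check_assertion "$ISSUER_URL/" 1000 1600 run-2  # reject: iss mismatch
```

The last call shows why the exact match matters: a trailing slash alone makes `iss` differ from `issuer_url`.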
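
The `jwks` field is a union tagged by `type`, so a client can branch on that value to see where signing keys come from. This sketch uses a hypothetical `jwks_source` helper. The `/.well-known/openid-configuration` path comes from OpenID Connect Discovery; treating `discovery_base` as a drop-in replacement for `issuer_url` when building that path is an assumption, and the `example.com` URLs are placeholders.

```bash
# Hypothetical helper: prints where signing keys would be looked up.
# Usage: jwks_source TYPE ISSUER_URL [DISCOVERY_BASE] [URL]
jwks_source() {
  local type="$1" issuer_url="$2" discovery_base="${3:-}" url="${4:-}" base
  case "$type" in
    discovery)
      # Assumption: discovery_base, when set, replaces issuer_url as the base URL.
      base="${discovery_base:-$issuer_url}"
      # Drop one trailing slash before appending the well-known path.
      echo "${base%/}/.well-known/openid-configuration"
      ;;
    explicit_url)
      echo "$url"
      ;;
    inline)
      echo "inline keys (no network fetch)"
      ;;
    *)
      echo "unknown jwks type: $type" >&2
      return 1
      ;;
  esac
}

jwks_source discovery "https://token.actions.githubusercontent.com"
# https://token.actions.githubusercontent.com/.well-known/openid-configuration
jwks_source explicit_url "https://idp.example.com" "" "https://idp.example.com/keys"
# https://idp.example.com/keys
```

For `discovery`, the printed URL points to the discovery document, whose `jwks_uri` field gives the location of the key set itself.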

## Example

```bash
curl https://api.anthropic.com/v1/organizations/federation_issuers/$FEDERATION_ISSUER_ID \
    -H 'anthropic-version: 2026-10-21' \
    -H "Authorization: Bearer $ANTHROPIC_API_KEY"
```
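
In a script, it helps to check the ID prefix and the HTTP status before using the body. A minimal sketch, assuming a hypothetical `get_federation_issuer` wrapper and an `OAUTH_ACCESS_TOKEN` variable (placeholder name) that holds an `org:admin` OAuth access token:

```bash
# Hypothetical wrapper: prints the issuer JSON on HTTP 200, fails otherwise.
# Assumption: OAUTH_ACCESS_TOKEN holds an OAuth access token with org:admin scope.
get_federation_issuer() {
  local issuer_id="$1" response status body
  # Federation issuer IDs start with fdis_.
  case "$issuer_id" in
    fdis_?*) ;;
    *) echo "expected an fdis_ ID, got: $issuer_id" >&2; return 2 ;;
  esac
  # -w appends the status code on its own line after the response body.
  response=$(curl -sS -w '\n%{http_code}' \
    "https://api.anthropic.com/v1/organizations/federation_issuers/$issuer_id" \
    -H 'anthropic-version: 2026-10-21' \
    -H "Authorization: Bearer $OAUTH_ACCESS_TOKEN") || return 1
  status=$(printf '%s\n' "$response" | tail -n 1)
  body=$(printf '%s\n' "$response" | sed '$d')
  if [ "$status" != 200 ]; then
    echo "request failed with HTTP $status: $body" >&2
    return 1
  fi
  printf '%s\n' "$body"
}
```

Call it as `get_federation_issuer "$FEDERATION_ISSUER_ID"`. Errors go to stderr, so only a successful response body reaches a downstream pipe.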

### Response (200)

```json
{
  "id": "fdis_01SDCCSbTxrXDpWc1phhtcfK",
  "archived_at": "2019-12-27T18:11:19.117Z",
  "archived_by_actor_id": "archived_by_actor_id",
  "check_jti": true,
  "created_at": "2024-10-30T23:58:27.427722Z",
  "created_by_actor_id": "created_by_actor_id",
  "issuer_url": "https://token.actions.githubusercontent.com",
  "jwks": {
    "type": "discovery",
    "ca_cert_pem": "ca_cert_pem",
    "discovery_base": "discovery_base"
  },
  "jwks_polling_disabled_at": "2019-12-27T18:11:19.117Z",
  "max_jwt_lifetime_seconds": 0,
  "name": "github-actions",
  "poll_status": {
    "consecutive_failures": 0,
    "last_fetched_at": "2019-12-27T18:11:19.117Z",
    "next_poll_at": "2019-12-27T18:11:19.117Z"
  },
  "type": "federation_issuer",
  "updated_at": "2024-10-30T23:58:27.427722Z",
  "updated_by_actor_id": "updated_by_actor_id"
}
```
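
To monitor key fetching, `jwks_polling_disabled_at` and `poll_status.consecutive_failures` can be combined into one summary. The `poll_state` helper and its labels below are assumptions for illustration; it expects the literal string `null` for JSON nulls, which is what `jq -r` prints.

```bash
# Hypothetical helper: summarizes JWKS polling health with assumed labels.
# Usage: poll_state JWKS_POLLING_DISABLED_AT CONSECUTIVE_FAILURES
poll_state() {
  local disabled_at="$1" failures="$2"
  if [ "$disabled_at" != null ]; then
    # Polling was paused after repeated fetch failures.
    echo "paused since $disabled_at"
  elif [ "$failures" = null ]; then
    # poll_status is null: inline keys, status unavailable, or not started yet.
    echo "no poll status"
  elif [ "$failures" -gt 0 ]; then
    echo "failing ($failures consecutive failures)"
  else
    echo "healthy"
  fi
}

poll_state "2019-12-27T18:11:19.117Z" 0  # paused since 2019-12-27T18:11:19.117Z
poll_state null 3                        # failing (3 consecutive failures)
```

With a response saved to a file, the two arguments can be read with `jq -r '.jwks_polling_disabled_at'` and `jq -r '.poll_status.consecutive_failures'`. The paused check comes first because that state needs action: polling resumes only after it is re-enabled through the issuer update endpoint.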