---
title: Get Federation Rule
url: https://platform.claude.com/docs/en/api/organization/federation/rules/retrieve
---

# Get Federation Rule

**GET** `/v1/organizations/federation_rules/{federation_rule_id}`

**Requires an OAuth access token with the `org:admin` scope**, obtained from `ant auth login --scope org:admin` or from a workload identity federation (WIF) rule. Admin API keys are not accepted. See [Manage WIF with the Admin API](https://platform.claude.com/docs/en/manage-claude/wif-admin-api?sdk=http).

Retrieve a federation rule by its ID (`fdrl_...`).

## Path parameters

- `federation_rule_id: string`

  ID of the federation rule (`fdrl_...`).

## Headers

- `"anthropic-version": optional string`

  The version of the Claude API you want to use.

  Read more about [versioning and our version history](https://platform.claude.com/docs/en/api/versioning?sdk=http).

## Returns

- `FederationRule object`

  Authorization rule binding an external OIDC identity to Anthropic.

  At token exchange, the rule's match conditions are evaluated and an OAuth
  access token is minted for the resolved target. The token is scoped to a
  single workspace where the rule is enabled; when the rule is enabled for
  more than one workspace, the caller chooses which one at exchange time.

  For rules enabled via `workspace_ids` or `applies_to_all_workspaces`, the
  target service account must be a member of that workspace (it is
  implicitly a member of the default workspace). Rules carrying only the
  legacy `workspace_id` binding do not enforce this membership check.

  - `type: "federation_rule"`

    default: federation_rule

  - `id: string`

    Tagged ID of the federation rule.

  - `applies_to_all_workspaces: boolean`

    When true, this rule is enabled for every workspace in the org (including ones created after the rule). `workspace_ids` is ignored at exchange time.

  - `archived_at: string or null`

    If set, this rule is archived and rejects token exchange.

    format: date-time

  - `archived_by_actor_id: string or null`

    Tagged ID (`user_`/`svac_`) of the actor that archived this rule.

  - `attributes: map[string] or null`

    CEL expressions extracting named values from claims. Not yet supported; always null.

  - `created_at: string`

    When this rule was created.

    format: date-time

  - `created_by_actor_id: string or null`

    Tagged ID (`user_`/`svac_`) of the actor that created this rule.

  - `description: string or null`

    Optional free-text description.

  - `issuer_id: string`

    Tagged ID of the issuer whose tokens this rule accepts.

  - `issuer_name: string or null`

    Issuer's display name at read time.

  - `match: FederationRuleMatch`

    Conditions the verified JWT must satisfy for this rule to apply. All populated matcher fields must pass.

    - `audience: optional string or null`

      Exact match against the `aud` claim (any element if array). When omitted, the JWT's `aud` must still equal Anthropic's expected audience for the issuer; setting this field overrides that default.

      maxLength: 1024

    - `claims: optional map[string] or null`

      Exact-match `{claim: value}` pairs against top-level claims. Only string-valued claims can be matched; use `condition` for non-string claims.

    - `condition: optional string or null`

      CEL expression over claims for logic the structural fields can't express. Must evaluate to a boolean and may reference only the `claims` variable; a constant-true expression (such as `true`) is rejected with 400.

      maxLength: 4096

    - `subject_prefix: optional string or null`

      Match the verified JWT `sub` claim. Exact match unless the value ends with `*`, in which case it is a prefix match. Example: `repo:my-org/my-repo:ref:refs/heads/main`.

      maxLength: 1024

  - `name: string`

    Admin-chosen slug identifier.

  - `oauth_scope: string`

    Space-separated OAuth scopes granted on the minted token.

  - `target: ServiceAccountTarget`

    What this rule targets. Check `type` before reading the other fields. Tokens minted via a rule whose target `type` is `service_account` act as that service account.

    - `type: "service_account"`

    - `service_account_id: string`

      Tagged ID of the service account to mint tokens for.

    - `service_account_name: optional string or null`

      Service account's display name at read time. Ignored on writes.

  - `token_lifetime_seconds: number`

    Lifetime in seconds of access tokens minted via this rule. Minted tokens are capped at `max(60, min(this value, 2 × remaining assertion validity))` seconds.

  - `updated_at: string`

    When this rule was last updated.

    format: date-time

  - `updated_by_actor_id: string or null`

    Tagged ID (`user_`/`svac_`) of the actor that last updated this rule.

  - `workspace_id: string or null`

    Legacy single-workspace binding. Prefer `workspace_ids` and the `/federation_rules/{federation_rule_id}/workspaces` sub-resource for managing workspace enablement.

  - `workspace_ids: array of string`

    Tagged IDs of the workspaces this rule is enabled for. May be empty for older rules that only carry the legacy `workspace_id` binding. Ignored at exchange time when `applies_to_all_workspaces` is true (the list may still be non-empty).
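
Two of the fields above, `match.subject_prefix` and `token_lifetime_seconds`, carry small rules that are easy to misread. The following is a minimal sketch of both as described on this page, not the server's implementation. The helper names `subject_matches` and `minted_lifetime` are hypothetical, and `minted_lifetime` takes the remaining assertion validity in whole seconds.

```bash
# Hypothetical helper: succeeds if the JWT `sub` satisfies `subject_prefix`.
subject_matches() {
  local pattern="$1" sub="$2" prefix
  case "$pattern" in
    *\*)
      # Trailing "*": drop it and compare as a literal prefix.
      prefix="${pattern%?}"
      case "$sub" in "$prefix"*) return 0 ;; esac
      ;;
    *)
      # No trailing "*": require an exact match.
      [ "$sub" = "$pattern" ] && return 0
      ;;
  esac
  return 1
}

# Hypothetical helper: max(60, min(configured, 2 * remaining)).
# Both arguments are whole seconds.
minted_lifetime() {
  local configured="$1" remaining="$2" cap lifetime
  cap=$(( 2 * remaining ))
  lifetime=$(( configured < cap ? configured : cap ))
  echo $(( lifetime > 60 ? lifetime : 60 ))
}

if subject_matches 'repo:my-org/my-repo:*' 'repo:my-org/my-repo:ref:refs/heads/main'; then
  echo "subject accepted"   # prints "subject accepted"
fi

minted_lifetime 3600 7200   # prints 3600 (configured value is the smaller one)
minted_lifetime 3600 300    # prints 600 (twice the remaining validity)
minted_lifetime 3600 10     # prints 60 (floor)
```

A short-lived assertion can therefore yield a token that expires well before `token_lifetime_seconds`.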

## Example

```bash
curl https://api.anthropic.com/v1/organizations/federation_rules/$FEDERATION_RULE_ID \
    -H 'anthropic-version: 2026-10-21' \
    -H "Authorization: Bearer $ANTHROPIC_API_KEY"
```
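
For use in scripts, the same request can be wrapped so that a malformed ID, a missing token, or an HTTP error produces a non-zero exit status. This is one possible sketch: the function name `get_federation_rule` is hypothetical, the variable `ANTHROPIC_AUTH_TOKEN` holds an `org:admin` OAuth access token, and it assumes curl 7.76 or later for `--fail-with-body`.

```bash
# Hypothetical helper: prints the rule's JSON body to stdout.
get_federation_rule() {
  local rule_id="$1"

  # Reject IDs that lack the fdrl_ prefix before making a request.
  case "$rule_id" in
    fdrl_*) ;;
    *) echo "expected an ID of the form fdrl_..., got: $rule_id" >&2; return 2 ;;
  esac

  # ANTHROPIC_AUTH_TOKEN holds an org:admin OAuth access token.
  if [ -z "${ANTHROPIC_AUTH_TOKEN:-}" ]; then
    echo "ANTHROPIC_AUTH_TOKEN is not set" >&2
    return 2
  fi

  # --fail-with-body (curl 7.76+) exits non-zero on HTTP 400 and above
  # while still printing the error body.
  curl --silent --show-error --fail-with-body \
    "https://api.anthropic.com/v1/organizations/federation_rules/$rule_id" \
    -H 'anthropic-version: 2026-10-21' \
    -H "Authorization: Bearer $ANTHROPIC_AUTH_TOKEN"
}
```

For example, `get_federation_rule "$FEDERATION_RULE_ID" > rule.json` saves the response for later inspection.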

### Response (200)

```json
{
  "id": "fdrl_01SDCCSbTxrXDpWc1phhtcfK",
  "applies_to_all_workspaces": true,
  "archived_at": "2019-12-27T18:11:19.117Z",
  "archived_by_actor_id": "archived_by_actor_id",
  "attributes": {
    "foo": "string"
  },
  "created_at": "2024-10-30T23:58:27.427722Z",
  "created_by_actor_id": "created_by_actor_id",
  "description": "description",
  "issuer_id": "issuer_id",
  "issuer_name": "issuer_name",
  "match": {
    "audience": "audience",
    "claims": {
      "foo": "string"
    },
    "condition": "condition",
    "subject_prefix": "subject_prefix"
  },
  "name": "prod-deploy-pipeline",
  "oauth_scope": "oauth_scope",
  "target": {
    "service_account_id": "svac_01SDCCSbTxrXDpWc1phhtcfK",
    "type": "service_account",
    "service_account_name": "service_account_name"
  },
  "token_lifetime_seconds": 0,
  "type": "federation_rule",
  "updated_at": "2024-10-30T23:58:27.427722Z",
  "updated_by_actor_id": "updated_by_actor_id",
  "workspace_id": "workspace_id",
  "workspace_ids": [
    "string"
  ]
}
```
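
Whether a retrieved rule can be used for a given workspace depends on four response fields read together: `archived_at`, `applies_to_all_workspaces`, `workspace_ids`, and the legacy `workspace_id`. The sketch below shows one reading of that precedence. The helper name `rule_enabled_for` and the workspace IDs `ws_a` and `ws_b` are hypothetical. It does not check service account membership or the `match` conditions.

```bash
# Hypothetical helper. Arguments: workspace to test, archived_at,
# applies_to_all_workspaces, legacy workspace_id, then each workspace_ids entry.
# JSON null is passed as the literal string "null".
rule_enabled_for() {
  local workspace="$1" archived_at="$2" applies_to_all="$3" legacy_id="$4" id
  shift 4

  # Archived rules reject token exchange.
  [ "$archived_at" = null ] || return 1

  # Org-wide rules ignore workspace_ids.
  [ "$applies_to_all" = true ] && return 0

  # workspace_ids may be empty for older rules that only carry the legacy binding.
  if [ "$#" -eq 0 ]; then
    [ "$workspace" = "$legacy_id" ] && return 0
    return 1
  fi

  # workspace_ids lists the workspaces the rule is enabled for.
  for id in "$@"; do
    [ "$id" = "$workspace" ] && return 0
  done
  return 1
}

# ws_a and ws_b are placeholder workspace IDs.
if rule_enabled_for ws_b null false null ws_a ws_b; then
  echo "enabled"   # prints "enabled"
fi
```

If `jq` is available and the response is saved as `rule.json` (a hypothetical file name), `jq -r '.archived_at, .applies_to_all_workspaces, .workspace_id, .workspace_ids[]' rule.json` prints the fields in the order the helper expects after its first argument.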