---
title: Get Invite
url: https://platform.claude.com/docs/en/api/organization/invites/retrieve
---

# Get Invite

**GET** `/v1/organizations/invites/{invite_id}`

Retrieve a single Invite by its ID.

## Path parameters

- `invite_id: string`

  ID of the Invite to retrieve.

## Headers

- `"anthropic-version": optional string`

  The version of the Claude API you want to use.

  For details, see [versioning and version history](https://platform.claude.com/docs/en/api/versioning?sdk=http).
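
The path parameter and the optional header can be combined into one request. The following is a minimal sketch, assuming the host and `Authorization` header shown in the Example section. The function name `request_invite` is hypothetical.

```bash
# Hypothetical helper. Usage: request_invite INVITE_ID [API_VERSION]
request_invite() {
  local invite_id="${1:?invite_id is required}"
  local version="${2:-}"

  # Assumption: host and auth scheme match this page's curl example.
  set -- "https://api.anthropic.com/v1/organizations/invites/${invite_id}" \
    -H "Authorization: Bearer ${ANTHROPIC_API_KEY:?API key is not set}"

  # anthropic-version is optional, so append it only when a value is given.
  if [ -n "$version" ]; then
    set -- "$@" -H "anthropic-version: ${version}"
  fi

  curl -sS "$@"
}
```

Building the argument list with `set --` keeps each header as a single argument, so the space after the colon is not split by the shell.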

## Returns

- `OrganizationInvite object`

  - `type: "invite"`

    Object type.

    For Invites, this is always `"invite"`.

    default: invite

  - `id: string`

    ID of the Invite.

  - `accepted_at: string or null`

    RFC 3339 datetime string indicating when the Invite was accepted, or null if it has not been accepted.

    format: date-time

  - `created_by: OrganizationInviteActor or null`

    Who sent the Invite: a User, a service account, an Admin API key, an API key, or Anthropic staff. Null if the sender isn't recorded.

    - `OrganizationInviteUserActor object`

      - `type: "user_actor"`

        Actor type. Always `"user_actor"` for a User.

        default: user_actor

      - `user_id: string`

        ID of the User who sent the Invite.

    - `OrganizationInviteServiceAccountActor object`

      - `type: "service_account_actor"`

        Actor type. Always `"service_account_actor"` for a service account.

        default: service_account_actor

      - `service_account_id: string`

        ID of the service account that sent the Invite.

    - `OrganizationInviteAdminAPIKeyActor object`

      - `type: "admin_api_key_actor"`

        Actor type. Always `"admin_api_key_actor"` for an Admin API key.

        default: admin_api_key_actor

      - `admin_api_key_id: string`

        ID of the Admin API key that sent the Invite.

    - `OrganizationInviteAPIActor object`

      - `type: "api_actor"`

        Actor type. Always `"api_actor"` for an API key.

        default: api_actor

      - `api_key_id: string`

        ID of the API key that sent the Invite.

    - `OrganizationInviteAnthropicActor object`

      - `type: "anthropic_actor"`

        Actor type. Always `"anthropic_actor"` for Anthropic staff.

        default: anthropic_actor

      - `email_address: unknown or null`

        Always null. Anthropic staff aren't named.

  - `email: string`

    Email address of the User being invited.

  - `expires_at: string`

    RFC 3339 datetime string indicating when the Invite expires.

    format: date-time

  - `invited_at: string`

    RFC 3339 datetime string indicating when the Invite was created.

    format: date-time

  - `rbac_group_ids: array of string`

    IDs of the RBAC groups recorded on the Invite (Claude Enterprise organizations). The User is assigned to these groups when the Invite is accepted. `[]` when there are none.

  - `role: OrganizationRole`

    Organization role of the User.

    - `"admin"`

    - `"billing"`

    - `"claude_code_user"`

    - `"developer"`

    - `"managed"`

    - `"membership_admin"`

    - `"owner"`

    - `"primary_owner"`

    - `"user"`

  - `status: "accepted" or "deleted" or "expired" or "pending"`

    Status of the Invite.

    - `"accepted"`

    - `"deleted"`

    - `"expired"`

    - `"pending"`

## Example

```bash
# Requires INVITE_ID and ANTHROPIC_API_KEY to be set in the shell.
curl "https://api.anthropic.com/v1/organizations/invites/$INVITE_ID" \
    -H 'anthropic-version: 2026-10-21' \
    -H "Authorization: Bearer $ANTHROPIC_API_KEY"
```
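
By default, `curl` exits successfully even when the server returns an HTTP error, so a script may want to check the status code before parsing the body. A minimal sketch follows, assuming any status other than 200 should be treated as a failure. The function name `fetch_invite` is hypothetical.

```bash
# Hypothetical helper. Usage: fetch_invite INVITE_ID
fetch_invite() {
  local response http_code body

  # -w appends the HTTP status code on its own line after the body.
  response=$(curl -sS -w '\n%{http_code}' \
    "https://api.anthropic.com/v1/organizations/invites/$1" \
    -H 'anthropic-version: 2026-10-21' \
    -H "Authorization: Bearer ${ANTHROPIC_API_KEY:?API key is not set}") || return 1

  http_code=$(printf '%s\n' "$response" | tail -n 1)  # last line
  body=$(printf '%s\n' "$response" | sed '$d')        # everything before it

  # Assumption: only 200 counts as success.
  if [ "$http_code" = "200" ]; then
    printf '%s\n' "$body"
  else
    printf 'request failed: HTTP %s\n%s\n' "$http_code" "$body" >&2
    return 1
  fi
}
```

Splitting the output by hand, rather than passing `--fail`, keeps the error body available for debugging.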

### Response (200)

```json
{
  "id": "invite_015gWxCN9Hfg2QhZwTK7Mdeu",
  "accepted_at": "2019-12-27T18:11:19.117Z",
  "created_by": {
    "type": "user_actor",
    "user_id": "user_01WxYzAbCdEfGhJkMnPqRsTu"
  },
  "email": "user@example.com",
  "expires_at": "2024-11-20T23:58:27.427722Z",
  "invited_at": "2024-10-30T23:58:27.427722Z",
  "rbac_group_ids": [
    "string"
  ],
  "role": "admin",
  "status": "pending",
  "type": "invite"
}
```
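
A client might use `status` and `expires_at` together to decide whether an Invite is still open. The sketch below assumes that timestamps are in UTC with a `Z` suffix, as in this response, and that "open" means `pending` and not yet past `expires_at`. The helpers `ts_digits` and `invite_is_open` are hypothetical.

```bash
# Hypothetical helper: keep YYYY-MM-DDTHH:MM:SS and drop the separators,
# giving an integer that sorts chronologically.
# Assumption: the input is UTC; offsets and fractional seconds are ignored.
ts_digits() {
  printf '%.19s' "$1" | tr -cd '0-9'
}

# Hypothetical helper. Usage: invite_is_open STATUS EXPIRES_AT [NOW]
# Assumption: open means pending and expiring after NOW (default: current time).
invite_is_open() {
  local invite_status="$1"
  local expires_at="$2"
  local now="${3:-$(date -u +%Y-%m-%dT%H:%M:%SZ)}"

  [ "$invite_status" = "pending" ] &&
    [ "$(ts_digits "$expires_at")" -gt "$(ts_digits "$now")" ]
}

# Values from the response above, checked against a fixed illustrative time.
if invite_is_open pending 2024-11-20T23:58:27.427722Z 2024-11-01T00:00:00Z; then
  echo "open"  # prints "open"
fi
```

Checking the timestamp as well as the status guards against acting on a cached response whose `status` was read before the Invite expired.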