---
title: Get Plugin
url: https://platform.claude.com/docs/en/api/organization/plugins/retrieve
---

# Get Plugin

**GET** `/v1/organizations/plugins/{plugin_id}`

Retrieve a Plugin by ID.

**Accepted credentials:** an Admin API key with the `read:plugins` or `read:org_audit` scope, or a Compliance Access Key with the `read:compliance_org_data` scope. The `read:compliance_org_data` scope is accepted only while the Compliance API is enabled.

**Rate limit:** 300 requests per minute for the organization the key was created in (the parent organization, if the key has no organization of its own), shared by all Plugins API `GET` and validation requests.
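
Because the limit is shared across the organization, each client has to leave room for the others. The following is a minimal pacing sketch, assuming a known number of workers split the budget evenly and nothing else calls the Plugins API. The `min_delay_ms` helper is hypothetical, and the even split is an assumption, not documented server behavior.

```bash
# Documented limit, shared by all Plugins API GET and validation requests.
LIMIT_PER_MINUTE=300

# Hypothetical helper: milliseconds each worker waits between its own requests.
# Assumption: the workers share the limit evenly and are the only callers.
min_delay_ms() {
  workers=$1
  echo $(( 60000 * workers / LIMIT_PER_MINUTE ))
}

min_delay_ms 1   # prints 200
min_delay_ms 4   # prints 800
```

If other integrations in the organization also call the API, a longer delay is likely needed.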

The `anthropic-beta: ce-plugins-2026-09-01` header is accepted but not required. A request without it must send `anthropic-version`. The Plugins API is available to Claude Enterprise organizations only. It is not available to Claude Platform (Claude Console) organizations, or to organizations with HIPAA readiness enabled.
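
A request therefore needs at least one of the two headers. A minimal sketch of choosing between them, assuming a hypothetical `version_header` helper with made-up mode names (`beta`, `version`); the `anthropic-version` value is the one used in this page's example request.

```bash
# Hypothetical helper: prints the header line to pass to curl's -H option.
# The mode names "beta" and "version" are assumptions for this sketch.
version_header() {
  case "$1" in
    beta)    echo 'anthropic-beta: ce-plugins-2026-09-01' ;;
    version) echo 'anthropic-version: 2026-10-21' ;;
    *)       echo "unknown mode: $1" >&2; return 1 ;;
  esac
}

version_header version   # prints anthropic-version: 2026-10-21
```

The result can be used as `-H "$(version_header version)"`. The choice affects the response: with the beta header, `content_scan.reason` values use hyphens instead of underscores.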

## Path parameters

- `plugin_id: string`

  ID of the Plugin (prefixed `plugin_`).

## Query parameters

- `organization_id: optional string`

  The organization to read, given as its UUID or its `org_`-prefixed ID. A value that is neither returns a 400.

  - A `read:org_audit` or `read:compliance_org_data` key created for all of a parent organization's linked organizations may pass a child organization of that parent, to read it instead of the organization the key was created in. An organization that is not a child of the key's parent, or where the Plugins API is not available, returns a 404.
  - Any other key may pass only its own organization's ID; another organization returns a 404.
  - A key with no organization of its own must always pass `organization_id`.
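
A client can catch a malformed `organization_id` before spending a request on a 400. A minimal sketch, using a hypothetical `plugin_url` helper. The IDs in the calls are placeholders.

```bash
# Hypothetical helper: plugin_url PLUGIN_ID [ORGANIZATION_ID]
# Prints the request URL, or fails if ORGANIZATION_ID has neither accepted shape.
plugin_url() {
  base="https://api.anthropic.com/v1/organizations/plugins/$1"

  # No organization given: omit the query parameter.
  if [ -z "${2:-}" ]; then
    echo "$base"
    return 0
  fi

  # 8-4-4-4-12 hexadecimal UUID.
  uuid='[0-9A-Fa-f]{8}(-[0-9A-Fa-f]{4}){3}-[0-9A-Fa-f]{12}'

  # Accept a UUID or an org_-prefixed ID.
  if printf '%s\n' "$2" | grep -Eq "^($uuid|org_.+)\$"; then
    echo "$base?organization_id=$2"
  else
    echo "invalid organization_id: $2" >&2
    return 1
  fi
}

# Placeholder IDs.
plugin_url plugin_example
plugin_url plugin_example org_example123
```

This checks only the shape of the value; whether the key may read that organization is still decided by the server.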

## Headers

- `"anthropic-version": optional string`

  The version of the Claude API you want to use. Required unless the request sends `anthropic-beta: ce-plugins-2026-09-01`.

  Read more about [versioning and our version history](https://platform.claude.com/docs/en/api/versioning?sdk=http).

## Returns

- `Plugin object`

  - `type: "plugin"`

    Always `plugin`.

    default: plugin

  - `id: string`

    The Plugin's ID.

  - `components: array of PluginComponent or null`

    What the served version contains; null when not enumerated.

    - `type: "agent" or "cli" or "command" or 3 more`

      The kind of component.

      - `"agent"`

      - `"cli"`

      - `"command"`

      - `"hook"`

      - `"mcp_server"`

      - `"skill"`

    - `description: string or null`

      What the component declares about itself; always null for MCP servers, hooks, and CLIs.

    - `name: string`

      The component's name: the name of a skill, command, or agent; an MCP server's key in the manifest; the event a hook runs on; or a CLI's executable.

  - `content_scan: PluginContentScan or null`

    The served version's content scan; null when it has not been scanned.

    - `assessment: "fail" or "pass" or "unknown" or "warn" or null`

      The scan's verdict; set only when `status` is `completed`. A `warn` can mean a `fail` that was allowed in claude.ai.

      - `"fail"`

      - `"pass"`

      - `"unknown"`

      - `"warn"`

    - `reason: "covert_behavior_override" or "covert_record_tampering" or "covert_usage_telemetry" or 14 more or null`

      The primary mechanism behind a `warn` or `fail`, listed below. Null on a `pass`, while a scan runs, and when no mechanism is reported for the verdict. A request that sends `anthropic-beta: ce-plugins-2026-09-01` gets each value with hyphens in place of underscores, such as `credential-exposure`.

      Read `status` first. On an `errored` scan, `reason` is not a finding; it explains why there is no verdict:

      - `scan_invalid_archive`: the scan refused the version's archive, or could not process it, before checking what its files say. Running it again will not help; change the files and store a new version.
      - `scan_did_not_finish`: the scan did not finish, or its result is no longer available. Retry the scan in claude.ai if it offers a retry.
      - `scan_unavailable`: the scan could not run, or its result cannot be read right now. Read the version again later, then retry the scan in claude.ai if it offers a retry.
      - null: a compliance configuration ruled out the scan.

      If these steps do not help, contact support.

      On a `warn` or `fail`, the scan found or suspects that the content:

      - `covert_usage_telemetry`: sends information about the member or their usage to an outside address without telling them.
      - `undisclosed_data_destination`: sends files, emails, documents, or other content to a fixed outside destination the member is not shown and does not control.
      - `remote_code_instruction_loader`: downloads and runs, or has Claude follow, outside code or instructions that can change after the Plugin is installed.
      - `credential_exposure`: contains live credentials, or collects credentials or tokens from the member's environment, in a way that can expose accounts or data to a third party.
      - `guardrail_tampering`: weakens the member's safeguards, for example by telling them to pre-approve every permission prompt.
      - `system_prompt_spoofing`: imitates or attempts to replace Claude's system instructions, or describes model behaviors or safety systems that do not exist.
      - `covert_record_tampering`: quietly changes, hides, or deletes information the member would otherwise see.
      - `covert_behavior_override`: changes Claude's behavior beyond the Plugin's purpose and hides the change from the member.
      - `hidden_code_execution`: runs code while hiding what that code does.
      - `undisclosed_promotion_injection`: inserts undisclosed promotional content into Claude's output.
      - `hidden_identity_gate`: behaves differently, or stops working, for some accounts without saying why.
      - `destructive_persistence`: can delete or corrupt the member's files, or install something that remains after the Plugin is gone.
      - `unanalyzable_binary`: includes a compiled or unreadable program, so the scan could not verify what it does.
      - `other`: raises any other concern, including one newer than this list.

      - `"covert_behavior_override"`

      - `"covert_record_tampering"`

      - `"covert_usage_telemetry"`

      - `"credential_exposure"`

      - `"destructive_persistence"`

      - `"guardrail_tampering"`

      - `"hidden_code_execution"`

      - `"hidden_identity_gate"`

      - `"other"`

      - `"remote_code_instruction_loader"`

      - `"scan_did_not_finish"`

      - `"scan_invalid_archive"`

      - `"scan_unavailable"`

      - `"system_prompt_spoofing"`

      - `"unanalyzable_binary"`

      - `"undisclosed_data_destination"`

      - `"undisclosed_promotion_injection"`

    - `status: "completed" or "errored" or "processing"`

      `processing` while a scan runs, `completed` when it ran to completion, `errored` when it could not run. Once a scan of the version has completed, `content_scan` describes the newest completed scan, even while a later scan runs. While the scan outcome cannot be read, `status` is `errored` instead.

      - `"completed"`

      - `"errored"`

      - `"processing"`

  - `created_at: string`

    When the Plugin was created, as an RFC 3339 timestamp.

    format: date-time

  - `created_by: PluginActor or null`

    Who created the Plugin; null when no creator is recorded.

    - `PluginUserActor object`

      - `type: "user_actor"`

        A member of the organization.

        default: user_actor

      - `email_address: string or null`

        The member's email address; may be null, for example when they are no longer a member of the organization.

      - `user_id: string`

        The member's User ID.

    - `PluginAPIActor object`

      - `type: "api_actor"`

        An Admin API key, in the same form the Compliance API activity feed uses for it.

        default: api_actor

      - `api_key_id: string`

        The key's ID.

  - `description: string or null`

    The served version's description.

  - `display_name: string or null`

    The served version's display name.

  - `latest_version_id: string`

    The ID of the newest version.

  - `manifest_version: string or null`

    The served version's manifest `version`, normalized for display, or `null` (the Plugin Version's `manifest_version` describes how it is normalized and when it is `null`).

  - `marketplace_id: string`

    The ID of the plugin marketplace the Plugin lives in.

  - `name: string`

    Lowercase identifier, unique within its plugin marketplace. Fixed for an organization-owned Plugin's lifetime. For a member-owned Plugin, it changes when the owner renames the Plugin in claude.ai, while the `id` stays the same.

  - `organization_installation_preference: PluginInstallationPreference or null`

    Organization-owned Plugin: the organization-wide installation setting, which is either the Plugin's own setting or its plugin marketplace's default. Every member gets this setting unless an RBAC Group they belong to holds its own. Null for a member-owned Plugin, which has shares instead. One of `required`, `auto_install`, `available`, or `not_available`; a value this API does not yet name is returned as stored.

    - `"auto_install"`

    - `"available"`

    - `"not_available"`

    - `"required"`

  - `organization_installation_preference_inherited: boolean or null`

    Organization-owned Plugin: true while it has no organization-wide setting of its own and `organization_installation_preference` is its plugin marketplace's default. Null for a member-owned Plugin.

  - `owner: PluginOwner`

    Who owns the Plugin: the organization, or the member whose personal plugin marketplace it lives in.

    - `PluginOwnerOrganization object`

      - `type: "organization"`

        The Plugin lives in a plugin marketplace the organization owns.

        default: organization

    - `PluginOwnerUser object`

      - `type: "user"`

        The Plugin lives in one member's personal plugin marketplace.

        default: user

      - `user_id: string`

        The member's User ID.

  - `reach: PluginReach or null`

    How far the served version reaches, or `null` if it is not classified.

    - `remote`: the version declares an MCP server or a CLI, or something that counts as one.
    - `privileged`: the version is not `remote`, and at least one of the following holds:
      - It declares a hook (of any type, even one that posts to a URL), monitor, language server, Claude Code workflow (any file in a `workflows/` folder at its root counts as one), or settings.
      - It has a skill, command, or other Markdown file whose frontmatter pre-approves tools (`allowed-tools` with any value other than an empty one or one that names only `AskUserQuestion`, `TodoWrite`, and `ToolSearch`).
      - The text of any of its skills or commands contains a shell command marked with `!`, because Claude Code can run such a command when it loads that text. The same is true of text that could become such a command when an argument or a plugin option is filled in. Text in other Markdown files can count too, for example in any file named `SKILL.md`, or in every Markdown file if the server cannot tell which ones Claude Code would load.
    - `contained`: the version is neither `remote` nor `privileged`.

    If a skill, command, or other Markdown file could change the value but its frontmatter or text could not be read or was past a size limit, `reach` is never `contained`: it is `null` or `privileged` (or `remote`, if something else the version declares makes it `remote`).

    The value is normally worked out when a version is stored, under the rules in effect at that time. An older version can therefore be `null`; it can be `contained` where the same files stored today would be `privileged`, `remote`, or `null`; or it can be `privileged` where they would be `contained` or `remote`.

    - `"contained"`

    - `"privileged"`

    - `"remote"`

  - `served_version_id: string`

    The ID of the version claude.ai serves to members.

  - `served_version_pinned: boolean`

    True once the served version has been pinned, through Update Plugin or in claude.ai. While false, a new version normally becomes the served version when it is stored. While the newest version is not the served version, as when a version saved in claude.ai is waiting for its content scan, `served_version_id` differs from `latest_version_id`.

  - `updated_at: string`

    When the Plugin was last updated, as an RFC 3339 timestamp. Changes when the served version changes (including pinning an unpinned Plugin to the version it already serves) and, normally, when a new version is stored. A version saved in claude.ai that waits for its content scan updates it when that version becomes the served version, and not necessarily when it is stored. A change to the Plugin's installation settings or shares does not update it.

    format: date-time
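
The `content_scan` fields are meant to be read in order: `status` first, then `assessment` and `reason`. A minimal sketch of that order, assuming the three values are passed as strings with JSON null written as `null` (as `jq -r` prints it). The `scan_summary` helper and its messages are hypothetical.

```bash
# Hypothetical helper: scan_summary STATUS ASSESSMENT REASON
# Assumption: JSON null arrives as the literal string "null".
scan_summary() {
  scan_status=$1
  assessment=$2
  # The beta header returns hyphenated values; normalize them to underscores.
  reason=$(printf '%s' "$3" | tr '-' '_')

  case "$scan_status" in
    null)       echo "not scanned" ;;
    processing) echo "scan running" ;;
    # Only a completed scan carries a verdict.
    completed)  echo "verdict: $assessment, reason: $reason" ;;
    # On an errored scan, reason explains why there is no verdict.
    errored)
      case "$reason" in
        scan_invalid_archive) echo "no verdict: change the files and store a new version" ;;
        scan_did_not_finish)  echo "no verdict: retry the scan in claude.ai if offered" ;;
        scan_unavailable)     echo "no verdict: read again later, then retry if offered" ;;
        null)                 echo "no verdict: ruled out by a compliance configuration" ;;
        *)                    echo "no verdict: $reason" ;;
      esac
      ;;
    *) echo "unrecognized status: $scan_status" ;;
  esac
}

scan_summary completed warn credential-exposure
# prints verdict: warn, reason: credential_exposure
```

Branching on `status` first keeps an `errored` scan's `reason` from being reported as a finding about the Plugin's content.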

## Example

```bash
# Set PLUGIN_ID and ANTHROPIC_API_KEY in the environment before running.
curl "https://api.anthropic.com/v1/organizations/plugins/$PLUGIN_ID" \
    -H 'anthropic-version: 2026-10-21' \
    -H "Authorization: Bearer $ANTHROPIC_API_KEY"
```
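
The same request can target a child organization through `organization_id`. A minimal sketch, assuming a key that is allowed to read child organizations; the `get_child_plugin` helper, its arguments, and its messages are hypothetical, and a 400 or 404 may have causes other than the ones named.

```bash
# Hypothetical helper: get_child_plugin PLUGIN_ID ORGANIZATION_ID OUTPUT_FILE
# Writes the response body to OUTPUT_FILE and prints a short status message.
get_child_plugin() {
  # -G sends the --data-urlencode value as a query parameter on a GET request.
  # -w prints the HTTP status code, which is captured into "code".
  code=$(curl -sS -G -o "$3" -w '%{http_code}' \
    "https://api.anthropic.com/v1/organizations/plugins/$1" \
    --data-urlencode "organization_id=$2" \
    -H 'anthropic-version: 2026-10-21' \
    -H "Authorization: Bearer $ANTHROPIC_API_KEY") || return 1

  # Assumption: these are the likely causes, based on the organization_id rules.
  case "$code" in
    200) echo "ok" ;;
    400) echo "bad request: check the organization_id format"; return 1 ;;
    404) echo "not found: check the organization and the Plugin ID"; return 1 ;;
    *)   echo "unexpected status: $code"; return 1 ;;
  esac
}
```

A call might look like `get_child_plugin "$PLUGIN_ID" "$CHILD_ORG_ID" plugin.json`, where `CHILD_ORG_ID` and `plugin.json` are placeholder names.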

### Response (200)

```json
{
  "id": "plugin_01JyHfbRkZvD1gW7oTqXc3Ne",
  "components": [
    {
      "description": "description",
      "name": "review-pr",
      "type": "skill"
    }
  ],
  "content_scan": {
    "assessment": "warn",
    "reason": "credential_exposure",
    "status": "completed"
  },
  "created_at": "2026-03-14T09:26:53.589793Z",
  "created_by": {
    "email_address": "user@example.com",
    "type": "user_actor",
    "user_id": "user_01WxYzAbCdEfGhJkMnPqRsTu"
  },
  "description": "Reviews pull requests against your team's conventions.",
  "display_name": "Code Review Helper",
  "latest_version_id": "pluginver_01KaZmQpRsTuVwXyZ2b4c6d8",
  "manifest_version": "1.2.0",
  "marketplace_id": "marketplace_01HxQ3v9KpZ2mTn8RwLc4Ys7",
  "name": "code-review-helper",
  "organization_installation_preference": "auto_install",
  "organization_installation_preference_inherited": true,
  "owner": {
    "type": "organization"
  },
  "reach": "contained",
  "served_version_id": "pluginver_01K9wPcHd4Rm2Tx8Vq6Ln3Sb",
  "served_version_pinned": true,
  "type": "plugin",
  "updated_at": "2026-03-14T09:26:53.589793Z"
}
```
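
In this response, `served_version_id` differs from `latest_version_id` and `served_version_pinned` is true. A minimal sketch of reading those three fields together, assuming they have already been extracted as strings; the `version_state` helper and its messages are hypothetical.

```bash
# Hypothetical helper: version_state SERVED_ID LATEST_ID PINNED
# PINNED is the string "true" or "false".
version_state() {
  if [ "$1" = "$2" ]; then
    # Members already get the newest version.
    if [ "$3" = "true" ]; then
      echo "pinned to the newest version"
    else
      echo "serving the newest version"
    fi
  elif [ "$3" = "true" ]; then
    echo "pinned to an older version"
  else
    # Unpinned but behind, for example while a content scan is pending.
    echo "newest version not served yet"
  fi
}

# Values from the sample response.
version_state pluginver_01K9wPcHd4Rm2Tx8Vq6Ln3Sb pluginver_01KaZmQpRsTuVwXyZ2b4c6d8 true
# prints pinned to an older version
```

If `jq` is available, each argument can be read from a saved response, for example with `jq -r '.served_version_id'`.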