---
title: Get Plugin Marketplace
url: https://platform.claude.com/docs/en/api/organization/plugin_marketplaces/retrieve
---

# Get Plugin Marketplace

**GET** `/v1/organizations/plugin_marketplaces/{marketplace_id}`

Retrieve a plugin marketplace by ID.

**Accepted credentials:** an Admin API key with the `read:plugins` or `read:org_audit` scope, or a Compliance Access Key with the `read:compliance_org_data` scope. The `read:compliance_org_data` scope is accepted only while the Compliance API is enabled.
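
A minimal sketch of these credential rules as a local pre-flight check. The function name `credential_accepted` and the labels `admin`, `compliance` and `on` are hypothetical, not API values; the API itself makes the final decision.

```bash
# Hypothetical helper. Exit status 0 means the combination should be accepted.
#   $1: key kind, "admin" or "compliance" (hypothetical labels)
#   $2: scope held by the key
#   $3: "on" if the Compliance API is enabled (hypothetical label, default "off")
credential_accepted() {
  case "$1 $2" in
    'admin read:plugins' | 'admin read:org_audit') return 0 ;;
    # This scope counts only while the Compliance API is enabled.
    'compliance read:compliance_org_data') [ "${3:-off}" = on ] ;;
    *) return 1 ;;
  esac
}
```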

**Rate limit:** 300 requests per minute for the organization the key was created in (the parent organization, if the key has no organization of its own), shared by all Plugins API `GET` and validation requests.
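
Spread evenly, 300 requests per minute is one request every 200 ms for the whole organization, so concurrent clients have to split that budget. A minimal pacing sketch, assuming a known number of equal workers, no other traffic against the limit, and a `sleep` that accepts fractional seconds (GNU and BSD versions do). The names `pause_seconds` and `for_each_paced` are hypothetical.

```bash
# Hypothetical helper: seconds each of $1 equal workers should wait between
# requests. One worker: 60000 ms / 300 requests = 200 ms.
pause_seconds() {
  local ms=$(( 60000 * ${1:-1} / 300 ))
  printf '%d.%03d\n' $(( ms / 1000 )) $(( ms % 1000 ))
}

# Hypothetical helper: read IDs from stdin, run the given command once per ID,
# and sleep after each call. $1 is the worker count; the rest is the command.
for_each_paced() {
  local pause id
  pause=$(pause_seconds "$1")
  shift
  while IFS= read -r id; do
    "$@" "$id" </dev/null  # keep the command from consuming the ID list
    sleep "$pause"         # assumes fractional sleep is supported
  done
}
```

With three workers, `pause_seconds 3` gives `0.600`. Because the pause starts after each call returns, request latency only lowers the rate further.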

The `anthropic-beta: ce-plugins-2026-09-01` header is accepted but not required. A request without it must send `anthropic-version`. The Plugins API is available to Claude Enterprise organizations only. It is not available to Claude Platform (Claude Console) organizations, or to organizations with HIPAA readiness enabled.
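
A minimal sketch of the header rule: the beta header is accepted but not required, and a request without it must send `anthropic-version`. It always sends `anthropic-version`, adds the beta header in `beta` mode, and takes the host, version value and `Authorization` header from this page's example. The function `get_marketplace` and its `beta` and `version` modes are hypothetical.

```bash
# Hypothetical wrapper. $1: marketplace ID; $2: "version" (default) or "beta".
get_marketplace() {
  local id="$1" mode="${2:-version}"
  local -a headers=(-H 'anthropic-version: 2026-10-21')
  case "$mode" in
    # The beta header is accepted but not required.
    beta)    headers+=(-H 'anthropic-beta: ce-plugins-2026-09-01') ;;
    # Without the beta header, anthropic-version is mandatory.
    version) ;;
    *)       echo "unknown mode: $mode" >&2; return 2 ;;
  esac
  curl -sS "https://api.anthropic.com/v1/organizations/plugin_marketplaces/$id" \
      "${headers[@]}" \
      -H "Authorization: Bearer $ANTHROPIC_API_KEY"
}
```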

## Path parameters

- `marketplace_id: string`

  ID of the plugin marketplace (prefixed `marketplace_`).

## Query parameters

- `organization_id: optional string`

  The child organization to read instead of the organization the key was created in, given as its UUID or its `org_`-prefixed ID. Only a `read:org_audit` or `read:compliance_org_data` key created for all of a parent organization's linked organizations can name a child of that parent.

  A value in neither format returns a 400. An organization that is not a child of the key's parent, or where the Plugins API is not available, returns a 404.

  Any other key may pass only its own organization's ID here; another organization returns a 404. A key with no organization of its own must always pass `organization_id`.
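
The 400 case depends only on the value's format, so a client can catch it before spending a request; the 404 cases depend on server-side state and cannot be checked locally. A minimal sketch that checks for a UUID or the `org_` prefix. The function `marketplace_url` is hypothetical.

```bash
# Hypothetical helper: print the request URL.
#   $1: marketplace ID; $2: optional organization UUID or org_-prefixed ID
marketplace_url() {
  local url="https://api.anthropic.com/v1/organizations/plugin_marketplaces/$1"
  local org="${2:-}"
  local uuid_re='^[0-9a-fA-F]{8}(-[0-9a-fA-F]{4}){3}-[0-9a-fA-F]{12}$'
  local org_re='^org_.+$'  # checks the prefix only

  if [ -z "$org" ]; then
    # No override: the organization the key was created in is read.
    # A key with no organization of its own must always pass organization_id.
    printf '%s\n' "$url"
  elif printf '%s\n' "$org" | grep -Eq -e "$uuid_re" -e "$org_re"; then
    # The value is printed as given, without URL escaping.
    printf '%s?organization_id=%s\n' "$url" "$org"
  else
    echo "organization_id must be a UUID or an org_-prefixed ID" >&2
    return 1
  fi
}
```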

## Headers

- `"anthropic-version": optional string`

  The version of the Claude API you want to use. Required when the request omits the `anthropic-beta: ce-plugins-2026-09-01` header.

  Read more about [versioning and our version history](https://platform.claude.com/docs/en/api/versioning?sdk=http).

## Returns

- `PluginMarketplace object`

  - `type: "plugin_marketplace"`

    Always `plugin_marketplace`.

    default: plugin_marketplace

  - `id: string`

    The plugin marketplace's ID, prefixed `marketplace_`.

  - `created_at: string`

    RFC 3339. When the plugin marketplace was created.

    format: date-time

  - `default_installation_preference: PluginInstallationPreference or null`

    For an organization plugin marketplace, the organization-wide setting applied to every Plugin in it that has no setting of its own. Null for a member's personal plugin marketplace. One of `required`, `auto_install`, `available`, `not_available`; a value this API does not yet name is returned as stored.

    - `"auto_install"`

    - `"available"`

    - `"not_available"`

    - `"required"`

  - `last_sync_ended_at: string or null`

    RFC 3339. When the most recently finished synchronization attempt ended, whatever its outcome. For a repository plugin marketplace on which no synchronization has run yet, when the plugin marketplace was created. Null for a plugin marketplace that is not synchronized from a repository.

    format: date-time

  - `last_sync_read_sha: string or null`

    The commit read by the last synchronization attempt that reached the repository, whether or not its content was then accepted (see `sync_status`). An attempt that ends in `failed_auth` or `failed_transient` leaves it unchanged. Null until an attempt has first read the repository, and for a plugin marketplace that is not synchronized from a repository.

  - `name: string`

    The plugin marketplace's name, fixed for its lifetime.

  - `owner: PluginOwner`

    Who owns the plugin marketplace: the organization, or the member whose personal plugin marketplace it is.

    - `PluginOwnerOrganization object`

      - `type: "organization"`

        The Plugin lives in a plugin marketplace the organization owns.

        default: organization

    - `PluginOwnerUser object`

      - `type: "user"`

        The Plugin lives in one member's personal plugin marketplace.

        default: user

      - `user_id: string`

        The member's User ID.

  - `source: PluginMarketplaceSource`

    Where the plugin marketplace's Plugins come from: `manual` when they are uploaded; `github`, `gitlab` or `public_git` when they are synchronized from the Git repository the owner connected, in which case nothing can be uploaded; `directory` for Anthropic's own catalog, which this API does not list. A value this API does not yet name is returned as stored.

    - `"directory"`

    - `"github"`

    - `"gitlab"`

    - `"manual"`

    - `"public_git"`

  - `sync_status: "failed_auth" or "failed_content" or "failed_limits" or 3 more or null`

    Outcome of the plugin marketplace's most recent synchronization: one of `success`, `in_progress`, `failed_content`, `failed_transient`, `failed_auth`, `failed_limits`; a value this API does not yet name is returned as stored. Null until a synchronization is first attempted, so always null for a `manual` plugin marketplace.

    - `"failed_auth"`

    - `"failed_content"`

    - `"failed_limits"`

    - `"failed_transient"`

    - `"in_progress"`

    - `"success"`

## Example

```bash
# Requires MARKETPLACE_ID (prefixed marketplace_) and ANTHROPIC_API_KEY to be set.
curl "https://api.anthropic.com/v1/organizations/plugin_marketplaces/$MARKETPLACE_ID" \
    -H 'anthropic-version: 2026-10-21' \
    -H "Authorization: Bearer $ANTHROPIC_API_KEY"
```
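
By default `curl` exits 0 on HTTP error responses, so a script has to check the status code itself. A minimal sketch that adds the optional `organization_id` and branches on the 400 and 404 cases described under Query parameters. The function `fetch_marketplace` is hypothetical, and treating 429 as the rate-limit status is an assumption this page does not state.

```bash
# Hypothetical wrapper. $1: marketplace ID; $2: file for the response body;
# $3: optional organization_id. Returns 0 only on HTTP 200.
fetch_marketplace() {
  local id="$1" out="$2" org="${3:-}" code
  # Reuse the positional parameters to hold optional curl arguments.
  set --
  if [ -n "$org" ]; then
    # -G moves the URL-encoded data into the query string of a GET request.
    set -- -G --data-urlencode "organization_id=$org"
  fi
  code=$(curl -sS -o "$out" -w '%{http_code}' "$@" \
      "https://api.anthropic.com/v1/organizations/plugin_marketplaces/$id" \
      -H 'anthropic-version: 2026-10-21' \
      -H "Authorization: Bearer $ANTHROPIC_API_KEY") || return 1
  case "$code" in
    200) return 0 ;;
    400) echo "400: check the organization_id format" >&2 ;;
    404) echo "404: check the IDs and what this key may read" >&2 ;;
    429) echo "429: back off and retry" >&2 ;;  # assumption: rate limited
    *)   echo "unexpected status $code" >&2 ;;
  esac
  return 1
}
```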

### Response (200)

```json
{
  "id": "marketplace_01HxQ3v9KpZ2mTn8RwLc4Ys7",
  "created_at": "2026-03-14T09:26:53.589793Z",
  "default_installation_preference": "auto_install",
  "last_sync_ended_at": "2026-03-14T09:26:53.589793Z",
  "last_sync_read_sha": "9fceb02d0ae598e95dc970b74767f19372d61af8",
  "name": "engineering-tools",
  "owner": {
    "type": "organization"
  },
  "source": "directory",
  "sync_status": "success",
  "type": "plugin_marketplace"
}
```
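
Several fields are nullable and `owner` has two shapes, so a consumer needs to handle both. A minimal sketch that reduces a response to one line, assuming `jq` is installed. The function `summarize_marketplace` and the `none` placeholder are hypothetical.

```bash
# Hypothetical helper (requires jq): read a response on stdin and print
# name, source, owner, sync status and short commit SHA on one line.
summarize_marketplace() {
  jq -r '
    [ .name,
      .source,
      # Only the "user" owner variant carries user_id.
      (if .owner.type == "user" then "user:" + .owner.user_id else .owner.type end),
      # Both sync fields can be null; substitute the placeholder "none".
      (.sync_status // "none"),
      ((.last_sync_read_sha // "none") | .[0:7])
    ] | join(" ")'
}
```

For the response above, it prints `engineering-tools directory organization success 9fceb02`.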