---
title: Get Plugin Usage
url: https://platform.claude.com/docs/en/api/organization/analytics/plugins/list
---

# Get Plugin Usage

**GET** `/v1/organizations/analytics/plugins`

Get per-plugin install and invocation usage for a given day or date range,
with pagination.

Returns plugin usage metrics for the organization across Claude Code,
Cowork, and Chat and Cowork unified (Cowork's features inside claude.ai
chat), sorted by plugin name. The `plugin_name` value `third-party` is an
aggregate bucket, not a plugin: it collects plugin activity, from any
surface, for which the reporting client did not provide a plugin name. An
organization's own plugins can therefore contribute both to their own named
rows and to this bucket.

The `plugin_name` value `anthropic-skills` is usually not a plugin that
members installed. It collects use of skills that the Claude desktop app
adds to some of the Cowork and Claude Code sessions it runs, such as
Anthropic's built-in skills and skills enabled on a member's account.
Skills used in chat or in cloud sessions almost never add to this row, so
its counts can fall even when overall skill use does not, for example when
work moves to chat or cloud sessions after Chat and Cowork unified is
turned on.

Skill use recorded without any plugin does not appear in any `/plugins`
row. `third-party` does not collect it, because that row is for plugins
whose name was not provided. Outside those desktop sessions, this
unattributed use can include skills enabled on a member's account. Use
`/skills` to track skill use.
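
A per-plugin report usually needs to set these two special rows aside. The following is a minimal sketch of one way to label rows by `plugin_name`; the function name `classify_plugin_row` and its output labels are hypothetical, not part of the API.

```bash
# Hypothetical helper: label a /plugins row by its plugin_name value.
# The labels printed below are illustrative, not API values.
classify_plugin_row() {
  case "$1" in
    third-party)      echo "unnamed-bucket" ;;  # plugin activity reported without a name
    anthropic-skills) echo "desktop-skills" ;;  # usually skills added by the desktop app
    *)                echo "plugin" ;;          # treat anything else as a named plugin
  esac
}

# Print each sample name next to its label.
for name in serena third-party anthropic-skills; do
  printf '%s\t%s\n' "$name" "$(classify_plugin_row "$name")"
done
```

Because `anthropic-skills` is only usually not an installed plugin, labeling it separately is safer than dropping it outright.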

Use `group_by[]` to break usage out per member, per RBAC group, or per
product surface, and `filter[]` to scope results; the parameter
descriptions list the supported dimensions. Requires an API key with the
`read:analytics` scope. `starting_date` and `ending_date` select
range-rollup mode, as they do on `/skills`.
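
As a minimal sketch, a range request that combines `group_by[]` and `filter[]` might look like this. The function name `plugin_usage_range` and the sample dates are hypothetical; the URL and headers follow this page's example request, and `ANTHROPIC_API_KEY` is assumed to hold a key with the `read:analytics` scope.

```bash
# Hypothetical helper: per-member plugin usage rolled up over a date range.
# $1 = starting_date (inclusive), $2 = ending_date (exclusive).
# Assumes ANTHROPIC_API_KEY has the read:analytics scope.
plugin_usage_range() {
  # -G sends the --data-urlencode pairs as the query string of a GET request.
  # The two product filters share a dimension, so they combine with OR.
  curl -sS -G https://api.anthropic.com/v1/organizations/analytics/plugins \
    -H 'anthropic-version: 2026-10-21' \
    -H "Authorization: Bearer $ANTHROPIC_API_KEY" \
    --data-urlencode "starting_date=$1" \
    --data-urlencode "ending_date=$2" \
    --data-urlencode 'group_by[]=user_id' \
    --data-urlencode 'filter[]=product:claude_code' \
    --data-urlencode 'filter[]=product:cowork'
}

# Usage (sample dates, covers March 1 through March 7):
#   plugin_usage_range 2026-03-01 2026-03-08
```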

## Query parameters

- `date: optional string`

  UTC date in YYYY-MM-DD format. The day to get plugin usage for. Data is typically available with a 1-day lag (varies by query; the error for a too-recent date names the latest available day) and may be revised by a few percent over the following days. No earlier than 2026-01-01.

  format: date

- `ending_date: optional string`

  UTC date in YYYY-MM-DD format. End of the date range (exclusive); only valid with `starting_date`. Data is typically available with a 1-day lag (varies by query; the error for a too-recent date names the latest available day), so this can be at most today. When omitted, it defaults to today, resolved once when the first page is served and reused for the rest of the pagination sequence. At most 366 days after `starting_date`.

  format: date

- `"filter[]": optional array of string`

  Filters as `dimension:value`, e.g. `filter[]=rbac_group_id:{id}`. Repeat the parameter to add filters: values for the same dimension combine with OR, and different dimensions combine with AND. Supported dimensions on this endpoint: `plugin_name`, `product`, `rbac_group_id`, `user_id`. An unsupported dimension returns 400. At most 100 entries.

  Value forms: `plugin_name` matches case-insensitively. `product` is `chat_cowork_unified`, `claude_code`, or `cowork` (the only surfaces with plugin attribution); `chat_cowork_unified` is accepted only where Chat and Cowork unified is available. `rbac_group_id` takes the tagged id (`rbac_group_...`, as emitted in responses and by the spend-limits API) or a bare group UUID, and matches users who held the group at any point during each covered UTC day (time-of-usage attribution). `user_id` takes a tagged user id (`user_...`), as emitted in responses.

  maxItems: 100

- `"group_by[]": optional array of AnalyticsPluginGroupBy`

  Dimensions to break results out by (e.g. `group_by[]=user_id`). Supported on this endpoint: `product`, `rbac_group_id`, `user_id`. On this endpoint `product` takes the values `chat_cowork_unified`, `claude_code`, or `cowork` only (the surfaces with plugin attribution). Grouped rows carry the requested dimension values as additional fields and paginate like ungrouped responses via `next_page`; an unsupported dimension returns 400. `rbac_group_id` attributes a user to every group they held at any point during each covered UTC day, so grouped rows are not an exclusive partition and can sum above org-level totals. At most 100 entries.

  maxItems: 100

  - `"product"`

  - `"rbac_group_id"`

  - `"user_id"`

- `limit: optional number`

  Number of results per page (1-1000, default 100).

  minimum: 1, maximum: 1000

- `order: optional AnalyticsOrder`

  Sort direction: `asc` or `desc`. Defaults to `asc` for the endpoint's default sort field (`plugin_name`) and to `desc` when `order_by` names a metric (a top-N ranking). Applies to `order_by`, or to the default sort field when `order_by` is omitted.

  - `"asc"`

  - `"desc"`

- `order_by: optional string`

  Sort field. Supported on this endpoint: `plugin_name`, `distinct_user_count`, `install_count`, `invocation_count`. An unsupported value returns 400. The default is `plugin_name`. Sending it, or `order` without `order_by`, returns 400 if the request also has `group_by[]` or a filter on `product`, `rbac_group_id`, or `user_id`.

- `page: optional string`

  Opaque cursor from a previous response's `next_page` field.

- `starting_date: optional string`

  UTC date in YYYY-MM-DD format. Start of a date range (inclusive). Enables rollup mode: one row per entity, aggregated over the whole range. Addable counters are summed across days. A distinct count is never summed where summing could double-count; its range value is instead recomputed exactly over the window, approximate (typical error under 2%), or null. Creation-event counts, whose per-day values cannot overlap, are a per-day sum that is itself exact. Each field's own description says which rule applies. Use either `date` or `starting_date`, not both. Data is typically available with a 1-day lag (varies by query; the error for a too-recent date names the latest available day) and may be revised by a few percent over the following days. No earlier than 2026-01-01.

  format: date
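
Several of these parameters cannot be combined. One way to catch the documented conflicts before sending a request is sketched here; `check_plugin_params`, its error messages, and the sample values are hypothetical, and the check covers only the combination rules listed above, not value formats or date limits.

```bash
# Hypothetical pre-flight check. Each argument is one name=value query pair.
# Returns 1 and prints a reason to stderr on a documented conflict.
check_plugin_params() {
  has_date=0; has_start=0; has_end=0; has_order=0; sort_field=""; has_breakdown=0
  for param in "$@"; do
    case "$param" in
      date=*)             has_date=1 ;;
      starting_date=*)    has_start=1 ;;
      ending_date=*)      has_end=1 ;;
      order=*)            has_order=1 ;;
      order_by=*)         sort_field=${param#order_by=} ;;
      'group_by[]='*)     has_breakdown=1 ;;
      # A plugin_name filter is not listed as conflicting with sorting.
      'filter[]=product:'*|'filter[]=rbac_group_id:'*|'filter[]=user_id:'*)
        has_breakdown=1 ;;
    esac
  done

  if [ "$has_date" = 1 ] && [ "$has_start" = 1 ]; then
    echo "use either date or starting_date, not both" >&2; return 1
  fi
  if [ "$has_end" = 1 ] && [ "$has_start" = 0 ]; then
    echo "ending_date is only valid with starting_date" >&2; return 1
  fi
  if [ "$has_breakdown" = 1 ]; then
    if [ "$sort_field" = plugin_name ] || { [ "$has_order" = 1 ] && [ -z "$sort_field" ]; }; then
      echo "order_by=plugin_name, or order without order_by, conflicts with group_by[] and these filters" >&2; return 1
    fi
  fi
  return 0
}

# Sample values: a sorted single-day query filtered by plugin name passes.
check_plugin_params date=2026-03-01 order_by=invocation_count \
  'filter[]=plugin_name:serena' && echo ok  # prints "ok"
```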

## Headers

- `"anthropic-version": optional string`

  The version of the Claude API you want to use.

  Read more about versioning and our version history [here](https://platform.claude.com/docs/en/api/versioning?sdk=http).

## Returns

- `data: array of AnalyticsPluginActivity`

  - `claude_code_metrics: AnalyticsPluginClaudeCodeMetrics`

    Claude Code activity metrics for a single plugin on a given day.

    - `distinct_session_plugin_used_count: number or null`

      Number of distinct Claude Code sessions in which the plugin was invoked. Null on aggregated rows where a distinct count cannot be computed.

  - `cowork_metrics: AnalyticsPluginCoworkMetrics`

    Cowork activity metrics for a single plugin on a given day.

    - `distinct_session_plugin_used_count: number or null`

      Number of distinct Cowork sessions in which the plugin was invoked. Null on aggregated rows where a distinct count cannot be computed.

  - `distinct_user_count: number`

    Number of distinct users with recorded install or invocation activity for the plugin on the requested day (install-only users are counted). In date-range mode, this is recomputed as an exact distinct count over the requested window, never a sum of per-day values.

  - `install_count: number or null`

    Number of distinct users who installed the plugin on the requested day. In date-range mode, this is recomputed as an exact distinct count over the requested window, never a sum of per-day values.

  - `invocation_count: number`

    Number of plugin invocations on the requested day.

  - `organization_plugin_id: string or null`

    ID of the organization's own plugin that matches this row, or null if there's no match or the ID is unknown. The Plugins API uses the same ID. Usage reported for this ID may include other plugins with the same name. A future API version will move this ID to `plugin_id`.

  - `plugin_id: string or null`

    Same as `qualified_plugin_name`. A future API version will return the plugin's ID here instead.

  - `plugin_name: string`

    Name of the plugin.

  - `qualified_plugin_name: string or null`

    Plugin and marketplace name (e.g. `serena@claude-plugins-official`). Null if it isn't known.

  - `chat_cowork_unified_metrics: optional AnalyticsPluginChatCoworkUnifiedMetrics or null`

    Plugin use recorded while members had Chat and Cowork unified (Cowork's features inside claude.ai chat) turned on. A count is null in date-range mode where it cannot be computed. Omitted from the response where Chat and Cowork unified is not available.

    - `distinct_session_plugin_used_count: number or null`

      Same measure as `cowork_metrics.distinct_session_plugin_used_count`, for activity recorded while members had Chat and Cowork unified turned on. Null on aggregated rows where a distinct count cannot be computed.

  - `product: optional string or null`

    Product that produced this row's activity: one of `chat`, `claude_code`, `cowork`, `office_agent`, or `chat_cowork_unified` (Chat and Cowork unified). These are the canonical Cost & Usage product names; an `office_agent` row's per-surface breakdown is in its `office_metrics`. On `/plugins`, only `cowork`, `claude_code`, and `chat_cowork_unified` occur (the only surfaces with plugin attribution). On `/artifacts`, only `chat`, `claude_code`, `cowork`, and `chat_cowork_unified` occur (the surfaces that create artifacts). `/apps/chat/projects` does not support the product dimension (a `product` entry in `group_by[]` or `filter[]` there is rejected). Present only when the request grouped by `product`.

  - `rbac_group_id: optional string or null`

    Tagged RBAC group identifier (`rbac_group_...`), matching the spend-limits API spelling. Present only when the request grouped by `rbac_group_id`.

  - `rbac_group_name: optional string or null`

    Resolved RBAC group display name, alongside `rbac_group_id` when name resolution is available. Null if the group has been deleted or its name could not be resolved; `rbac_group_id` remains the stable key.

  - `user_id: optional string or null`

    Tagged user identifier (e.g. `user_...`). Present only when the request grouped by `user_id`.

- `next_page: string or null`

  Opaque cursor for the next page, or null if there are no more results.
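
To see why `distinct_user_count` over a range is not the sum of its per-day values, consider a small sketch with made-up user ids (`user_a`, `user_b`, `user_c`) and a hypothetical `count_distinct` helper. It illustrates the double-counting only, not how the service computes the value.

```bash
# Hypothetical helper: count unique arguments.
count_distinct() {
  printf '%s\n' "$@" | sort -u | wc -l | tr -d ' '
}

# Made-up activity: user_b uses the plugin on both days.
day1=$(count_distinct user_a user_b)
day2=$(count_distinct user_b user_c)

# Adding per-day counts counts user_b twice.
per_day_sum=$((day1 + day2))
# Deduplicating over the whole window counts user_b once.
window_distinct=$(count_distinct user_a user_b user_b user_c)

echo "sum of per-day counts: $per_day_sum"      # 4
echo "distinct over window: $window_distinct"   # 3
```

The same overlap explains why rows grouped by `rbac_group_id` can sum above org-level totals: a user who held two groups on a covered day is attributed to both.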

## Example

```bash
curl https://api.anthropic.com/v1/organizations/analytics/plugins \
    -H 'anthropic-version: 2026-10-21' \
    -H "Authorization: Bearer $ANTHROPIC_API_KEY"
```
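
A top-N variant of this request might look like the following sketch. The function name `top_plugins` and the sample date and limit are hypothetical; it relies on `order` defaulting to `desc` when `order_by` names a metric.

```bash
# Hypothetical helper: most-invoked plugins for one UTC day.
# $1 = date (YYYY-MM-DD), $2 = number of rows (1-1000).
top_plugins() {
  curl -sS -G https://api.anthropic.com/v1/organizations/analytics/plugins \
    -H 'anthropic-version: 2026-10-21' \
    -H "Authorization: Bearer $ANTHROPIC_API_KEY" \
    --data-urlencode "date=$1" \
    --data-urlencode 'order_by=invocation_count' \
    --data-urlencode "limit=$2"
}

# Usage (sample values):
#   top_plugins 2026-03-01 10
```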

### Response (200)

```json
{
  "data": [
    {
      "claude_code_metrics": {
        "distinct_session_plugin_used_count": 0
      },
      "cowork_metrics": {
        "distinct_session_plugin_used_count": 0
      },
      "distinct_user_count": 0,
      "install_count": 0,
      "invocation_count": 0,
      "organization_plugin_id": "organization_plugin_id",
      "plugin_id": "plugin_id",
      "plugin_name": "plugin_name",
      "qualified_plugin_name": "qualified_plugin_name",
      "chat_cowork_unified_metrics": {
        "distinct_session_plugin_used_count": 0
      },
      "product": "product",
      "rbac_group_id": "rbac_group_id",
      "rbac_group_name": "rbac_group_name",
      "user_id": "user_id"
    }
  ],
  "next_page": "next_page"
}
```
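
To read every page, pass each response's `next_page` back as `page` until it is null. This is a minimal sketch: `fetch_all_plugin_pages` is a hypothetical name.

```bash
# Hypothetical helper: print each page's JSON body for one UTC day ($1).
fetch_all_plugin_pages() {
  day=$1
  cursor=""
  while :; do
    # The page pair is added only once a cursor exists; -f fails on HTTP errors.
    body=$(curl -fsS -G https://api.anthropic.com/v1/organizations/analytics/plugins \
      -H 'anthropic-version: 2026-10-21' \
      -H "Authorization: Bearer $ANTHROPIC_API_KEY" \
      --data-urlencode "date=$day" \
      --data-urlencode 'limit=1000' \
      ${cursor:+--data-urlencode "page=$cursor"}) || return 1
    printf '%s\n' "$body"

    # Extract a string-valued next_page; a null value yields an empty cursor.
    cursor=$(printf '%s' "$body" | jq -r '.next_page // empty')
    [ -n "$cursor" ] || break
  done
}

# Usage (sample date):
#   fetch_all_plugin_pages 2026-03-01
```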