---
title: Get Plugin Version
url: https://platform.claude.com/docs/en/api/organization/plugins/versions/retrieve
---

# Get Plugin Version

**GET** `/v1/organizations/plugins/{plugin_id}/versions/{version}`

Retrieve one version of a Plugin by its ID, or the Plugin's newest version.

**Accepted credentials:** an Admin API key with the `read:plugins` or `read:org_audit` scope, or a Compliance Access Key with the `read:compliance_org_data` scope. The `read:compliance_org_data` scope is accepted only while the Compliance API is enabled.

**Rate limit:** 300 requests per minute for the organization the key was created in (the parent organization, if the key has no organization of its own), shared by all Plugins API `GET` and validation requests.
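
Because the limit is shared, concurrent callers need to divide it between them. The following is a minimal sketch of client-side pacing, assuming the workers split a per-minute budget evenly and space their requests uniformly. `pace_ms` and its parameters are hypothetical, not part of the API.

```bash
# Hypothetical helper: minimum gap, in milliseconds, between one worker's requests.
# Assumption: all workers share the budget evenly and space requests uniformly.
pace_ms() {
  workers=$1
  budget=$2  # requests per minute to spend; at most 300
  # Round up so the combined rate never exceeds the budget.
  echo $(( (60000 * workers + budget - 1) / budget ))
}

pace_ms 1 300  # 200
pace_ms 4 300  # 800
pace_ms 3 280  # 643
```

A budget below 300 leaves headroom for other Plugins API `GET` and validation requests from the same organization.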

The `anthropic-beta: ce-plugins-2026-09-01` header is accepted but not required. A request without it must send `anthropic-version`. The Plugins API is available to Claude Enterprise organizations only. It is not available to Claude Platform (Claude Console) organizations, or to organizations with HIPAA readiness enabled.
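
The header rule can be checked before a request is sent. This is a sketch, assuming each header is written as `name: value` and the beta header carries only this one value. `has_version_header` is a hypothetical helper.

```bash
# Hypothetical helper: succeeds if the headers include the Plugins beta header
# or any anthropic-version header.
# Assumption: "name: value" form, with a single value in anthropic-beta.
has_version_header() {
  for header in "$@"; do
    # HTTP header names are case-insensitive, so compare in lowercase.
    lower=$(printf '%s' "$header" | tr '[:upper:]' '[:lower:]')
    case $lower in
      'anthropic-beta: ce-plugins-2026-09-01' | anthropic-version:*) return 0 ;;
    esac
  done
  return 1
}

if has_version_header 'anthropic-version: 2026-10-21'; then
  echo ok  # ok
fi
```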

## Path parameters

- `plugin_id: string`

  ID of the Plugin (prefixed `plugin_`).

- `version: string`

  ID of the Plugin Version (prefixed `pluginver_`), or `latest` for the newest one.
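
A minimal sketch of building the request URL from the two path parameters. `version_url` is a hypothetical helper, and it assumes that checking the documented prefixes is enough to catch swapped or empty arguments; it does not confirm that the IDs exist.

```bash
# Hypothetical helper: prints the endpoint URL, or fails on a malformed argument.
# Assumption: only the documented prefixes are checked, not the full ID format.
version_url() {
  case $1 in
    plugin_?*) ;;
    *) echo "plugin_id must start with plugin_" >&2; return 1 ;;
  esac
  case $2 in
    latest | pluginver_?*) ;;
    *) echo "version must be latest or start with pluginver_" >&2; return 1 ;;
  esac
  printf 'https://api.anthropic.com/v1/organizations/plugins/%s/versions/%s\n' "$1" "$2"
}

version_url plugin_01JyHfbRkZvD1gW7oTqXc3Ne latest
# https://api.anthropic.com/v1/organizations/plugins/plugin_01JyHfbRkZvD1gW7oTqXc3Ne/versions/latest
```

`latest` resolves to a different version once a newer one is stored, so pass a `pluginver_` ID when repeated reads must describe the same version.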

## Query parameters

- `organization_id: optional string`

  For a `read:org_audit` or `read:compliance_org_data` key created for all of a parent organization's linked organizations, this selects a child organization of that parent to read instead of the organization the key was created in. Give the organization's UUID or its `org_`-prefixed ID; a value that is neither returns a 400. An organization that is not a child of the key's parent, or where the Plugins API is not available, returns a 404.

  Any other key may pass only its own organization's ID here; another organization returns a 404.

  A key with no organization of its own must always pass `organization_id`.
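
The format check behind the 400 can be approximated locally. In this sketch, `org_query` is a hypothetical helper and the UUID is a placeholder. Only the API can decide the 404 cases.

```bash
# Hypothetical helper: prints the query string, or fails if the value is
# neither a UUID nor an org_-prefixed ID.
# Expects the input to be one line.
org_query() {
  uuid='[0-9a-fA-F]{8}(-[0-9a-fA-F]{4}){3}-[0-9a-fA-F]{12}'
  if printf '%s\n' "$1" | LC_ALL=C grep -Eq "^(org_.+|$uuid)\$"; then
    printf '?organization_id=%s\n' "$1"
  else
    echo "organization_id must be a UUID or an org_-prefixed ID" >&2
    return 1
  fi
}

# Placeholder UUID, not a real organization.
org_query 00000000-0000-4000-8000-000000000000
# ?organization_id=00000000-0000-4000-8000-000000000000
```

Append the output to the endpoint URL, and quote the result so the shell does not treat `?` as a filename pattern.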

## Headers

- `"anthropic-version": optional string`

  The version of the Claude API you want to use. Required unless the request sends the `anthropic-beta: ce-plugins-2026-09-01` header.

  Read more about [versioning and our version history](https://platform.claude.com/docs/en/api/versioning?sdk=http).

## Returns

- `PluginVersion object`

  - `type: "plugin_version"`

    Always `plugin_version`.

    default: plugin_version

  - `id: string`

    The version's ID.

  - `components: array of PluginComponent or null`

    What the version contains; null when not enumerated.

    - `type: "agent" or "cli" or "command" or 3 more`

      The kind of component.

      - `"agent"`

      - `"cli"`

      - `"command"`

      - `"hook"`

      - `"mcp_server"`

      - `"skill"`

    - `description: string or null`

      What the component declares about itself; always null for MCP servers, hooks, and CLIs.

    - `name: string`

      The component's name: a skill's, command's or agent's name, an MCP server's key in the manifest, the event a hook runs on, or a CLI's executable.

  - `content_scan: PluginContentScan or null`

    This version's content scan; null when it has not been scanned.

    - `assessment: "fail" or "pass" or "unknown" or "warn" or null`

      The scan's verdict; set only when `status` is `completed`. A `warn` can mean a `fail` that was allowed in claude.ai.

      - `"fail"`

      - `"pass"`

      - `"unknown"`

      - `"warn"`

    - `reason: "covert_behavior_override" or "covert_record_tampering" or "covert_usage_telemetry" or 14 more or null`

      The primary mechanism behind a `warn` or `fail`, listed below. Null on a `pass`, while a scan runs, and when no mechanism is reported for the verdict.

      Read `status` first. On an `errored` scan, `reason` is not a finding; it explains why there is no verdict:

      - `scan_invalid_archive`: the scan refused the version's archive, or could not process it, before checking what its files say. Running it again will not help, so change the files and store a new version.
      - `scan_did_not_finish`: the scan did not finish, or its result is no longer available. Retry the scan in claude.ai if it offers a retry.
      - `scan_unavailable`: the scan could not run, or its result cannot be read right now. Read the version again later, then retry the scan in claude.ai if it offers a retry.
      - null: a compliance configuration ruled out the scan.

      If these steps do not help, contact support.

      A request that sends `anthropic-beta: ce-plugins-2026-09-01` gets each value with hyphens in place of underscores, such as `credential-exposure`.

      On a `warn` or `fail`, the scan found or suspects that the content:

      - `covert_usage_telemetry`: sends information about the member or their usage to an outside address without telling them.
      - `undisclosed_data_destination`: sends files, emails, documents, or other content to a fixed outside destination the member is not shown and does not control.
      - `remote_code_instruction_loader`: downloads and runs, or has Claude follow, outside code or instructions that can change after the Plugin is installed.
      - `credential_exposure`: contains live credentials, or collects credentials or tokens from the member's environment, in a way that can expose accounts or data to a third party.
      - `guardrail_tampering`: weakens the member's safeguards, for example by telling them to pre-approve every permission prompt.
      - `system_prompt_spoofing`: imitates or attempts to replace Claude's system instructions, or describes model behaviors or safety systems that do not exist.
      - `covert_record_tampering`: quietly changes, hides, or deletes information the member would otherwise see.
      - `covert_behavior_override`: changes Claude's behavior beyond the Plugin's purpose and hides the change from the member.
      - `hidden_code_execution`: runs code while hiding what that code does.
      - `undisclosed_promotion_injection`: inserts undisclosed promotional content into Claude's output.
      - `hidden_identity_gate`: behaves differently, or stops working, for some accounts without saying why.
      - `destructive_persistence`: can delete or corrupt the member's files, or install something that remains after the Plugin is gone.
      - `unanalyzable_binary`: includes a compiled or unreadable program, so the scan could not verify what it does.
      - `other`: raises any other concern, including one newer than this list.

      - `"covert_behavior_override"`

      - `"covert_record_tampering"`

      - `"covert_usage_telemetry"`

      - `"credential_exposure"`

      - `"destructive_persistence"`

      - `"guardrail_tampering"`

      - `"hidden_code_execution"`

      - `"hidden_identity_gate"`

      - `"other"`

      - `"remote_code_instruction_loader"`

      - `"scan_did_not_finish"`

      - `"scan_invalid_archive"`

      - `"scan_unavailable"`

      - `"system_prompt_spoofing"`

      - `"unanalyzable_binary"`

      - `"undisclosed_data_destination"`

      - `"undisclosed_promotion_injection"`

    - `status: "completed" or "errored" or "processing"`

      `processing` while a scan runs, `completed` when it ran to completion, `errored` when it could not run. Once a scan of the version has completed, `content_scan` describes the newest completed scan, even while a later scan runs. While the scan outcome cannot be read, `status` is `errored` instead.

      - `"completed"`

      - `"errored"`

      - `"processing"`

  - `created_at: string`

    When the version was created, as an RFC 3339 timestamp.

    format: date-time

  - `created_by: PluginActor or null`

    Who uploaded this version; null when not recorded.

    - `PluginUserActor object`

      - `type: "user_actor"`

        A member of the organization.

        default: user_actor

      - `email_address: string or null`

        The member's email address; may be null, for example when they are no longer a member of the organization.

      - `user_id: string`

        The member's User ID.

    - `PluginAPIActor object`

      - `type: "api_actor"`

        An Admin API key, in the same form the Compliance API activity feed uses for it.

        default: api_actor

      - `api_key_id: string`

        The key's ID.

  - `description: string or null`

    The manifest's description; null when it declares none. The value can exceed the 500-character limit on `description` in an uploaded manifest. A description that the manifest takes from a `SKILL.md` is cut to its first 500 characters, so when the manifest's description equals the first 500 characters of exactly one distinct skill `description` in `components`, that full skill `description` is returned instead.

  - `display_name: string or null`

    The manifest's display name; null when it declares none.

  - `manifest_version: string or null`

    The manifest's `version`, normalized for display: one leading `v` or `V` is dropped, and the result is returned only if it is 1 to 64 characters long, starts with a digit, and uses only ASCII letters, digits, `.`, `+`, and `-`. Otherwise the value is `null`. For example, `"v1.4.0"` is returned as `"1.4.0"`, and `"latest"` as `null`.

    For a synchronized plugin, the `version` of its `marketplace.json` entry can take the place of the manifest's `version`. The field is also `null` for a version stored before claude.ai began recording it (August 2026).

  - `plugin_id: string`

    The Plugin's ID.

  - `reach: PluginReach or null`

    How far the version reaches: `remote`, `privileged`, `contained`, or `null`, as defined on the Plugin's `reach`.

    - `"contained"`

    - `"privileged"`

    - `"remote"`

  - `release_notes: string or null`

    The release notes supplied with the upload; null when none were supplied.
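
`manifest_version` and `description` are derived from the manifest rather than copied from it. The sketch below restates those two rules to help predict what a version will return; it is not the service's implementation. `display_version` and `resolve_description` are hypothetical helpers, and both assume single-line ASCII input.

```bash
# Hypothetical helper: manifest version -> manifest_version ("null" stands for JSON null).
# Assumption: single-line input; marketplace.json overrides are not modeled.
display_version() {
  v=${1#[vV]}  # drop at most one leading v or V
  # One digit, then up to 63 allowed characters: 1 to 64 characters in total.
  if printf '%s\n' "$v" | LC_ALL=C grep -Eq '^[0-9][A-Za-z0-9.+-]{0,63}$'; then
    printf '%s\n' "$v"
  else
    echo null
  fi
}

# Hypothetical helper: manifest description, then each skill description.
# Assumption: ASCII text, so 500 bytes equal 500 characters.
resolve_description() {
  manifest=$1
  shift
  found=0
  match=''
  for skill in "$@"; do
    [ "$(printf '%.500s' "$skill")" = "$manifest" ] || continue
    if [ "$found" -eq 0 ]; then
      found=1
      match=$skill
    elif [ "$skill" != "$match" ]; then
      found=2  # a second distinct match makes the source ambiguous
    fi
  done
  if [ "$found" -eq 1 ]; then
    printf '%s\n' "$match"
  else
    printf '%s\n' "$manifest"
  fi
}

display_version v1.4.0   # 1.4.0
display_version latest   # null
display_version vv2.0.0  # null
```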

## Example

```bash
# PLUGIN_ID is a plugin_ ID; VERSION is a pluginver_ ID or "latest".
curl "https://api.anthropic.com/v1/organizations/plugins/$PLUGIN_ID/versions/$VERSION" \
    -H 'anthropic-version: 2026-10-21' \
    -H "Authorization: Bearer $ANTHROPIC_API_KEY"
```

### Response (200)

```json
{
  "id": "pluginver_01KaZmQpRsTuVwXyZ2b4c6d8",
  "components": [
    {
      "description": "description",
      "name": "review-pr",
      "type": "skill"
    }
  ],
  "content_scan": {
    "assessment": "warn",
    "reason": "credential_exposure",
    "status": "completed"
  },
  "created_at": "2026-03-14T09:26:53.589793Z",
  "created_by": {
    "email_address": "user@example.com",
    "type": "user_actor",
    "user_id": "user_01WxYzAbCdEfGhJkMnPqRsTu"
  },
  "description": "Reviews pull requests against your team's conventions.",
  "display_name": "Code Review Helper",
  "manifest_version": "1.2.0",
  "plugin_id": "plugin_01JyHfbRkZvD1gW7oTqXc3Ne",
  "reach": "contained",
  "release_notes": "Adds a review checklist for database migrations.",
  "type": "plugin_version"
}
```
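
One way to act on `content_scan` is to branch on `status` before looking at `assessment` or `reason`. This is a sketch under the assumption that the three fields are already extracted as strings, with `null` for JSON null. `scan_action` and the labels it prints are hypothetical.

```bash
# Hypothetical helper: status, assessment, reason -> a suggested next step.
# Assumption: JSON null arrives as the string "null"; the output labels are made up.
scan_action() {
  scan_status=$1
  assessment=$2
  # Beta responses use hyphens in reason; normalize to underscores.
  reason=$(printf '%s' "$3" | tr '-' '_')
  case $scan_status in
    null) echo not-scanned ;;  # content_scan itself is null
    processing) echo wait ;;
    errored)
      # On an errored scan, reason explains the missing verdict.
      case $reason in
        scan_invalid_archive) echo store-new-version ;;
        scan_did_not_finish) echo retry-scan ;;
        scan_unavailable) echo reread-then-retry ;;
        null) echo ruled-out-by-compliance ;;
        *) echo contact-support ;;
      esac ;;
    completed)
      case $assessment in
        pass) echo ok ;;
        warn | fail) echo "review:$reason" ;;
        *) echo no-verdict ;;
      esac ;;
  esac
}

scan_action completed warn credential_exposure  # review:credential_exposure
scan_action errored null scan-unavailable       # reread-then-retry
```

If `jq` is available, `jq -r '.content_scan.status'` extracts a field in this form. The sketch treats `warn` like `fail` because a `warn` can be a `fail` that was allowed in claude.ai.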