---
title: Get RBAC Group
url: https://platform.claude.com/docs/en/api/organization/rbac_groups/retrieve
---

# Get RBAC Group

**GET** `/v1/organizations/rbac_groups/{rbac_group_id}`

Retrieve an RBAC Group by ID.

The RBAC Groups API is available to Claude Enterprise organizations only.

## Path parameters

- `rbac_group_id: string`

  ID of the RBAC Group.

## Headers

- `"anthropic-version": optional string`

  The version of the Claude API you want to use.

  Read more in the [versioning and version history documentation](https://platform.claude.com/docs/en/api/versioning?sdk=http).

## Returns

- `RBACGroup object`

  - `type: "rbac_group"`

    Object type.

    For RBAC Groups, this is always `"rbac_group"`.

    default: rbac_group

  - `id: string`

    ID of the RBAC Group.

  - `created_at: string`

    RFC 3339 timestamp of when the RBAC Group was created.

    format: date-time

  - `name: string`

    Name of the RBAC Group. Uniqueness is not enforced, so use `id` rather than `name` to identify a group.

  - `role_ids: array of string or null`

    RBAC Role IDs attached to this RBAC Group. Role attachment is managed in the admin settings and is read-only through this API. An empty list means no roles are attached. `null` means role data was temporarily unavailable, so retry the request instead of treating it as an empty list.

  - `source_type: "direct" or "scim"`

    How the RBAC Group was created: `"direct"` for groups created directly (for example, in the organization's admin settings), `"scim"` for groups provisioned by the identity provider.

    - `"direct"`

    - `"scim"`

  - `updated_at: string`

    RFC 3339 timestamp of when the RBAC Group was last updated.

    format: date-time
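
Because a `null` value for `role_ids` is temporary, a client may want to retry before using the result. The following is a minimal sketch of one way to do that. The function names `fetch_rbac_group` and `get_group_with_roles`, the default of 3 attempts, the fixed 1-second delay, and the return codes are illustrative assumptions, not part of the API. The URL and headers mirror the Example section.

```bash
# Hypothetical helper: send one GET request for the group ID in $1.
# --fail makes curl exit non-zero on HTTP errors (status 400 and above).
fetch_rbac_group() {
  curl --silent --show-error --fail \
    "https://api.anthropic.com/v1/organizations/rbac_groups/$1" \
    -H 'anthropic-version: 2026-10-21' \
    -H "Authorization: Bearer $ANTHROPIC_API_KEY"
}

# Hypothetical helper: retry while role_ids is null.
# Arguments: group ID, max attempts (assumed default 3), delay in seconds (assumed default 1).
# Returns 0 and prints the body on success, 1 if the request fails,
# and 2 if role_ids is still null after the last attempt.
get_group_with_roles() {
  group_id=$1
  max_attempts=${2:-3}
  delay=${3:-1}
  attempt=1
  while [ "$attempt" -le "$max_attempts" ]; do
    body=$(fetch_rbac_group "$group_id") || return 1
    # Strip whitespace so the check works for compact and pretty-printed JSON.
    compact=$(printf '%s' "$body" | tr -d '[:space:]')
    case $compact in
      *'"role_ids":null'*) ;; # Role data unavailable: try again.
      *)
        printf '%s\n' "$body"
        return 0
        ;;
    esac
    # Wait only if another attempt remains.
    if [ "$attempt" -lt "$max_attempts" ]; then
      sleep "$delay"
    fi
    attempt=$((attempt + 1))
  done
  echo "role_ids is still null after $max_attempts attempts" >&2
  return 2
}
```

For example, `get_group_with_roles "$RBAC_GROUP_ID" 5 2` makes up to five requests, two seconds apart. An empty `role_ids` list is accepted on the first attempt, since it is a valid answer rather than missing data.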

## Example

```bash
curl "https://api.anthropic.com/v1/organizations/rbac_groups/$RBAC_GROUP_ID" \
    -H 'anthropic-version: 2026-10-21' \
    -H "Authorization: Bearer $ANTHROPIC_API_KEY"
```

### Response (200)

```json
{
  "id": "rbac_group_012rppKaSVsmTo6NqRDXQXNF",
  "created_at": "2024-10-30T23:58:27.427722Z",
  "name": "Engineering",
  "role_ids": [
    "rbac_role_016J8xVtKpDq3Wy9ZmN2hR4s"
  ],
  "source_type": "direct",
  "type": "rbac_group",
  "updated_at": "2024-10-30T23:58:27.427722Z"
}
```
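
As a rough illustration of how a script might interpret this response, the sketch below maps `source_type` and the three possible states of `role_ids` (`null`, empty, or populated) to a one-line summary. The function name `describe_group` and its output wording are assumptions made for this example. It uses plain pattern matching to avoid extra dependencies.

```bash
# Hypothetical helper: read an RBACGroup JSON object on stdin and print a summary.
describe_group() {
  # Strip whitespace so each key and its value can be matched as one string.
  json=$(tr -d '[:space:]')

  # source_type is documented as either "direct" or "scim".
  case $json in
    *'"source_type":"direct"'*) origin='created directly' ;;
    *'"source_type":"scim"'*) origin='provisioned by the identity provider' ;;
    *) origin='unknown' ;;
  esac

  # null (temporarily unavailable) is kept distinct from an empty list.
  case $json in
    *'"role_ids":null'*) roles='unavailable' ;;
    *'"role_ids":[]'*) roles='none' ;;
    *'"role_ids":['*) roles='attached' ;;
    *) roles='unknown' ;;
  esac

  printf 'origin: %s; roles: %s\n' "$origin" "$roles"
}

# Summarize the relevant fields from the sample response.
describe_group <<'JSON'
{
  "role_ids": [
    "rbac_role_016J8xVtKpDq3Wy9ZmN2hR4s"
  ],
  "source_type": "direct"
}
JSON
# prints: origin: created directly; roles: attached
```

The `curl` output can be piped straight into `describe_group`. For anything beyond a quick check, a dedicated JSON parser is likely the more robust choice.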