---
title: Get RBAC Role
url: https://platform.claude.com/docs/en/api/organization/rbac_roles/retrieve
---

# Get RBAC Role

**GET** `/v1/organizations/rbac_roles/{rbac_role_id}`

Retrieve an RBAC Role by ID.

The RBAC Roles API is available to Claude Enterprise organizations only.

## Path parameters

- `rbac_role_id: string`

  ID of the RBAC Role.

## Headers

- `"anthropic-version": optional string`

  The version of the Claude API you want to use.

  For details, see [versioning and version history](https://platform.claude.com/docs/en/api/versioning?sdk=http).

## Returns

- `RBACRole object`

  - `type: "rbac_role"`

    Object type.

    For RBAC Roles, this is always `"rbac_role"`.

    default: rbac_role

  - `id: string`

    ID of the RBAC Role.

  - `created_at: string`

    RFC 3339 datetime string indicating when the RBAC Role was created.

    format: date-time

  - `display_name: string`

    Name of the RBAC Role. For a built-in role, this is Anthropic's name for the access that the role grants. Anthropic may change this name, so store the role's `id` when you need a lasting reference to it.

  - `source: RBACRoleSource`

    Whether the RBAC Role is built-in or custom. More values of `type` may be added, so do not assume that a role is `custom` just because it is not `built_in`.

    - `RBACRoleSourceBuiltIn object`

      - `type: "built_in"`

        Anthropic provisions the RBAC Role, and the organization's administrators cannot change or delete it.

        default: built_in

    - `RBACRoleSourceCustom object`

      - `type: "custom"`

        The organization's administrators can change and delete the RBAC Role.

        default: custom

  - `updated_at: string`

    RFC 3339 datetime string indicating when the RBAC Role was last updated.

    format: date-time
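
Because `source.type` may gain new values, a client is safer matching each known value explicitly and keeping a separate fallback branch. A minimal sketch follows; the helper name `describe_role_source` and its output labels are hypothetical, not part of the API.

```bash
# Hypothetical helper: map a role's source.type value to an illustrative label.
describe_role_source() {
  case "$1" in
    built_in) echo "read-only" ;; # Administrators cannot change or delete it.
    custom)   echo "editable" ;;  # Administrators can change and delete it.
    *)        echo "unknown" ;;   # A newer type: do not assume it is custom.
  esac
}
```

Assuming `jq` is installed and the response body is saved in a hypothetical `role.json`, you could call it as `describe_role_source "$(jq -r '.source.type' role.json)"`.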

## Errors

Each code below is the value of `error.details.error_code` in the response body. In addition to these codes, any method can return the general [HTTP errors](https://platform.claude.com/docs/en/api/errors?sdk=http).

- `organization_type_not_supported` (HTTP status 400)

  The endpoint does not support the organization's type. Each endpoint's description says which organization types it supports.

- `parent_organization_required` (HTTP status 400)

  The endpoint serves only organizations that belong to a parent organization, and this organization has no parent.

- `rbac_role_not_found` (HTTP status 404)

  No RBAC Role with this ID was found.
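
Two of these codes share HTTP status 400, so the status alone cannot tell them apart. A minimal sketch that branches on `error_code` instead; the helper name `explain_rbac_role_error` and its messages are hypothetical.

```bash
# Hypothetical helper: turn an error.details.error_code value into a hint.
explain_rbac_role_error() {
  case "$1" in
    organization_type_not_supported)
      echo "unsupported organization type" ;; # HTTP 400
    parent_organization_required)
      echo "organization has no parent organization" ;; # HTTP 400
    rbac_role_not_found)
      echo "no RBAC Role with this ID" ;; # HTTP 404
    *)
      # Empty or unlisted code: fall back to general HTTP error handling.
      echo "general HTTP error" ;;
  esac
}
```

Assuming `jq` is installed and the error body is saved in a hypothetical `error.json`, the code can be read with `jq -r '.error.details.error_code // empty' error.json`, which prints nothing when the field is absent.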

## Example

```bash
# Requires RBAC_ROLE_ID and ANTHROPIC_API_KEY to be set in the environment.
curl "https://api.anthropic.com/v1/organizations/rbac_roles/$RBAC_ROLE_ID" \
    -H 'anthropic-version: 2026-10-21' \
    -H "Authorization: Bearer $ANTHROPIC_API_KEY"
```

### Response (200)

```json
{
  "id": "rbac_role_016J8xVtKpDq3Wy9ZmN2hR4s",
  "created_at": "2024-10-30T23:58:27.427722Z",
  "display_name": "Project Editor",
  "source": {
    "type": "built_in"
  },
  "type": "rbac_role",
  "updated_at": "2024-10-30T23:58:27.427722Z"
}
```
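
In a script, it helps to separate a 200 response from an error response before using the body. A minimal sketch that wraps the same request; the function name `fetch_rbac_role` is hypothetical, and it assumes `ANTHROPIC_API_KEY` is set.

```bash
# Hypothetical helper: print the role JSON on HTTP 200; otherwise print the
# status and error body to stderr and return a non-zero exit code.
fetch_rbac_role() {
  local response status body

  # -w appends the HTTP status code on its own line after the body.
  response=$(curl -sS -w '\n%{http_code}' \
    "https://api.anthropic.com/v1/organizations/rbac_roles/$1" \
    -H 'anthropic-version: 2026-10-21' \
    -H "Authorization: Bearer $ANTHROPIC_API_KEY") || return 1

  status=$(printf '%s\n' "$response" | tail -n 1) # Last line: status code.
  body=$(printf '%s\n' "$response" | sed '$d')    # Everything before it.

  if [ "$status" = "200" ]; then
    printf '%s\n' "$body"
  else
    printf 'HTTP %s: %s\n' "$status" "$body" >&2
    return 1
  fi
}
```

Calling `fetch_rbac_role "$RBAC_ROLE_ID"` writes only successful responses to stdout, so error bodies do not reach a downstream JSON consumer.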