---
title: Get Service Account
url: https://platform.claude.com/docs/en/api/organization/service_accounts/retrieve
---

# Get Service Account

**GET** `/v1/organizations/service_accounts/{service_account_id}`

**Requires an OAuth access token with the `org:admin` scope**, from `ant auth login --scope org:admin` or a workload identity federation rule; Admin API keys are not accepted. See [Manage WIF with the Admin API](https://platform.claude.com/docs/en/manage-claude/wif-admin-api?sdk=http).

Retrieve a service account by its ID (`svac_...`).

## Path parameters

- `service_account_id: string`

  Tagged ID of the service account to retrieve (`svac_...`).
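
A minimal sketch of substituting the path parameter into the endpoint URL and rejecting values that lack the `svac_` prefix. The helper name `service_account_url` is hypothetical, and the check assumes only that the prefix is followed by at least one character.

```bash
# Hypothetical helper: print the retrieve URL for a service account ID.
service_account_url() {
  case "$1" in
    # Assumption: any non-empty suffix after `svac_` is acceptable.
    svac_?*)
      printf 'https://api.anthropic.com/v1/organizations/service_accounts/%s\n' "$1"
      ;;
    *)
      echo "not a service account ID: $1" >&2
      return 1
      ;;
  esac
}

service_account_url svac_01SDCCSbTxrXDpWc1phhtcfK
```

A local check like this catches a service account `name` or a `user_` ID passed by mistake before any request is sent.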

## Headers

- `"anthropic-version": optional string`

  The version of the Claude API you want to use.

  See [versioning and version history](https://platform.claude.com/docs/en/api/versioning?sdk=http) for details.
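
Because `anthropic-version` is optional, a script can send it only when a version is pinned. A minimal sketch, assuming the OAuth access token is already in `OAUTH_ACCESS_TOKEN` and the pinned version, if any, is in `ANTHROPIC_VERSION`. Both variable names and the helper name `get_service_account` are hypothetical.

```bash
# Hypothetical helper: fetch a service account and print the response body.
get_service_account() {
  local id="$1"
  # Reuse the positional parameters as the list of curl header arguments.
  # Assumption: OAUTH_ACCESS_TOKEN holds a token with the `org:admin` scope.
  set -- -H "Authorization: Bearer $OAUTH_ACCESS_TOKEN"
  # Add the optional header only when ANTHROPIC_VERSION is set and non-empty.
  if [ -n "${ANTHROPIC_VERSION:-}" ]; then
    set -- "$@" -H "anthropic-version: $ANTHROPIC_VERSION"
  fi
  curl --silent --show-error "$@" \
    "https://api.anthropic.com/v1/organizations/service_accounts/$id"
}
```

Call it with the ID as the only argument, for example `get_service_account "$SERVICE_ACCOUNT_ID"`.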

## Returns

- `ServiceAccount object`

  Named non-human identity within the caller's organization.

  A service account is a pure identity: a name within an organization.
  Authorization is defined on the resources that reference it (federation rules).

  - `type: "service_account"`

    default: service_account

  - `id: string`

    Tagged ID of the service account (`svac_...`).

  - `archived_at: string or null`

    When this service account was archived, or `null` if it is not archived.

    format: date-time

  - `archived_by_actor_id: string or null`

    Tagged ID (`user_`/`svac_`) of the actor that archived this service account.

  - `created_at: string`

    When this service account was created.

    format: date-time

  - `created_by_actor_id: string or null`

    Tagged ID (`user_`/`svac_`) of the actor that created this service account.

  - `description: string or null`

    Optional free-text description.

  - `name: string`

    Admin-chosen slug identifier.

  - `organization_role: "admin" or "developer"`

    Org-level role. A token with `org:admin` scope can do only what the service account's roles allow. Rules granting `org:admin` are managed in the Console.

    - `"admin"`

    - `"developer"`

  - `updated_at: string`

    When this service account was last updated.

    format: date-time

  - `updated_by_actor_id: string or null`

    Tagged ID (`user_`/`svac_`) of the actor that last updated this service account.
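
The three `*_by_actor_id` fields share one shape: a tagged ID whose prefix identifies the kind of actor, or `null`. A minimal sketch of classifying such a value, assuming a JSON `null` reaches the script as the literal string `null` (as `jq -r` prints it) or as an empty string. The helper name `actor_kind` and its output labels are hypothetical.

```bash
# Hypothetical helper: map a *_by_actor_id value to an actor kind.
actor_kind() {
  case "$1" in
    user_*) echo "user" ;;
    svac_*) echo "service_account" ;;
    # Assumption: JSON null arrives as the string "null" or as an empty string.
    null | "") echo "none" ;;
    # Fall back instead of failing on a prefix not listed on this page.
    *) echo "unknown" ;;
  esac
}

actor_kind svac_01SDCCSbTxrXDpWc1phhtcfK  # prints "service_account"
actor_kind null                           # prints "none"
```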

## Example

```bash
curl https://api.anthropic.com/v1/organizations/service_accounts/$SERVICE_ACCOUNT_ID \
    -H 'anthropic-version: 2026-10-21' \
    -H "Authorization: Bearer $ANTHROPIC_API_KEY"
```

### Response (200)

```json
{
  "id": "svac_01SDCCSbTxrXDpWc1phhtcfK",
  "archived_at": "2019-12-27T18:11:19.117Z",
  "archived_by_actor_id": "archived_by_actor_id",
  "created_at": "2024-10-30T23:58:27.427722Z",
  "created_by_actor_id": "created_by_actor_id",
  "description": "description",
  "name": "ci-deploy-bot",
  "organization_role": "admin",
  "type": "service_account",
  "updated_at": "2024-10-30T23:58:27.427722Z",
  "updated_by_actor_id": "updated_by_actor_id"
}
```
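
A response of this shape can be used to confirm that a service account exists and is not archived. A minimal sketch, assuming the OAuth access token is in `OAUTH_ACCESS_TOKEN` and that `archived_at` is present in the body as a literal `null` for accounts that are not archived. The variable name, the helper name `require_unarchived`, and its return codes are hypothetical.

```bash
# Hypothetical helper. Returns 0 if the account is not archived,
# 1 if the request fails, and 2 if archived_at is not null.
require_unarchived() {
  local body
  # --fail makes curl exit non-zero on HTTP status 400 and above.
  # Assumption: OAUTH_ACCESS_TOKEN holds a token with the `org:admin` scope.
  body=$(curl --silent --show-error --fail \
    -H "Authorization: Bearer $OAUTH_ACCESS_TOKEN" \
    "https://api.anthropic.com/v1/organizations/service_accounts/$1") || return 1
  # Assumption: the field is serialized as `"archived_at": null` when unset.
  if printf '%s\n' "$body" | grep -Eq '"archived_at"[[:space:]]*:[[:space:]]*null'; then
    return 0
  fi
  echo "archived_at is not null for $1" >&2
  return 2
}
```

Matching the explicit `null` means an unexpected body is treated as a failure rather than as an active account. The `grep` match avoids extra dependencies; where `jq` is available, a JSON parser is the more robust choice.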