---
title: Get Service Account Workspace Member
url: https://platform.claude.com/docs/en/api/organization/workspaces/service_accounts/retrieve
---

# Get Service Account Workspace Member

**GET** `/v1/organizations/workspaces/{workspace_id}/service_accounts/{service_account_id}`

**Requires an OAuth access token with the `org:admin` scope**, obtained from `ant auth login --scope org:admin` or through a workload identity federation (WIF) rule. Admin API keys are not accepted. See [Manage WIF with the Admin API](https://platform.claude.com/docs/en/manage-claude/wif-admin-api?sdk=http).

Retrieve a service account's membership in a workspace.

Returns the membership record, including the service account's
`workspace_role` in this workspace. For the default workspace, the
endpoint returns the implicit membership (`implicit: true`) when no
explicit membership exists; an explicitly added membership is returned
with its assigned role. Requests for an archived workspace return 400,
and requests for an archived service account return 404.
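
A client can branch on these status codes before reading the body. The following is a minimal sketch; the `describe_status` helper and its messages are hypothetical. It says "may be archived" because 400 and 404 could also have causes not listed on this page.

```bash
# Hypothetical helper: map an HTTP status from this endpoint to a short hint.
describe_status() {
  case "$1" in
    200) echo "membership found" ;;
    # Documented cause of 400: the workspace is archived.
    400) echo "workspace may be archived" ;;
    # Documented cause of 404: the service account is archived.
    404) echo "service account may be archived" ;;
    # Any other status is reported as-is.
    *) echo "unexpected status: $1" ;;
  esac
}
```

Adding `-s -o member.json -w '%{http_code}'` to a `curl` request saves the body to a file (`member.json` is an arbitrary name) and prints only the status code, which can then be passed to `describe_status`.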

## Path parameters

- `workspace_id: string`

  ID of the workspace.

- `service_account_id: string`

  ID of the service account.
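
Both path parameters are opaque strings, so they are easy to swap by accident. This minimal sketch builds the request URL and checks the prefixes first, assuming the path takes the same tagged IDs (`wrkspc_...`, `svac_...`) that appear in the response. The `member_url` helper is hypothetical.

```bash
# Hypothetical helper: print the endpoint URL for a workspace and service account.
# Assumption: path parameters use the tagged ID forms wrkspc_... and svac_...
member_url() {
  local workspace_id="$1" service_account_id="$2"

  # Require the prefix plus at least one more character.
  case "$workspace_id" in
    wrkspc_?*) ;;
    *) echo "expected a wrkspc_ ID, got: $workspace_id" >&2; return 1 ;;
  esac
  case "$service_account_id" in
    svac_?*) ;;
    *) echo "expected a svac_ ID, got: $service_account_id" >&2; return 1 ;;
  esac

  printf 'https://api.anthropic.com/v1/organizations/workspaces/%s/service_accounts/%s\n' \
    "$workspace_id" "$service_account_id"
}
```

The prefix check only catches swapped or empty arguments locally; it does not confirm that either ID exists.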

## Headers

- `"anthropic-version": optional string`

  The version of the Claude API you want to use.

  Read more in the [versioning documentation and version history](https://platform.claude.com/docs/en/api/versioning?sdk=http).
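
Because `anthropic-version` is optional while the OAuth bearer token is required, a script might assemble its headers as in this minimal sketch. The `request_headers` helper and its argument order are hypothetical.

```bash
# Hypothetical helper: print request headers, one per line.
# $1: OAuth access token with the org:admin scope (required)
# $2: API version for the anthropic-version header (optional)
request_headers() {
  printf 'Authorization: Bearer %s\n' "$1"
  # Emit the version header only when a non-empty version was given.
  if [ -n "${2:-}" ]; then
    printf 'anthropic-version: %s\n' "$2"
  fi
}
```

With curl 7.55.0 or later, the output can be piped into `curl -H @-`, which reads headers from standard input and keeps the token out of curl's command-line arguments.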

## Returns

- `ServiceAccountWorkspaceMember object`

  - `type: "service_account_workspace_member"`

    default: service_account_workspace_member

  - `created_by_actor_id: string or null`

    Tagged ID (`user_...`/`svac_...`) of the actor who created this membership.

  - `implicit: boolean or null`

    True when this is the implicit default-workspace membership every service account has when no explicit membership exists. Implicit memberships have role `workspace_user` and cannot be removed.

  - `service_account_id: string`

    Tagged service account ID (`svac_...`).

  - `workspace_id: string`

    Tagged workspace ID (`wrkspc_...`).

  - `workspace_role: WorkspaceRole`

    Role of the service account in this workspace. The `WorkspaceRole` type includes `workspace_billing`, but service accounts cannot hold that role.

    - `"workspace_admin"`

    - `"workspace_billing"`

    - `"workspace_developer"`

    - `"workspace_restricted_developer"`

    - `"workspace_user"`
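
The `implicit` and `workspace_role` fields constrain each other: an implicit membership has role `workspace_user`, and no service account holds `workspace_billing`. This minimal sketch classifies a record by those two rules. The `classify_membership` helper is hypothetical, and treating `implicit: null` as "not implicit" is an assumption.

```bash
# Hypothetical helper: print "implicit", "explicit", or "invalid".
# $1: value of implicit (true, false, or null)
# $2: value of workspace_role
classify_membership() {
  local implicit="$1" role="$2"

  # Accept only roles a service account can hold (workspace_billing is excluded).
  case "$role" in
    workspace_admin|workspace_developer|workspace_restricted_developer|workspace_user) ;;
    *) echo "invalid"; return 0 ;;
  esac

  if [ "$implicit" = "true" ]; then
    # Implicit memberships always have role workspace_user.
    if [ "$role" = "workspace_user" ]; then echo "implicit"; else echo "invalid"; fi
  else
    # Assumption: null is handled the same way as false.
    echo "explicit"
  fi
}
```

A cleanup script could skip records classified as `implicit`, since those memberships cannot be removed.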

## Example

```bash
curl https://api.anthropic.com/v1/organizations/workspaces/$WORKSPACE_ID/service_accounts/$SERVICE_ACCOUNT_ID \
    -H 'anthropic-version: 2026-10-21' \
    -H "Authorization: Bearer $ANTHROPIC_API_KEY"
```

### Response (200)

```json
{
  "created_by_actor_id": "created_by_actor_id",
  "implicit": true,
  "service_account_id": "service_account_id",
  "type": "service_account_workspace_member",
  "workspace_id": "workspace_id",
  "workspace_role": "workspace_admin"
}
```