---
title: Get Skill Usage
url: https://platform.claude.com/docs/en/api/organization/analytics/skills/list
---

# Get Skill Usage

**GET** `/v1/organizations/analytics/skills`

Get per-skill usage for a given day or date range, with cursor-based pagination.

Returns skill usage metrics for the organization, sorted by skill name by default.
Use `group_by[]` to break usage out per member, per RBAC group, or per
product surface, and `filter[]` to scope results; the parameter
descriptions list the supported dimensions. Available to organizations
on a Claude Enterprise plan. Requires an API key with the
`read:analytics` scope.
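
As a minimal sketch of combining `group_by[]` and `filter[]`, the function here requests one day of Claude Code skill usage broken out per member. The function name `skill_usage_by_member` is hypothetical, and it assumes `ANTHROPIC_API_KEY` holds a key with the `read:analytics` scope.

```bash
# Hypothetical helper: one day's Claude Code skill usage, one row per skill and member.
# Assumes ANTHROPIC_API_KEY is set to a key with the read:analytics scope.
skill_usage_by_member() {
  day="$1"  # UTC date in YYYY-MM-DD format

  # --get sends the --data-urlencode pairs as the URL query string.
  curl --silent --show-error --get \
      https://api.anthropic.com/v1/organizations/analytics/skills \
      -H 'anthropic-version: 2026-10-21' \
      -H "Authorization: Bearer $ANTHROPIC_API_KEY" \
      --data-urlencode "date=$day" \
      --data-urlencode 'group_by[]=user_id' \
      --data-urlencode 'filter[]=product:claude_code'
}
```

For example, `skill_usage_by_member 2026-03-01` requests the first page of rows for that day, each carrying a `user_id` field.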

## Query parameters

- `date: optional string`

  UTC date in YYYY-MM-DD format. The day to get skill usage for. Data is typically available with a 1-day lag (varies by query; the error for a too-recent date names the latest available day) and may be revised by a few percent over the following days. No earlier than 2026-01-01.

  format: date

- `ending_date: optional string`

  UTC date in YYYY-MM-DD format. End of the date range (exclusive); only valid with `starting_date`. Data is typically available with a 1-day lag (varies by query; the error for a too-recent date names the latest available day), so this can be at most today. When omitted, it defaults to today, resolved once when the first page is served and reused for the rest of the pagination sequence. At most 366 days after `starting_date`.

  format: date

- `"filter[]": optional array of string`

  Filters as `dimension:value`, e.g. `filter[]=rbac_group_id:{id}`. Repeat the parameter to combine filters: filters on the same dimension are combined with OR, and filters on different dimensions are combined with AND. An unsupported dimension returns 400. At most 100 entries. Supported dimensions on this endpoint and their value forms:

  - `product`: one of `chat_cowork_unified`, `chat`, `claude_code`, `cowork`, or `office_agent`. `chat_cowork_unified` is accepted only where Chat and Cowork unified is available.

  - `rbac_group_id`: the tagged id (`rbac_group_...`, as emitted in responses and by the spend-limits API) or a bare group UUID. Matches users who held the group at any point during each covered UTC day (time-of-usage attribution).

  - `share_status`: one of `organization`, `private`, or `public`.

  - `skill_name`: matches case-insensitively.

  - `user_id`: a tagged user id (`user_...`), as emitted in responses.

  maxItems: 100

- `"group_by[]": optional array of AnalyticsSkillGroupBy`

  Dimensions to break results out by (e.g. `group_by[]=user_id`). Supported on this endpoint: `product`, `rbac_group_id`, `user_id`. Grouped rows carry the requested dimension values as additional fields and paginate like ungrouped responses via `next_page`; an unsupported dimension returns 400. `rbac_group_id` attributes a user to every group they held at any point during each covered UTC day, so grouped rows are not an exclusive partition and can sum above org-level totals. At most 100 entries.

  maxItems: 100

  - `"product"`

  - `"rbac_group_id"`

  - `"user_id"`

- `limit: optional number`

  Number of results per page (1-1000, default 100).

  minimum: 1, maximum: 1000

- `order: optional AnalyticsOrder`

  Sort direction: `asc` or `desc`. Defaults to `asc` for the endpoint's sort column and to `desc` when `order_by` names a metric (a top-N ranking). Applies to `order_by`, or to the endpoint's default sort field when `order_by` is omitted.

  - `"asc"`

  - `"desc"`

- `order_by: optional string`

  Sort field. Supported on this endpoint: `skill_name`, `attributed_list_price`, `distinct_user_count`, `estimated_overage_spend`, `invocation_count`. An unsupported value returns 400. The default is `skill_name`. Sending it, or `order` without `order_by`, returns 400 if the request also has `group_by[]` or a filter on `product`, `rbac_group_id`, or `user_id`.

- `page: optional string`

  Opaque cursor from a previous response's `next_page` field.

- `starting_date: optional string`

  UTC date in YYYY-MM-DD format. Start of a date range (inclusive). Use either `date` or `starting_date`, not both. Data is typically available with a 1-day lag (varies by query; the error for a too-recent date names the latest available day) and may be revised by a few percent over the following days. No earlier than 2026-01-01.

  Enables rollup mode: one row per entity, aggregated over the whole range. Addable counters are summed across days. A distinct count is never summed where summing could double-count; its range value is instead recomputed exactly over the window, approximated (typical error under 2%), or null. Creation-event counts, whose per-day values cannot overlap, are a per-day sum that is itself exact. Each field's own description says which rule applies.

  format: date
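
To illustrate why rollup mode sums addable counters but not distinct counts, this sketch tallies a made-up invocation log for one skill over two days. The log, the user ids, and the variable names are invented for illustration; this is not how the service computes its values.

```bash
# Made-up data: one "day user" line per invocation of a single skill.
log='2026-03-01 user_a
2026-03-01 user_a
2026-03-01 user_b
2026-03-02 user_a'

# Addable: every invocation belongs to exactly one day, so the total is the line count.
invocations=$(printf '%s\n' "$log" | awk 'END { print NR }')

# Sum of per-day distinct users, i.e. the number of unique (day, user) pairs.
daily_sum=$(printf '%s\n' "$log" | awk '!seen[$0]++ { n++ } END { print n }')

# Distinct users over the whole window, ignoring the day.
window_distinct=$(printf '%s\n' "$log" | awk '!seen[$2]++ { n++ } END { print n }')

echo "invocations=$invocations daily_sum=$daily_sum window_distinct=$window_distinct"
# prints: invocations=4 daily_sum=3 window_distinct=2
```

`user_a` is active on both days, so adding the daily distinct counts gives 3 while only 2 users used the skill in the window.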

## Headers

- `"anthropic-version": optional string`

  The version of the Claude API you want to use.

  Read more about [versioning and our version history](https://platform.claude.com/docs/en/api/versioning?sdk=http).

## Returns

- `data: array of AnalyticsSkillActivity`

  - `attributed_list_price: string or null`

    List-price (rate-card) value of the member requests attributed to this skill, as a decimal string in the minor unit of `currency` (cents for USD), from Claude Code, Cowork, and Office Agent request-level attribution. This is the value of requests that involved the skill, not the skill's incremental cost. Unlike `estimated_overage_spend`, it reflects usage value regardless of how the usage was funded (seat-covered usage counts), but it is undiscounted and does not tie to billed spend or the organization's spend reporting.

    claude.ai chat usage carries no request-level attribution and contributes nothing: the field is null on `chat` product rows, and on ungrouped rows it covers the Claude Code + Cowork + Office Agent share only (null when no attributable usage exists). It is also null under the same conditions as `estimated_overage_spend`: when spend reporting is not enabled for this organization, and on `office_agent` product cuts dated before 2026-06-18 (the Office Agent attribution data-start). "0" means attributable usage existed but none was attributed to this skill.

    Addable across days: date-range rollup mode returns the window's sum. On `group_by[]` and `filter[]` shapes, this amount and `estimated_overage_spend` can total below the ungrouped value for the same skill over the same date or range: spend attributed to a member–skill pair with no counted usage on that day is excluded from those cuts.

  - `chat_metrics: AnalyticsSkillChatMetrics`

    Claude.ai activity metrics for a single skill on a given day.

    - `distinct_conversation_skill_used_count: number or null`

      Number of distinct conversations in which the skill was used. A skill counts as used only when it is explicitly activated — the model (or the user, via the skill's slash command) invokes it, reading its instructions into context as part of that activation. Skills that are merely installed or listed as available, or whose content reaches the context without an activation (preloaded, hook-injected, or read as a plain file), are not counted. Approximate (typical error <2%) in date-range mode. Null on aggregated rows where a distinct count cannot be computed.

  - `claude_code_metrics: AnalyticsSkillClaudeCodeMetrics`

    Claude Code activity metrics for a single skill on a given day.

    - `distinct_session_skill_used_count: number or null`

      Number of distinct Claude Code sessions in which the skill was used. A skill counts as used only when it is explicitly activated — the model (or the user, via the skill's slash command) invokes it, reading its instructions into context as part of that activation. Skills that are merely installed or listed as available, or whose content reaches the context without an activation (preloaded, hook-injected, or read as a plain file), are not counted. Approximate (typical error <2%) in date-range mode. Null on aggregated rows where a distinct count cannot be computed.

  - `cowork_metrics: AnalyticsSkillCoworkMetrics`

    Cowork activity metrics for a single skill on a given day.

    - `distinct_session_skill_used_count: number or null`

      Number of distinct Cowork sessions in which the skill was used. A skill counts as used only when it is explicitly activated — the model (or the user, via the skill's slash command) invokes it, reading its instructions into context as part of that activation. Skills that are merely installed or listed as available, or whose content reaches the context without an activation (preloaded, hook-injected, or read as a plain file), are not counted. Approximate (typical error <2%) in date-range mode. Null on aggregated rows where a distinct count cannot be computed.

  - `currency: string or null`

    Currency for this row's monetary fields (`estimated_overage_spend` and `attributed_list_price`), as an uppercase ISO-4217 code. Always "USD" when either amount is populated; null whenever both amounts are null.

  - `distinct_user_count: number`

    Number of distinct users who used the skill on the requested day or, in date-range mode, over the requested window. The range value is recomputed as an exact distinct count over the window, never a sum of per-day values. A skill counts as used only when it is explicitly activated: the model (or the user, via the skill's slash command) invokes it, reading its instructions into context as part of that activation. Skills that are merely installed or listed as available, or whose content reaches the context without an activation (preloaded, hook-injected, or read as a plain file), are not counted.

  - `enable_count: number or null`

    Number of distinct accounts that enabled this skill on the requested day (claude.ai only; the skill analog of plugin `install_count`). Null when enable reporting is not enabled for this organization. Because the count is org-wide, it is also null when the request scopes to `user_id`, `rbac_group_id`, or `product` via `group_by[]` or `filter[]` (an org-wide count would be misleading on per-cut rows). This is a distinct count, not an event count: summing across days double-counts members who enable the skill on more than one day, so it is also null in date-range rollup mode (`starting_date`/`ending_date`).

  - `estimated_overage_spend: string or null`

    Estimated overage spend attributed to this skill, as a decimal string in the minor unit of `currency` (cents for USD; "1250" is $12.50, fractional cents possible). It allocates each member's daily post-discount, pre-credit metered overage spend across the skills the member used. The cost basis is the same as the organization's spend reporting and the Cost & Usage API, so per-skill figures are directly comparable. Spend with no skill attribution, including any member-day without skill invocations, is not represented, so skill rows sum to at most those totals.

    Overage only: usage covered by included seat allowances bills nothing and allocates $0 here; see `attributed_list_price` for the funding-independent usage value. Claude Code, Cowork, and Office Agent spend uses request-level skill attribution; claude.ai chat spend is approximated proportionally to skill-invoking messages. This is an estimate, not a billing number, and it is the cost of the requests or messages that involved the skill, not the skill's incremental cost (the same request would still have cost something without the skill active).

    "0" means no overage spend was attributed. Null when spend reporting is not enabled for this organization, and on `office_agent` product cuts dated before 2026-06-18 (the Office Agent attribution data-start). Addable across days: date-range rollup mode (`starting_date`/`ending_date`) returns the window's sum. With `group_by[]=user_id`, each row carries the user's own attributed spend. On `group_by[]` and `filter[]` shapes, this amount and `attributed_list_price` can total below the ungrouped value for the same skill over the same date or range: spend attributed to a member–skill pair with no counted usage on that day is excluded from those cuts.

  - `invocation_count: number or null`

    Total number of times this skill was invoked on the requested day (the skill analog of plugin `invocation_count`). Unlike `distinct_user_count`, which counts users, this counts uses. A skill counts as used only when it is explicitly activated: the model (or the user, via the skill's slash command) invokes it, reading its instructions into context as part of that activation. Skills that are merely installed or listed as available, or whose content reaches the context without an activation (preloaded, hook-injected, or read as a plain file), are not counted. Null when invocation reporting is not enabled for this organization. Sum across a date range for total uses in the window; date-range rollup mode (`starting_date`/`ending_date`) returns this sum directly.

  - `office_metrics: AnalyticsSkillOfficeMetrics`

    Office Agent activity metrics for a single skill on a given day, broken out by Office product.

    - `excel: AnalyticsSkillOfficeProductMetrics`

      Office Agent activity metrics for a single skill on a given day within one Office product.

      - `distinct_session_skill_used_count: number or null`

        Number of distinct Office Agent sessions in which the skill was used. A skill counts as used only when it is explicitly activated — the model (or the user, via the skill's slash command) invokes it, reading its instructions into context as part of that activation. Skills that are merely installed or listed as available, or whose content reaches the context without an activation (preloaded, hook-injected, or read as a plain file), are not counted. Approximate (typical error <2%) in date-range mode. Null on aggregated rows where a distinct count cannot be computed.

    - `outlook: AnalyticsSkillOfficeProductMetrics`

      Office Agent activity metrics for a single skill on a given day within one Office product.

    - `powerpoint: AnalyticsSkillOfficeProductMetrics`

      Office Agent activity metrics for a single skill on a given day within one Office product.

    - `word: AnalyticsSkillOfficeProductMetrics`

      Office Agent activity metrics for a single skill on a given day within one Office product.

  - `plugin_id: string or null`

    ID of the plugin that the skill came from, as returned by the Plugins API. Null when the plugin is not known, and for Anthropic's plugins.

  - `share_status: "organization" or "private" or "public" or null`

    Skill share status (claude.ai only): one of `private`, `organization`, or `public`. Null for skills used only in Claude Code or Office (no per-skill share-status concept) and when share-status reporting is not yet available for the organization. Filterable via `filter[]=share_status:{value}`.

    - `"organization"`

    - `"private"`

    - `"public"`

  - `skill_display_name: string or null`

    Human-readable display name for rows whose `skill_name` is an opaque skill id (user/organization skill types and plugin-delivered skills, whose user-defined names are generally withheld from usage reports). Names resolve for organization-shared skills and for skills delivered by the organization's own plugins (its plugin marketplaces and its library); plugin skill names are shown without their 'plugin:' prefix. The literal 'unknown' bucket row gets a fixed 'Unknown skill' label.

    For a member's own skill (private or personal-plugin) it is null, except when the skill's owner used it from Claude Code or Cowork in the requested period; then it shows the name that client reported at the time. Apart from that, the names of members' own skills are not disclosed to analytics-key holders.

    Also null for Anthropic-provided plugin skills (not resolved), for an organization skill or plugin whose name can no longer be found (for example, one since deleted), when `skill_name` is already a display name, or when display-name resolution is not enabled for this organization.

  - `skill_name: string`

    Name of the skill.

  - `chat_cowork_unified_metrics: optional AnalyticsSkillChatCoworkUnifiedMetrics or null`

    Skill use recorded while members had Chat and Cowork unified (Cowork's features inside claude.ai chat) turned on, split into chat conversations and Cowork sessions. A count is null in date-range mode where it cannot be computed. Omitted from the response where Chat and Cowork unified is not available.

    - `chat: AnalyticsSkillChatCoworkUnifiedChatMetrics`

      A skill's use in chat conversations recorded while members had
      Chat and Cowork unified turned on.

      - `distinct_conversation_skill_used_count: number or null`

        Same measure as `chat_metrics.distinct_conversation_skill_used_count`, for activity recorded while members had Chat and Cowork unified turned on. Approximate (typical error <2%) in date-range mode. Null on aggregated rows where a distinct count cannot be computed.

    - `sessions: AnalyticsSkillChatCoworkUnifiedSessionsMetrics`

      A skill's use in Cowork sessions recorded while members had Chat
      and Cowork unified turned on.

      - `distinct_session_skill_used_count: number or null`

        Same measure as `cowork_metrics.distinct_session_skill_used_count`, for activity recorded while members had Chat and Cowork unified turned on. Approximate (typical error <2%) in date-range mode. Null on aggregated rows where a distinct count cannot be computed.

  - `product: optional string or null`

    Product that produced this row's activity: one of `chat`, `claude_code`, `cowork`, `office_agent`, or `chat_cowork_unified` (Chat and Cowork unified). These are the canonical Cost & Usage product names; an `office_agent` row's per-surface breakdown is in its `office_metrics`. On `/plugins` only `cowork`, `claude_code` and `chat_cowork_unified` occur (the only surfaces with plugin attribution); on `/artifacts` only `chat`, `claude_code`, `cowork` and `chat_cowork_unified` occur (the surfaces that create artifacts); `/apps/chat/projects` does not support the product dimension (a `product` entry in `group_by[]` or `filter[]` there is rejected). Present only when the request grouped by `product`.

  - `rbac_group_id: optional string or null`

    Tagged RBAC group identifier (`rbac_group_...`), matching the spend-limits API spelling. Present only when the request grouped by `rbac_group_id`.

  - `rbac_group_name: optional string or null`

    Resolved RBAC group display name, alongside `rbac_group_id` when name resolution is available. Null if the group has been deleted or its name could not be resolved; `rbac_group_id` remains the stable key.

  - `user_id: optional string or null`

    Tagged user identifier (e.g. `user_...`). Present only when the request grouped by `user_id`.

- `next_page: string or null`

  Opaque cursor for the next page, or null if there are no more results.
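
The monetary fields (`estimated_overage_spend` and `attributed_list_price`) are in cents, and "0" means something different from null. A minimal sketch of formatting them for display, assuming the value has already been extracted from the response as text; the `format_usd` name and the `n/a` label are hypothetical.

```bash
# Hypothetical helper: render a cents amount as dollars, keeping null distinct from "0".
# Assumes $1 is the raw field value as text, e.g. 1250, 0, or null.
format_usd() {
  case "$1" in
    null | '') echo 'n/a' ;;  # no amount reported for this row
    # LC_ALL=C keeps "." as the decimal separator; %.2f rounds fractional cents.
    *) LC_ALL=C awk -v cents="$1" 'BEGIN { printf "$%.2f\n", cents / 100 }' ;;
  esac
}

format_usd 1250  # prints $12.50
format_usd 0     # prints $0.00
format_usd null  # prints n/a
```

Because fractional cents are possible, round only for display and add up the unrounded values when computing totals.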

## Example

```bash
curl https://api.anthropic.com/v1/organizations/analytics/skills \
    -H 'anthropic-version: 2026-10-21' \
    -H "Authorization: Bearer $ANTHROPIC_API_KEY"
```
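
A sketch of a top-N ranking in date-range rollup mode: the ten most-invoked skills over a range, limited to skills whose share status is `organization` or `public`. The function name `top_shared_skills`, the limit, and the filter values are illustrative choices.

```bash
# Hypothetical helper: ten most-invoked organization or public skills in a date range.
# Assumes ANTHROPIC_API_KEY is set to a key with the read:analytics scope.
top_shared_skills() {
  start="$1"  # starting_date, inclusive
  end="$2"    # ending_date, exclusive

  # order is omitted: it defaults to desc when order_by names a metric.
  # The two share_status filters are on one dimension, so they combine with OR.
  curl --silent --show-error --get \
      https://api.anthropic.com/v1/organizations/analytics/skills \
      -H 'anthropic-version: 2026-10-21' \
      -H "Authorization: Bearer $ANTHROPIC_API_KEY" \
      --data-urlencode "starting_date=$start" \
      --data-urlencode "ending_date=$end" \
      --data-urlencode 'order_by=invocation_count' \
      --data-urlencode 'limit=10' \
      --data-urlencode 'filter[]=share_status:organization' \
      --data-urlencode 'filter[]=share_status:public'
}
```

Since `ending_date` is exclusive, `top_shared_skills 2026-03-01 2026-04-01` covers all of March 2026.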

### Response (200)

```json
{
  "data": [
    {
      "attributed_list_price": "attributed_list_price",
      "chat_metrics": {
        "distinct_conversation_skill_used_count": 0
      },
      "claude_code_metrics": {
        "distinct_session_skill_used_count": 0
      },
      "cowork_metrics": {
        "distinct_session_skill_used_count": 0
      },
      "currency": "currency",
      "distinct_user_count": 0,
      "enable_count": 0,
      "estimated_overage_spend": "estimated_overage_spend",
      "invocation_count": 0,
      "office_metrics": {
        "excel": {
          "distinct_session_skill_used_count": 0
        },
        "outlook": {
          "distinct_session_skill_used_count": 0
        },
        "powerpoint": {
          "distinct_session_skill_used_count": 0
        },
        "word": {
          "distinct_session_skill_used_count": 0
        }
      },
      "plugin_id": "plugin_id",
      "share_status": "organization",
      "skill_display_name": "skill_display_name",
      "skill_name": "skill_name",
      "chat_cowork_unified_metrics": {
        "chat": {
          "distinct_conversation_skill_used_count": 0
        },
        "sessions": {
          "distinct_session_skill_used_count": 0
        }
      },
      "product": "product",
      "rbac_group_id": "rbac_group_id",
      "rbac_group_name": "rbac_group_name",
      "user_id": "user_id"
    }
  ],
  "next_page": "next_page"
}
```
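
To read every row, pass each response's `next_page` back as `page` until it is null. A minimal sketch, assuming `jq` is installed and that the original query parameters are resent along with `page`; the function name `list_skill_rows` is hypothetical.

```bash
# Hypothetical helper: print every row for one day, one compact JSON object per line.
# Assumes jq is installed and ANTHROPIC_API_KEY has the read:analytics scope.
list_skill_rows() {
  day="$1"  # UTC date in YYYY-MM-DD format
  page=''

  while :; do
    # Send the page parameter only once a cursor is known.
    if [ -n "$page" ]; then set -- --data-urlencode "page=$page"; else set --; fi

    # Assumption: date and limit are repeated on every page request.
    # --fail makes curl exit non-zero on an HTTP error such as 400.
    body=$(curl --silent --show-error --fail --get \
        https://api.anthropic.com/v1/organizations/analytics/skills \
        -H 'anthropic-version: 2026-10-21' \
        -H "Authorization: Bearer $ANTHROPIC_API_KEY" \
        --data-urlencode "date=$day" \
        --data-urlencode 'limit=1000' \
        "$@") || return 1

    printf '%s\n' "$body" | jq -c '.data[]'

    # "// empty" turns a null next_page into an empty string, which ends the loop.
    page=$(printf '%s\n' "$body" | jq -r '.next_page // empty')
    [ -n "$page" ] || break
  done
}
```

For example, `list_skill_rows 2026-03-01 > rows.jsonl` collects that day's rows into one file. The cursor is opaque, so it is passed through unchanged apart from URL encoding.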