---
title: Get Spend Limit Increase Request
url: https://platform.claude.com/docs/en/api/organization/spend_limits/increase_requests/retrieve
---

# Get Spend Limit Increase Request

**GET** `/v1/organizations/spend_limit_increase_requests/{spend_limit_increase_request_id}`

Retrieve a spend limit increase request.

While the request's `status` is `pending`, the response includes a live
`spend_summary` for the requester, reported for the request's `period`.

## Path parameters

- `spend_limit_increase_request_id: string`

  ID of the spend limit increase request.

## Headers

- `"anthropic-version": optional string`

  The version of the Claude API you want to use.

  Read more about [versioning and our version history](https://platform.claude.com/docs/en/api/versioning?sdk=http).

## Returns

- `SpendLimitIncreaseRequest object`

  - `type: "spend_limit_increase_request"`

    default: spend_limit_increase_request

  - `id: string`

  - `actor: SpendLimitIncreaseRequestActor`

    Who submitted the increase request.

    - `SpendLimitUserActor object`

      A user within the organization. `name` and `email_address` are
      null when the underlying account is unavailable or has been deleted;
      `deleted` is true only for deleted accounts.

      - `type: "user_actor"`

        Actor type. Always `user_actor`.

        default: user_actor

      - `deleted: boolean`

        True only when the underlying account has been deleted.

        default: false

      - `email_address: string or null`

        The user's email address. Null when the account is unavailable or has been deleted.

      - `name: string or null`

        The user's current display name. Null when the account is unavailable, has been deleted, or has no name set.

      - `user_id: string`

        Tagged ID of the user.

    - `SpendLimitScopedAPIKeyActor object`

      A scoped Admin API key acting on behalf of the organization.

      - `type: "scoped_api_key_actor"`

        default: scoped_api_key_actor

      - `scoped_api_key_id: string`

  - `created_at: string`

    format: date-time

  - `period: SpendLimitPeriod`

    - `"daily"`

    - `"monthly"`

    - `"weekly"`

  - `resolution: SpendLimitIncreaseRequestResolution or null`

    How the request was resolved, or `null` while it is pending.

    - `SpendLimitIncreaseRequestDecisionResolution object`

      The request was resolved in some way other than automatic approval: an
      approve or deny call to this API, an admin's action in claude.ai, or an
      action by Anthropic.

      - `type: "decision"`

        Always `decision` for this variant.

        default: decision

    - `SpendLimitIncreaseRequestAutoApprovalResolution object`

      The request was approved automatically under the organization's
      auto-approval setting. The member's per-user limit for the request's
      `period` was raised by a fixed amount for the rest of that period. While
      the raise is in place, that limit's `auto_raise` field says when it
      expires.

      - `type: "auto_approval"`

        Always `auto_approval` for this variant.

        default: auto_approval

      - `amount: string`

        The per-user limit the approval set, as a non-negative integer decimal string in the minor unit of `currency`.

      - `currency: string`

        ISO 4217 code of the currency of `amount` and `increase_amount`.

      - `increase_amount: string`

        The amount the approval added to the limit that stopped the member, as a non-negative integer decimal string in the minor unit of `currency`.

  - `resolved_at: string or null`

    format: date-time

  - `resolved_by: SpendLimitIncreaseRequestResolvedBy or null`

    Who approved or denied the increase request.

    - `SpendLimitUserActor object`

      A user within the organization. `name` and `email_address` are
      null when the underlying account is unavailable or has been deleted;
      `deleted` is true only for deleted accounts.

    - `SpendLimitScopedAPIKeyActor object`

      A scoped Admin API key acting on behalf of the organization.

  - `spend_summary: SpendSummary or null`

    One row of the per-member effective-limit report (`GET /spend_limits/effective`).

    - `actor: SpendLimitUserActor or SpendLimitScopedAPIKeyActor`

      - `SpendLimitUserActor object`

        A user within the organization. `name` and `email_address` are
        null when the underlying account is unavailable or has been deleted;
        `deleted` is true only for deleted accounts.

      - `SpendLimitScopedAPIKeyActor object`

        A scoped Admin API key acting on behalf of the organization.

    - `amount: string or null`

      Effective limit amount as a non-negative integer decimal string in the minor unit of `currency` (cents for USD). `null` means no limit applies for this row's `period`. Each period resolves independently, so another period may still cap this member.

    - `auto_raise: SpendLimitAutoRaise or null`

      The `auto_raise` of the limit that `spend_limit_id` identifies: `null` unless `source` is the member's own per-user limit (type `user`) and that limit has an automatic raise.

      - `expires_at: string`

        RFC 3339 datetime at which the raise expires: the start of the limit's next period. The limit keeps the raised amount until Anthropic reverts it some time after that, so `expires_at` can be in the past.

        format: date-time

      - `reverts_to: SpendLimitAutoRaiseRevertsTo`

        What the revert does: restore the member's earlier per-user amount, or remove this limit so an inherited one applies again.

        - `SpendLimitAutoRaiseRevertsToAmount object`

          The member had a per-user limit before the raise. The revert restores
          this amount.

          - `type: "amount"`

            Always `amount` for this variant.

            default: amount

          - `amount: string`

            The per-user limit the member had before the raise, as a non-negative integer decimal string in the minor unit of the limit's `currency`.

        - `SpendLimitAutoRaiseRevertsToInherited object`

          The member had no per-user limit for this period before the raise. The
          revert removes this limit, and any inherited limit applies again.

          - `type: "inherited"`

            Always `inherited` for this variant.

            default: inherited

      - `spend_limit_increase_request_id: string`

        Tagged ID (`slir_...`) of the spend limit increase request whose automatic approval set this limit.

    - `currency: string`

      ISO 4217 code of the organization's billing currency; the unit for `amount` and `period_to_date_spend`.

    - `period: SpendLimitPeriod`

      Period this row's effective limit and spend are reported for.

    - `period_to_date_spend: string`

      The member's spend so far in the current period, as a non-negative decimal string in the minor unit of `currency` (cents for USD). May carry fractional minor units up to three decimal places (e.g. `"12050.5"`) because metered usage is not rounded to whole cents. Reads as `"0"` when the spend reading is temporarily unavailable.

    - `scope: SpendLimitUserScope or SpendLimitSeatTierScope or SpendLimitRBACGroupScope or 4 more`

      - `SpendLimitUserScope object`

        Scope selecting a single member of the organization.

        - `type: "user"`

          Scope type. Always `user` for this scope.

          default: user

        - `user_id: string`

          Tagged ID of the member the spend limit applies to.

      - `SpendLimitSeatTierScope object`

        - `type: "seat_tier"`

          default: seat_tier

        - `seat_tier: string`

      - `SpendLimitRBACGroupScope object`

        - `type: "rbac_group"`

          default: rbac_group

        - `rbac_group_id: string`

      - `SpendLimitOrganizationServiceScope object`

        - `type: "organization_service"`

          default: organization_service

        - `service: string`

      - `SpendLimitOrganizationScope object`

        - `type: "organization"`

          default: organization

      - `SpendLimitWorkspaceScope object`

        Scope selecting one workspace of a Claude Console organization.

        - `type: "workspace"`

          Scope type. Always `workspace` for this scope.

          default: workspace

        - `workspace_id: string`

          Tagged ID of the workspace the spend limit applies to.

      - `SpendLimitUsageTierScope object`

        Scope of the monthly spend cap Anthropic sets for a Claude Console
        organization from its usage tier, or a higher cap Anthropic granted the
        organization. Read-only. The limit's `created_at` and `updated_at` are the
        organization's creation time, so `amount` can change while `updated_at` stays
        the same.

        - `type: "usage_tier"`

          Scope type. Always `usage_tier` for this scope.

          default: usage_tier

    - `source: SpendLimitUserScope or SpendLimitSeatTierScope or SpendLimitRBACGroupScope or 4 more`

      - `SpendLimitUserScope object`

        Scope selecting a single member of the organization.

      - `SpendLimitSeatTierScope object`

      - `SpendLimitRBACGroupScope object`

      - `SpendLimitOrganizationServiceScope object`

      - `SpendLimitOrganizationScope object`

      - `SpendLimitWorkspaceScope object`

        Scope selecting one workspace of a Claude Console organization.

      - `SpendLimitUsageTierScope object`

        Scope of the monthly spend cap Anthropic sets for a Claude Console
        organization from its usage tier, or a higher cap Anthropic granted the
        organization. Read-only. The limit's `created_at` and `updated_at` are the
        organization's creation time, so `amount` can change while `updated_at` stays
        the same.

    - `spend_limit_id: string`

  - `status: SpendLimitIncreaseRequestStatus`

    - `"approved"`

    - `"denied"`

    - `"pending"`
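
The union fields above (`actor`, `resolution`, and `auto_raise.reverts_to`) each carry a `type` value that tells a client which variant it received. A minimal sketch of branching on those values follows. The helper names, their output wording, and the sample amounts are hypothetical; the arguments are assumed to be field values already extracted from the response, with an empty string standing in for JSON `null`. Treating `amount` minus `increase_amount` as the limit that stopped the member is an inference from the field descriptions.

```bash
# Hypothetical helpers. Assumption: an empty argument stands for JSON null.

# Usage: actor_label TYPE ID DELETED NAME
actor_label() {
  case "$1" in
    user_actor)
      if [ "$3" = "true" ]; then
        printf 'deleted user %s\n' "$2"
      else
        # name can be null for an account that is not deleted; fall back to the ID.
        printf '%s\n' "${4:-$2}"
      fi
      ;;
    scoped_api_key_actor) printf 'API key %s\n' "$2" ;;
    *) printf 'unknown actor type: %s\n' "$1" >&2; return 1 ;;
  esac
}

# Usage: resolution_label STATUS TYPE [AMOUNT INCREASE_AMOUNT CURRENCY]
resolution_label() {
  case "$2" in
    "") printf 'unresolved (%s)\n' "$1" ;;
    decision) printf '%s by decision\n' "$1" ;;
    auto_approval)
      # Assumption: earlier limit = amount - increase_amount, and neither
      # string has leading zeros (the shell would read those as octal).
      printf 'auto-approved: %d -> %d (minor units of %s)\n' \
        "$(( $3 - $4 ))" "$3" "$5"
      ;;
    *) printf 'unknown resolution type: %s\n' "$2" >&2; return 1 ;;
  esac
}

# Usage: revert_label TYPE [AMOUNT]
revert_label() {
  case "$1" in
    amount) printf 'restores per-user limit of %s\n' "$2" ;;
    inherited) printf 'removes per-user limit\n' ;;
    *) printf 'unknown revert type: %s\n' "$1" >&2; return 1 ;;
  esac
}

resolution_label approved auto_approval 60000 10000 USD
# prints: auto-approved: 50000 -> 60000 (minor units of USD)
```

Each helper returns a non-zero status for a `type` it does not recognize instead of guessing at the variant's fields.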

## Example

```bash
curl "https://api.anthropic.com/v1/organizations/spend_limit_increase_requests/$SPEND_LIMIT_INCREASE_REQUEST_ID" \
    -H 'anthropic-version: 2026-10-21' \
    -H "Authorization: Bearer $ANTHROPIC_API_KEY"
```
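
A client that needs the outcome can repeat this call until `status` is no longer `pending`. The sketch below wraps the request in a bounded polling loop. The function names, the default attempt count and delay, and the exit codes are assumptions for illustration. The `sed` extraction assumes the top-level `status` is the only key with that name, as in the schema above; a JSON parser such as `jq` is sturdier.

```bash
# Hypothetical helper: fetch one request; -f makes curl fail on HTTP errors.
fetch_request() {
  curl -sSf "https://api.anthropic.com/v1/organizations/spend_limit_increase_requests/$1" \
      -H 'anthropic-version: 2026-10-21' \
      -H "Authorization: Bearer $ANTHROPIC_API_KEY"
}

# Hypothetical helper. Assumption: "status" appears once in the response body.
extract_status() {
  sed -n 's/.*"status"[[:space:]]*:[[:space:]]*"\([a-z]*\)".*/\1/p'
}

# Usage: wait_for_resolution REQUEST_ID [ATTEMPTS] [DELAY_SECONDS]
# Returns 0 when resolved, 1 when still pending, 2 on a failed or unexpected response.
wait_for_resolution() {
  local id="$1" attempts="${2:-10}" delay="${3:-30}" # defaults are assumptions
  local i=0 body req_status
  while [ "$i" -lt "$attempts" ]; do
    body=$(fetch_request "$id") || return 2
    req_status=$(printf '%s\n' "$body" | extract_status)
    case "$req_status" in
      approved|denied) printf '%s\n' "$req_status"; return 0 ;;
      pending) ;;
      *) printf 'unexpected status: %s\n' "$req_status" >&2; return 2 ;;
    esac
    i=$((i + 1))
    # Skip the sleep after the final attempt.
    if [ "$i" -lt "$attempts" ]; then sleep "$delay"; fi
  done
  printf 'pending\n'
  return 1
}
```

For example, `wait_for_resolution "$SPEND_LIMIT_INCREASE_REQUEST_ID" 20 15` checks up to 20 times, 15 seconds apart.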

### Response (200)

```json
{
  "id": "id",
  "actor": {
    "deleted": true,
    "email_address": "email_address",
    "name": "name",
    "type": "user_actor",
    "user_id": "user_01WxYzAbCdEfGhJkMnPqRsTu"
  },
  "created_at": "2019-12-27T18:11:19.117Z",
  "period": "daily",
  "resolution": {
    "type": "decision"
  },
  "resolved_at": "2019-12-27T18:11:19.117Z",
  "resolved_by": {
    "deleted": true,
    "email_address": "email_address",
    "name": "name",
    "type": "user_actor",
    "user_id": "user_01WxYzAbCdEfGhJkMnPqRsTu"
  },
  "spend_summary": {
    "actor": {
      "deleted": true,
      "email_address": "email_address",
      "name": "name",
      "type": "user_actor",
      "user_id": "user_01WxYzAbCdEfGhJkMnPqRsTu"
    },
    "amount": "50000",
    "auto_raise": {
      "expires_at": "2019-12-27T18:11:19.117Z",
      "reverts_to": {
        "amount": "50000",
        "type": "amount"
      },
      "spend_limit_increase_request_id": "spend_limit_increase_request_id"
    },
    "currency": "USD",
    "period": "daily",
    "period_to_date_spend": "12050.5",
    "scope": {
      "type": "user",
      "user_id": "user_01WxYzAbCdEfGhJkMnPqRsTu"
    },
    "source": {
      "type": "user",
      "user_id": "user_01WxYzAbCdEfGhJkMnPqRsTu"
    },
    "spend_limit_id": "spend_limit_id"
  },
  "status": "approved",
  "type": "spend_limit_increase_request"
}
```
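
In `spend_summary`, `amount` is a whole number of minor units while `period_to_date_spend` can carry up to three decimal places. One way to compute the remaining allowance without floating-point rounding is to scale both values to thousandths of a minor unit, as in this sketch. The helper names are hypothetical, an empty string is assumed to stand in for a `null` `amount`, and clamping overspend to zero is a choice made for this example.

```bash
# Hypothetical helper: convert a decimal string such as "12050.5" to
# thousandths of a minor unit. Assumption: no leading zeros in the whole part.
to_milli() {
  local whole frac
  case "$1" in
    *.*) whole=${1%%.*}; frac=${1#*.} ;;
    *) whole=$1; frac="" ;;
  esac
  # Right-pad the fraction to exactly three digits.
  frac=$(printf '%s000' "$frac" | cut -c1-3)
  # The leading 1 keeps a fraction like "089" from being read as octal.
  echo $(( whole * 1000 + 1$frac - 1000 ))
}

# Usage: remaining_spend AMOUNT PERIOD_TO_DATE_SPEND
# Assumption: an empty AMOUNT stands for JSON null.
remaining_spend() {
  local spent left
  if [ -z "$1" ]; then
    echo "no limit for this period"
    return 0
  fi
  spent=$(to_milli "$2")
  left=$(( $1 * 1000 - spent ))
  # Report overspend as zero remaining.
  if [ "$left" -lt 0 ]; then left=0; fi
  printf '%d.%03d\n' "$((left / 1000))" "$((left % 1000))"
}

# Values from the example response above.
remaining_spend 50000 12050.5 # prints 37949.500
```

With `currency` set to `USD`, that result is in cents. Because `period_to_date_spend` also reads as `"0"` when the spend reading is temporarily unavailable, a result equal to the full `amount` does not prove the member has spent nothing.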