---
title: Get User
url: https://platform.claude.com/docs/en/api/organization/users/retrieve
---

# Get User

**GET** `/v1/organizations/users/{user_id}`

Retrieve a member of the organization by user ID.

## Path parameters

- `user_id: string`

  ID of the User to retrieve.
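
The path parameter is substituted directly into the URL, so an empty value silently changes the path being requested. A minimal sketch that guards against this follows. The helper name `user_url` is hypothetical, and it assumes user IDs contain only URL-safe characters, as the sample ID on this page does.

```bash
# Hypothetical helper: print the request URL for one user ID.
user_url() {
  # Refuse an empty ID instead of building a URL that ends in "/users/".
  if [ -z "${1:-}" ]; then
    echo "user_url: a user ID is required" >&2
    return 1
  fi
  # Assumption: the ID is URL-safe, so it is not percent-encoded here.
  printf 'https://api.anthropic.com/v1/organizations/users/%s\n' "$1"
}

user_url "user_01WxYzAbCdEfGhJkMnPqRsTu"
# prints https://api.anthropic.com/v1/organizations/users/user_01WxYzAbCdEfGhJkMnPqRsTu
```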

## Headers

- `"anthropic-version": optional string`

  The version of the Claude API you want to use.

  Read more about [versioning and our version history](https://platform.claude.com/docs/en/api/versioning?sdk=http).
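
Because the header is optional, a wrapper can send it only when the caller supplies a version. This is a minimal sketch: the function name `get_user` and its argument order are hypothetical, and it assumes `ANTHROPIC_API_KEY` is set in the environment, as in the `curl` example on this page.

```bash
# Hypothetical wrapper. Usage: get_user USER_ID [API_VERSION]
get_user() {
  local user_id="$1"
  local version="${2:-}"

  # Reuse the positional parameters as the list of curl header arguments.
  # Assumption: ANTHROPIC_API_KEY is already set in the environment.
  set -- -H "Authorization: Bearer $ANTHROPIC_API_KEY"

  # Add the optional header only when a version was given.
  if [ -n "$version" ]; then
    set -- "$@" -H "anthropic-version: $version"
  fi

  curl "https://api.anthropic.com/v1/organizations/users/$user_id" "$@"
}
```

Building the arguments with `set --` keeps each header as a single word, so the space after the colon survives quoting.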

## Returns

- `OrganizationUser object`

  - `type: "user"`

    Object type.

    For Users, this is always `"user"`.

    default: user

  - `id: string`

    ID of the User.

  - `added_at: string`

    RFC 3339 datetime string indicating when the User joined the Organization.

    format: date-time

  - `email: string`

    Email address of the User.

  - `name: string`

    Name of the User.

  - `role: OrganizationRole`

    Organization role of the User.

    - `"admin"`

    - `"billing"`

    - `"claude_code_user"`

    - `"developer"`

    - `"managed"`

    - `"membership_admin"`

    - `"owner"`

    - `"primary_owner"`

    - `"user"`
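
A script that branches on `role` may want to detect values outside the list above before acting on them. One way to do that is sketched here; the helper name `is_known_role` is hypothetical, and the accepted values are copied from the `OrganizationRole` list.

```bash
# Hypothetical helper: succeed only for the documented OrganizationRole values.
is_known_role() {
  case "${1:-}" in
    admin|billing|claude_code_user|developer|managed|membership_admin|owner|primary_owner|user)
      return 0 ;;
    *)
      # Anything else, including an empty string, is treated as unrecognized.
      return 1 ;;
  esac
}

if is_known_role "developer"; then
  echo "recognized role"   # prints "recognized role"
fi
```

Note that `"user"` is both the constant value of `type` and one possible value of `role`, so check which field is being compared.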

## Example

```bash
# Requires USER_ID and ANTHROPIC_API_KEY to be set in the environment.
curl "https://api.anthropic.com/v1/organizations/users/$USER_ID" \
    -H 'anthropic-version: 2026-10-21' \
    -H "Authorization: Bearer $ANTHROPIC_API_KEY"
```

### Response (200)

```json
{
  "id": "user_01WxYzAbCdEfGhJkMnPqRsTu",
  "added_at": "2024-10-30T23:58:27.427722Z",
  "email": "user@example.com",
  "name": "Jane Doe",
  "role": "admin",
  "type": "user"
}
```
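
To consume this response in a script, the request can be made to fail on HTTP errors and the fields extracted with `jq`. This is a sketch under stated assumptions: `jq` is installed, `ANTHROPIC_API_KEY` is set, and the function name `describe_user` and its output format are hypothetical.

```bash
# Hypothetical helper: print a one-line summary of an organization member.
describe_user() {
  local body

  # --fail makes curl exit non-zero on HTTP 4xx/5xx responses.
  # Assumption: ANTHROPIC_API_KEY is already set in the environment.
  body=$(curl --silent --show-error --fail \
    "https://api.anthropic.com/v1/organizations/users/$1" \
    -H 'anthropic-version: 2026-10-21' \
    -H "Authorization: Bearer $ANTHROPIC_API_KEY") || return 1

  # Assumption: jq is installed. -r prints raw text; -e exits non-zero
  # when select() produces nothing because the object is not a user.
  # The first 10 characters of an RFC 3339 datetime are the date part.
  printf '%s\n' "$body" | jq -er '
    select(.type == "user")
    | "\(.name) <\(.email)>: \(.role), joined \(.added_at[0:10])"'
}
```

For the sample response above, `describe_user "$USER_ID"` would print `Jane Doe <user@example.com>: admin, joined 2024-10-30`. Capturing the body before piping it keeps a failed request from being hidden by the exit status of `jq`.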