---
title: Get Workspace
url: https://platform.claude.com/docs/en/api/organization/workspaces/retrieve
---

# Get Workspace

**GET** `/v1/organizations/workspaces/{workspace_id}`

Retrieve a single Workspace by its ID.

## Path parameters

- `workspace_id: string`

  ID of the Workspace.

## Headers

- `"anthropic-version": optional string`

  The version of the Claude API you want to use.

  For details, see [versioning and version history](https://platform.claude.com/docs/en/api/versioning?sdk=http).
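
The path parameter and the optional header can be combined in a small wrapper. This is a minimal sketch: `get_workspace` is a hypothetical helper name, and it assumes the same bearer authentication as this page's `curl` example.

```bash
# Hypothetical helper: fetch one Workspace by ID.
# Usage: get_workspace WORKSPACE_ID [API_VERSION]
get_workspace() {
  workspace_id=$1
  api_version=${2:-}

  # Reuse the positional parameters as curl's argument list.
  # --fail makes curl exit non-zero on HTTP responses of 400 or above.
  # Assumption: bearer authentication with ANTHROPIC_API_KEY.
  set -- --silent --show-error --fail \
    -H "Authorization: Bearer $ANTHROPIC_API_KEY"

  # The header is optional, so send it only when a version is given.
  if [ -n "$api_version" ]; then
    set -- "$@" -H "anthropic-version: $api_version"
  fi

  curl "$@" "https://api.anthropic.com/v1/organizations/workspaces/$workspace_id"
}
```

For example, `get_workspace "$WORKSPACE_ID" 2026-10-21` pins the version, while `get_workspace "$WORKSPACE_ID"` omits the header.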

## Returns

- `Workspace object`

  - `type: "workspace"`

    Object type.

    For Workspaces, this is always `"workspace"`.

    default: workspace

  - `id: string`

    ID of the Workspace.

  - `archived_at: string or null`

    RFC 3339 datetime string indicating when the Workspace was archived, or `null` if the Workspace is not archived.

    format: date-time

  - `compartment_id: string`

    Identifier for this Workspace's encryption compartment. When you configure an
    AWS KMS customer-managed encryption key (CMEK) that isn't bound to a user
    profile, reference this value in your KMS key-policy condition so the key is
    scoped to this compartment. On GCP and Azure, Anthropic enforces the compartment
    binding automatically, so you do not need to reference this value in your key
    configuration.

    See the CMEK integration guide for the required key configuration. For
    organizations that are not on Claude Platform on AWS, that configuration
    includes a separate value used during key validation. On Claude Platform on AWS
    there is no separate validation value: your organization's own key is validated
    against this Workspace's own value when the key is attached. If the key policy
    uses the compartment condition, add this value to the policy before attaching
    the key.

  - `created_at: string`

    RFC 3339 datetime string indicating when the Workspace was created.

    format: date-time

  - `data_residency: DataResidency`

    Data residency configuration.

    - `allowed_inference_geos: array of AllowedInferenceGeo or "unrestricted"`

      Permitted inference geo values. `"unrestricted"` means all geos are allowed.

      - `Geos = array of AllowedInferenceGeo`

        - `"global"`

        - `"us"`

      - `"unrestricted"`

    - `default_inference_geo: "global" or "us"`

      Default inference geo, applied when a request does not specify one.

      - `"global"`

      - `"us"`

    - `workspace_geo: "us"`

      Geographic region for workspace data storage. Immutable after creation.

  - `display_color: string`

    Hex color code representing the Workspace in the Anthropic Console.

  - `external_key_id: string or null`

    ID of the customer-managed encryption key (CMEK) configuration used for this
    Workspace. Setting this field requires CMEK to be enabled for your
    organization. When set, data stored for this Workspace is encrypted with the
    referenced key. Create key configurations with the External Keys API.

    On Claude Platform on AWS, the value for an AWS KMS key is the key's ARN, and
    your organization's own key must be a single-Region key in the same Region as
    the Workspace. If that key is outside the Workspace's AWS account, it can be
    attached only by updating an active Workspace. On that platform the key is
    validated against this Workspace when it is attached, so a key-policy problem
    is reported as an error on the request that attaches the key.

    This field is write-once: after a key is attached to a Workspace, it cannot be
    detached or replaced. To rotate key material, rotate the underlying key in your
    cloud KMS; the `external_key_id` stays the same.

  - `name: string`

    Name of the Workspace.

  - `tags: map[string]`

    User-defined tags as string key-value pairs. Keys may not begin with `anthropic`.

  - `user_profile_id: string or null`

    ID of the user profile attached to the Workspace, or `null` if it has none. Every inference request through a Workspace that has a user profile must name that profile.
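
The two inference geo fields in `data_residency` work together: `default_inference_geo` fills in a missing geo, and `allowed_inference_geos` is either a list or the string `"unrestricted"`. The sketch below mirrors that logic on the client side. `resolve_inference_geo` is a hypothetical helper, and it assumes the caller has already flattened the list form into a space-separated string; it is not the server's implementation.

```bash
# Hypothetical helper: print the geo a request would use, or fail if not allowed.
# Usage: resolve_inference_geo ALLOWED DEFAULT [REQUESTED]
# Assumption: ALLOWED is "unrestricted" or a space-separated list such as "global us".
resolve_inference_geo() {
  allowed=$1
  # Fall back to default_inference_geo when no geo is requested.
  geo=${3:-$2}

  if [ "$allowed" = "unrestricted" ]; then
    echo "$geo"
    return 0
  fi

  # Unquoted on purpose: split the list into one geo per word.
  for candidate in $allowed; do
    if [ "$candidate" = "$geo" ]; then
      echo "$geo"
      return 0
    fi
  done

  echo "inference geo not allowed: $geo" >&2
  return 1
}

resolve_inference_geo unrestricted global   # prints "global"
resolve_inference_geo "global us" global us # prints "us"
```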

## Example

```bash
curl "https://api.anthropic.com/v1/organizations/workspaces/$WORKSPACE_ID" \
    -H 'anthropic-version: 2026-10-21' \
    -H "Authorization: Bearer $ANTHROPIC_API_KEY"
```

### Response (200)

```json
{
  "id": "wrkspc_01AbCdEfGhJkLmNpQrStUvWx",
  "archived_at": "2024-11-01T23:59:27.427722Z",
  "compartment_id": "f8a7b6c5-4d3e-4f1a-8b9c-0d1e2f3a4b5c",
  "created_at": "2024-10-30T23:58:27.427722Z",
  "data_residency": {
    "allowed_inference_geos": "unrestricted",
    "default_inference_geo": "global",
    "workspace_geo": "us"
  },
  "display_color": "#6C5BB9",
  "external_key_id": "ekey_01SDCCSbTxrXDpWc1phhtcfK",
  "name": "Workspace Name",
  "tags": {
    "env": "prod",
    "team": "platform"
  },
  "type": "workspace",
  "user_profile_id": "uprof_01SDCCSbTxrXDpWc1phhtcfK"
}
```
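
Because `archived_at` is `null` for a Workspace that is not archived, a script can use it to tell the two states apart. A minimal sketch follows, in which `workspace_state` and its output labels are hypothetical; it matches the field with `grep` rather than a JSON parser and assumes the key and its value appear on the same line.

```bash
# Hypothetical helper: read a Workspace response on stdin and print its state.
# Assumption: "archived_at" and its value are on the same line of the body.
workspace_state() {
  body=$(cat)

  if printf '%s\n' "$body" | grep -Eq '"archived_at"[[:space:]]*:[[:space:]]*null'; then
    echo "active"
  elif printf '%s\n' "$body" | grep -Eq '"archived_at"[[:space:]]*:[[:space:]]*"'; then
    echo "archived"
  else
    # The field is missing, so the input is probably not a Workspace object.
    echo "unknown"
  fi
}

echo '{"archived_at": "2024-11-01T23:59:27.427722Z"}' | workspace_state # prints "archived"
echo '{"archived_at": null}' | workspace_state                          # prints "active"
```

For anything beyond a single-field check, a real JSON parser such as `jq` is the safer choice.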

## Example (Claude Platform on AWS)

```bash
curl "https://aws-external-anthropic.$AWS_REGION.api.aws/v1/organizations/workspaces/$WORKSPACE_ID" \
    -H 'anthropic-version: 2026-10-21' \
    --aws-sigv4 "aws:amz:$AWS_REGION:aws-external-anthropic" \
    --user "$AWS_ACCESS_KEY_ID:$AWS_SECRET_ACCESS_KEY" \
    -H "x-amz-security-token: $AWS_SESSION_TOKEN" \
    -H "anthropic-workspace-id: $ANTHROPIC_AWS_WORKSPACE_ID"
```

## Example (Google Cloud, Anthropic managed)

```bash
curl "https://claude.googleapis.com/v1/projects/$ANTHROPIC_GOOGLE_CLOUD_PROJECT/locations/global/claudeOrganization/invoke/v1/organizations/workspaces/$WORKSPACE_ID" \
    -H 'anthropic-version: 2026-10-21' \
    -H "Authorization: Bearer $(gcloud auth application-default print-access-token)"
```
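
All three request URLs on this page end in the same `/v1/organizations/workspaces/{workspace_id}` path and differ only in the prefix. A minimal sketch of selecting the prefix follows; the helper name `workspace_url` and the platform labels `anthropic`, `aws`, and `gcp` are hypothetical, and authentication still differs per platform.

```bash
# Hypothetical helper: print the request URL for a platform and Workspace ID.
# Usage: workspace_url PLATFORM WORKSPACE_ID
# Assumption: PLATFORM is one of the illustrative labels anthropic, aws, gcp.
workspace_url() {
  case $1 in
    anthropic)
      base="https://api.anthropic.com" ;;
    aws)
      base="https://aws-external-anthropic.$AWS_REGION.api.aws" ;;
    gcp)
      base="https://claude.googleapis.com/v1/projects/$ANTHROPIC_GOOGLE_CLOUD_PROJECT/locations/global/claudeOrganization/invoke" ;;
    *)
      echo "unknown platform: $1" >&2
      return 1 ;;
  esac

  # The resource path is the same on every platform.
  echo "$base/v1/organizations/workspaces/$2"
}

workspace_url anthropic wrkspc_01AbCdEfGhJkLmNpQrStUvWx
```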