---
title: Get Workspace Member
url: https://platform.claude.com/docs/en/api/organization/workspaces/members/retrieve
---

# Get Workspace Member

**GET** `/v1/organizations/workspaces/{workspace_id}/members/{user_id}`

Retrieves a single Workspace Member, including that User's role in the Workspace.

## Path parameters

- `workspace_id: string`

  ID of the Workspace.

- `user_id: string`

  ID of the User.
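
The sketch below shows how the two path parameters slot into the request URL. The `member_url` function is a hypothetical helper, not part of the API. It assumes the IDs contain only URL-safe characters, as the sample IDs on this page do, so it does not percent-encode them.

```bash
# Hypothetical helper: prints the request URL for one Workspace Member.
# Assumption: IDs are URL-safe, so no percent-encoding is applied.
member_url() {
  # Fail with an error message if either ID is missing or empty.
  local workspace_id="${1:?workspace_id is required}"
  local user_id="${2:?user_id is required}"
  printf 'https://api.anthropic.com/v1/organizations/workspaces/%s/members/%s\n' \
    "$workspace_id" "$user_id"
}

# Build the URL for the sample Workspace and User IDs.
member_url wrkspc_01AbCdEfGhJkLmNpQrStUvWx user_01WxYzAbCdEfGhJkMnPqRsTu
```

Rejecting empty IDs up front avoids sending a request to a path with a missing segment.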

## Headers

- `"anthropic-version": optional string`

  The version of the Claude API you want to use.

  For details on versioning and the version history, see the [versioning documentation](https://platform.claude.com/docs/en/api/versioning?sdk=http).
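
Because `anthropic-version` is optional, a script can send it only when a version is pinned. The following is a minimal sketch: `request_headers` is a hypothetical helper, `example-key` is a placeholder, and the `Authorization` format and version value are taken from the curl example on this page.

```bash
# Hypothetical helper: prints one request header per line.
# $1 is the API key (required); $2 is the API version (optional).
request_headers() {
  local api_key="${1:?api key is required}"
  local version="${2:-}"
  printf 'Authorization: Bearer %s\n' "$api_key"
  # Emit the version header only when a version was supplied.
  if [ -n "$version" ]; then
    printf 'anthropic-version: %s\n' "$version"
  fi
}

# "example-key" is a placeholder, not a real credential.
request_headers example-key 2026-10-21
```

With curl 7.55.0 or later, the output can be piped to `curl -H @-`, which reads headers from standard input.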

## Returns

- `WorkspaceMember object`

  - `type: "workspace_member"`

    Object type.

    For Workspace Members, this is always `"workspace_member"`.

    Default: `"workspace_member"`

  - `user_id: string`

    ID of the User.

  - `workspace_id: string`

    ID of the Workspace.

  - `workspace_role: WorkspaceRole`

    Role of the Workspace Member. One of the following values:

    - `"workspace_admin"`

    - `"workspace_billing"`

    - `"workspace_developer"`

    - `"workspace_restricted_developer"`

    - `"workspace_user"`

## Example

```bash
# Requires WORKSPACE_ID, USER_ID, and ANTHROPIC_API_KEY to be set in the environment.
curl "https://api.anthropic.com/v1/organizations/workspaces/$WORKSPACE_ID/members/$USER_ID" \
    -H 'anthropic-version: 2026-10-21' \
    -H "Authorization: Bearer $ANTHROPIC_API_KEY"
```

### Response (200)

```json
{
  "type": "workspace_member",
  "user_id": "user_01WxYzAbCdEfGhJkMnPqRsTu",
  "workspace_id": "wrkspc_01AbCdEfGhJkLmNpQrStUvWx",
  "workspace_role": "workspace_admin"
}
```
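
To act on the result, a script can read `workspace_role` from the response body. The sketch below runs against the sample response rather than a live call. `member_role` is a hypothetical helper, and it assumes the body is a flat object with unescaped string values, like the one shown above.

```bash
# Hypothetical helper: reads a response body on stdin and prints workspace_role.
# Assumption: flat JSON object whose string values contain no escaped quotes.
member_role() {
  sed -n 's/.*"workspace_role"[[:space:]]*:[[:space:]]*"\([^"]*\)".*/\1/p'
}

# Sample 200 response body, used in place of a live request.
response='{
  "type": "workspace_member",
  "user_id": "user_01WxYzAbCdEfGhJkMnPqRsTu",
  "workspace_id": "wrkspc_01AbCdEfGhJkLmNpQrStUvWx",
  "workspace_role": "workspace_admin"
}'

role="$(printf '%s\n' "$response" | member_role)"
echo "$role"  # prints workspace_admin
```

Where a JSON parser is available, `jq -r '.workspace_role'` is a more robust way to read the same field.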