---
title: Increase Requests
url: https://platform.claude.com/docs/en/api/organization/spend_limits/increase_requests
---

# Increase Requests

## List Spend Limit Increase Requests

**GET** `/v1/organizations/spend_limit_increase_requests`

List spend limit increase requests, most recent first.

Pending requests include a live `spend_summary` for the requester.
Requests whose requester is no longer a member are excluded.

### Query parameters

- `"actor_ids[]": optional array of string`

  Filter by requester, as `user_...` tagged IDs.

- `limit: optional number`

  Maximum number of requests to return per page.

  default: 20, minimum: 1, maximum: 1000

- `page: optional string`

  Opaque cursor from a previous response's `next_page`.

- `"status[]": optional array of SpendLimitIncreaseRequestStatus`

  Filter by status. Omit to return all.

  - `"approved"`

  - `"denied"`

  - `"pending"`
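The filters above can be combined in one call. This is a minimal sketch that lists one requester's pending requests; the helper name `list_pending_for` is hypothetical, and it assumes the bracketed names (`status[]`, `actor_ids[]`) are sent literally as query keys.

```bash
# Hypothetical helper: list pending requests from one requester.
# Usage: list_pending_for <user_id>
list_pending_for() {
  # -G puts the data in the query string; -g turns off curl's URL globbing of [].
  # Assumption: the server reads `status[]` and `actor_ids[]` as literal keys.
  curl -sS -g -G https://api.anthropic.com/v1/organizations/spend_limit_increase_requests \
      --data-urlencode 'status[]=pending' \
      --data-urlencode "actor_ids[]=$1" \
      --data-urlencode 'limit=100' \
      -H 'anthropic-version: 2026-10-21' \
      -H "Authorization: Bearer $ANTHROPIC_API_KEY"
}
```

To filter on several values, repeating the key (one `--data-urlencode` per value) is the usual convention for bracketed array parameters and is assumed to apply here.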

### Headers

- `"anthropic-version": optional string`

  The version of the Claude API you want to use.

  Read more about [versioning and our version history](https://platform.claude.com/docs/en/api/versioning?sdk=http).

### Returns

- `data: array of SpendLimitIncreaseRequest`

  - `type: "spend_limit_increase_request"`

    default: spend_limit_increase_request

  - `id: string`

  - `actor: SpendLimitIncreaseRequestActor`

    Who submitted the increase request.

    - `SpendLimitUserActor object`

      A user within the organization. `name` and `email_address` are
      null when the underlying account is unavailable or has been deleted;
      `deleted` is true only for deleted accounts.

      - `type: "user_actor"`

        Actor type. Always `user_actor`.

        default: user_actor

      - `deleted: boolean`

        True only when the underlying account has been deleted.

        default: false

      - `email_address: string or null`

        The user's email address. Null when the account is unavailable or has been deleted.

      - `name: string or null`

        The user's current display name. Null when the account is unavailable, has been deleted, or has no name set.

      - `user_id: string`

        Tagged ID of the user.

    - `SpendLimitScopedAPIKeyActor object`

      A scoped Admin API key acting on behalf of the organization.

      - `type: "scoped_api_key_actor"`

        default: scoped_api_key_actor

      - `scoped_api_key_id: string`

  - `created_at: string`

    format: date-time

  - `period: SpendLimitPeriod`

    - `"daily"`

    - `"monthly"`

    - `"weekly"`

  - `resolution: SpendLimitIncreaseRequestResolution or null`

    How the request was resolved, or `null` while it is pending.

    - `SpendLimitIncreaseRequestDecisionResolution object`

      The request was resolved in some way other than automatic approval: an
      approve or deny call to this API, an admin's action in claude.ai, or an
      action by Anthropic.

      - `type: "decision"`

        Always `decision` for this variant.

        default: decision

    - `SpendLimitIncreaseRequestAutoApprovalResolution object`

      The request was approved automatically under the organization's
      auto-approval setting. The member's per-user limit for the request's
      `period` was raised by a fixed amount for the rest of that period. While
      the raise is in place, that limit's `auto_raise` field says when it
      expires.

      - `type: "auto_approval"`

        Always `auto_approval` for this variant.

        default: auto_approval

      - `amount: string`

        The per-user limit the approval set, as a non-negative integer decimal string in the minor unit of `currency`.

      - `currency: string`

        ISO 4217 code of the currency of `amount` and `increase_amount`.

      - `increase_amount: string`

        The amount the approval added to the limit that blocked the member, as a non-negative integer decimal string in the minor unit of `currency`.

  - `resolved_at: string or null`

    format: date-time

  - `resolved_by: SpendLimitIncreaseRequestResolvedBy or null`

    Who approved or denied the increase request.

    - `SpendLimitUserActor object`

      A user within the organization. `name` and `email_address` are
      null when the underlying account is unavailable or has been deleted;
      `deleted` is true only for deleted accounts.

    - `SpendLimitScopedAPIKeyActor object`

      A scoped Admin API key acting on behalf of the organization.

  - `spend_summary: SpendSummary or null`

    Per-member effective-limit report row (`GET /spend_limits/effective`).

    - `actor: SpendLimitUserActor or SpendLimitScopedAPIKeyActor`

      - `SpendLimitUserActor object`

        A user within the organization. `name` and `email_address` are
        null when the underlying account is unavailable or has been deleted;
        `deleted` is true only for deleted accounts.

      - `SpendLimitScopedAPIKeyActor object`

        A scoped Admin API key acting on behalf of the organization.

    - `amount: string or null`

      Effective limit amount as a non-negative integer decimal string in the minor unit of `currency` (cents for USD). `null` means no limit applies for this row's `period`. Each period resolves independently, so another period may still cap this member.

    - `auto_raise: SpendLimitAutoRaise or null`

      The `auto_raise` of the limit that `spend_limit_id` identifies: `null` unless `source` is the member's own per-user limit (type `user`) and that limit has an automatic raise.

      - `expires_at: string`

        RFC 3339 datetime at which the raise expires: the start of the limit's next period. The limit keeps the raised amount until Anthropic reverts it some time later, so this timestamp can be in the past.

        format: date-time

      - `reverts_to: SpendLimitAutoRaiseRevertsTo`

        What the revert does: restore the member's earlier per-user amount, or remove this limit so an inherited one applies again.

        - `SpendLimitAutoRaiseRevertsToAmount object`

          The member had a per-user limit before the raise. The revert restores
          this amount.

          - `type: "amount"`

            Always `amount` for this variant.

            default: amount

          - `amount: string`

            The per-user limit the member had before the raise, as a non-negative integer decimal string in the minor unit of the limit's `currency`.

        - `SpendLimitAutoRaiseRevertsToInherited object`

          The member had no per-user limit for this period before the raise. The
          revert removes this limit, and any inherited limit applies again.

          - `type: "inherited"`

            Always `inherited` for this variant.

            default: inherited

      - `spend_limit_increase_request_id: string`

        Tagged ID (`slir_...`) of the spend limit increase request whose automatic approval set this limit.

    - `currency: string`

      ISO 4217 code of the organization's billing currency; the unit for `amount` and `period_to_date_spend`.

    - `period: SpendLimitPeriod`

      Period this row's effective limit and spend are reported for.

    - `period_to_date_spend: string`

      The member's spend so far in the current period, as a non-negative decimal string in the minor unit of `currency` (cents for USD). Because metered usage is not rounded to whole cents, the value may carry fractional minor units up to three decimal places (e.g. `"12050.5"`). Reads as `"0"` when the spend reading is temporarily unavailable.

    - `scope: SpendLimitUserScope or SpendLimitSeatTierScope or SpendLimitRBACGroupScope or 4 more`

      - `SpendLimitUserScope object`

        Scope selecting a single member of the organization.

        - `type: "user"`

          Scope type. Always `user` for this scope.

          default: user

        - `user_id: string`

          Tagged ID of the member the spend limit applies to.

      - `SpendLimitSeatTierScope object`

        - `type: "seat_tier"`

          default: seat_tier

        - `seat_tier: string`

      - `SpendLimitRBACGroupScope object`

        - `type: "rbac_group"`

          default: rbac_group

        - `rbac_group_id: string`

      - `SpendLimitOrganizationServiceScope object`

        - `type: "organization_service"`

          default: organization_service

        - `service: string`

      - `SpendLimitOrganizationScope object`

        - `type: "organization"`

          default: organization

      - `SpendLimitWorkspaceScope object`

        Scope selecting one workspace of a Claude Console organization.

        - `type: "workspace"`

          Scope type. Always `workspace` for this scope.

          default: workspace

        - `workspace_id: string`

          Tagged ID of the workspace the spend limit applies to.

      - `SpendLimitUsageTierScope object`

        Scope of the monthly spend cap Anthropic sets for a Claude Console
        organization from its usage tier, or a higher cap Anthropic granted the
        organization. Read-only; its `created_at` and `updated_at` are the
        organization's creation time, so `amount` can change while `updated_at` stays
        the same.

        - `type: "usage_tier"`

          Scope type. Always `usage_tier` for this scope.

          default: usage_tier

    - `source: SpendLimitUserScope or SpendLimitSeatTierScope or SpendLimitRBACGroupScope or 4 more`

      - `SpendLimitUserScope object`

        Scope selecting a single member of the organization.

      - `SpendLimitSeatTierScope object`

      - `SpendLimitRBACGroupScope object`

      - `SpendLimitOrganizationServiceScope object`

      - `SpendLimitOrganizationScope object`

      - `SpendLimitWorkspaceScope object`

        Scope selecting one workspace of a Claude Console organization.

      - `SpendLimitUsageTierScope object`

        Scope of the monthly spend cap Anthropic sets for a Claude Console
        organization from its usage tier, or a higher cap Anthropic granted the
        organization. Read-only; its `created_at` and `updated_at` are the
        organization's creation time, so `amount` can change while `updated_at` stays
        the same.

    - `spend_limit_id: string`

  - `status: SpendLimitIncreaseRequestStatus`

    - `"approved"`

    - `"denied"`

    - `"pending"`

- `next_page: string or null`

  Opaque cursor to pass as the `page` query parameter on the next request.
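One way to walk every page is to feed each response's `next_page` back in as `page`. The sketch below assumes `jq` is installed and that a `null` `next_page` marks the last page; the helper name `list_all_request_ids` is hypothetical.

```bash
# Hypothetical helper: print the ID of every increase request, one per line.
list_all_request_ids() {
  page=''
  while :; do
    # Build the query arguments; add the cursor only after the first page.
    set -- --data-urlencode 'limit=1000'
    if [ -n "$page" ]; then
      set -- "$@" --data-urlencode "page=$page"
    fi

    # -f makes curl exit non-zero on an HTTP error, which stops the loop.
    body=$(curl -fsS -G https://api.anthropic.com/v1/organizations/spend_limit_increase_requests \
        "$@" \
        -H 'anthropic-version: 2026-10-21' \
        -H "Authorization: Bearer $ANTHROPIC_API_KEY") || return 1

    printf '%s\n' "$body" | jq -r '.data[].id'

    # Assumption: a null next_page means there are no more pages.
    page=$(printf '%s\n' "$body" | jq -r '.next_page // empty')
    [ -n "$page" ] || break
  done
}
```

The cursor is opaque, so the sketch passes it back unchanged and lets curl URL-encode it.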

### Example

```bash
curl https://api.anthropic.com/v1/organizations/spend_limit_increase_requests \
    -H 'anthropic-version: 2026-10-21' \
    -H "Authorization: Bearer $ANTHROPIC_API_KEY"
```

#### Response (200)

```json
{
  "data": [
    {
      "id": "id",
      "actor": {
        "deleted": true,
        "email_address": "email_address",
        "name": "name",
        "type": "user_actor",
        "user_id": "user_01WxYzAbCdEfGhJkMnPqRsTu"
      },
      "created_at": "2019-12-27T18:11:19.117Z",
      "period": "daily",
      "resolution": {
        "type": "decision"
      },
      "resolved_at": "2019-12-27T18:11:19.117Z",
      "resolved_by": {
        "deleted": true,
        "email_address": "email_address",
        "name": "name",
        "type": "user_actor",
        "user_id": "user_01WxYzAbCdEfGhJkMnPqRsTu"
      },
      "spend_summary": {
        "actor": {
          "deleted": true,
          "email_address": "email_address",
          "name": "name",
          "type": "user_actor",
          "user_id": "user_01WxYzAbCdEfGhJkMnPqRsTu"
        },
        "amount": "50000",
        "auto_raise": {
          "expires_at": "2019-12-27T18:11:19.117Z",
          "reverts_to": {
            "amount": "50000",
            "type": "amount"
          },
          "spend_limit_increase_request_id": "spend_limit_increase_request_id"
        },
        "currency": "USD",
        "period": "daily",
        "period_to_date_spend": "12050.5",
        "scope": {
          "type": "user",
          "user_id": "user_01WxYzAbCdEfGhJkMnPqRsTu"
        },
        "source": {
          "type": "user",
          "user_id": "user_01WxYzAbCdEfGhJkMnPqRsTu"
        },
        "spend_limit_id": "spend_limit_id"
      },
      "status": "approved",
      "type": "spend_limit_increase_request"
    }
  ],
  "next_page": "next_page"
}
```
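`resolution` is either `null` or one of two variants distinguished by `type`, and a `decision` carries no outcome of its own, so the outcome has to come from `status`. A minimal sketch of that branching, assuming `jq` is installed; the helper name `describe_resolutions` and its output wording are hypothetical.

```bash
# Hypothetical helper: read a list response on stdin and print one line per request.
describe_resolutions() {
  jq -r '.data[] | "\(.id) " + (
    if .resolution == null then
      "pending"
    elif .resolution.type == "auto_approval" then
      "auto-approved +\(.resolution.increase_amount) \(.resolution.currency) minor units"
    else
      # A "decision" resolution has only a type, so report the request status.
      .status
    end)'
}
```

Piping the sample response above through this helper prints `id approved`.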

## Get Spend Limit Increase Request

**GET** `/v1/organizations/spend_limit_increase_requests/{spend_limit_increase_request_id}`

Retrieve a spend limit increase request.

While the request is `pending`, the response includes a live `spend_summary`
for the requester, reported for the request's period.

### Path parameters

- `spend_limit_increase_request_id: string`

  ID of the spend limit increase request.

### Headers

- `"anthropic-version": optional string`

  The version of the Claude API you want to use.

  Read more about [versioning and our version history](https://platform.claude.com/docs/en/api/versioning?sdk=http).

### Returns

- `SpendLimitIncreaseRequest object`

  - `type: "spend_limit_increase_request"`

    default: spend_limit_increase_request

  - `id: string`

  - `actor: SpendLimitIncreaseRequestActor`

    Who submitted the increase request.

    - `SpendLimitUserActor object`

      A user within the organization. `name` and `email_address` are
      null when the underlying account is unavailable or has been deleted;
      `deleted` is true only for deleted accounts.

      - `type: "user_actor"`

        Actor type. Always `user_actor`.

        default: user_actor

      - `deleted: boolean`

        True only when the underlying account has been deleted.

        default: false

      - `email_address: string or null`

        The user's email address. Null when the account is unavailable or has been deleted.

      - `name: string or null`

        The user's current display name. Null when the account is unavailable, has been deleted, or has no name set.

      - `user_id: string`

        Tagged ID of the user.

    - `SpendLimitScopedAPIKeyActor object`

      A scoped Admin API key acting on behalf of the organization.

      - `type: "scoped_api_key_actor"`

        default: scoped_api_key_actor

      - `scoped_api_key_id: string`

  - `created_at: string`

    format: date-time

  - `period: SpendLimitPeriod`

    - `"daily"`

    - `"monthly"`

    - `"weekly"`

  - `resolution: SpendLimitIncreaseRequestResolution or null`

    How the request was resolved, or `null` while it is pending.

    - `SpendLimitIncreaseRequestDecisionResolution object`

      The request was resolved in some way other than automatic approval: an
      approve or deny call to this API, an admin's action in claude.ai, or an
      action by Anthropic.

      - `type: "decision"`

        Always `decision` for this variant.

        default: decision

    - `SpendLimitIncreaseRequestAutoApprovalResolution object`

      The request was approved automatically under the organization's
      auto-approval setting. The member's per-user limit for the request's
      `period` was raised by a fixed amount for the rest of that period. While
      the raise is in place, that limit's `auto_raise` field says when it
      expires.

      - `type: "auto_approval"`

        Always `auto_approval` for this variant.

        default: auto_approval

      - `amount: string`

        The per-user limit the approval set, as a non-negative integer decimal string in the minor unit of `currency`.

      - `currency: string`

        ISO 4217 code of the currency of `amount` and `increase_amount`.

      - `increase_amount: string`

        The amount the approval added to the limit that blocked the member, as a non-negative integer decimal string in the minor unit of `currency`.

  - `resolved_at: string or null`

    format: date-time

  - `resolved_by: SpendLimitIncreaseRequestResolvedBy or null`

    Who approved or denied the increase request.

    - `SpendLimitUserActor object`

      A user within the organization. `name` and `email_address` are
      null when the underlying account is unavailable or has been deleted;
      `deleted` is true only for deleted accounts.

    - `SpendLimitScopedAPIKeyActor object`

      A scoped Admin API key acting on behalf of the organization.

  - `spend_summary: SpendSummary or null`

    Per-member effective-limit report row (`GET /spend_limits/effective`).

    - `actor: SpendLimitUserActor or SpendLimitScopedAPIKeyActor`

      - `SpendLimitUserActor object`

        A user within the organization. `name` and `email_address` are
        null when the underlying account is unavailable or has been deleted;
        `deleted` is true only for deleted accounts.

      - `SpendLimitScopedAPIKeyActor object`

        A scoped Admin API key acting on behalf of the organization.

    - `amount: string or null`

      Effective limit amount as a non-negative integer decimal string in the minor unit of `currency` (cents for USD). `null` means no limit applies for this row's `period`. Each period resolves independently, so another period may still cap this member.

    - `auto_raise: SpendLimitAutoRaise or null`

      The `auto_raise` of the limit that `spend_limit_id` identifies: `null` unless `source` is the member's own per-user limit (type `user`) and that limit has an automatic raise.

      - `expires_at: string`

        RFC 3339 datetime at which the raise expires: the start of the limit's next period. The limit keeps the raised amount until Anthropic reverts it some time later, so this timestamp can be in the past.

        format: date-time

      - `reverts_to: SpendLimitAutoRaiseRevertsTo`

        What the revert does: restore the member's earlier per-user amount, or remove this limit so an inherited one applies again.

        - `SpendLimitAutoRaiseRevertsToAmount object`

          The member had a per-user limit before the raise. The revert restores
          this amount.

          - `type: "amount"`

            Always `amount` for this variant.

            default: amount

          - `amount: string`

            The per-user limit the member had before the raise, as a non-negative integer decimal string in the minor unit of the limit's `currency`.

        - `SpendLimitAutoRaiseRevertsToInherited object`

          The member had no per-user limit for this period before the raise. The
          revert removes this limit, and any inherited limit applies again.

          - `type: "inherited"`

            Always `inherited` for this variant.

            default: inherited

      - `spend_limit_increase_request_id: string`

        Tagged ID (`slir_...`) of the spend limit increase request whose automatic approval set this limit.

    - `currency: string`

      ISO 4217 code of the organization's billing currency; the unit for `amount` and `period_to_date_spend`.

    - `period: SpendLimitPeriod`

      Period this row's effective limit and spend are reported for.

    - `period_to_date_spend: string`

      The member's spend so far in the current period, as a non-negative decimal string in the minor unit of `currency` (cents for USD). Because metered usage is not rounded to whole cents, the value may carry fractional minor units up to three decimal places (e.g. `"12050.5"`). Reads as `"0"` when the spend reading is temporarily unavailable.

    - `scope: SpendLimitUserScope or SpendLimitSeatTierScope or SpendLimitRBACGroupScope or 4 more`

      - `SpendLimitUserScope object`

        Scope selecting a single member of the organization.

        - `type: "user"`

          Scope type. Always `user` for this scope.

          default: user

        - `user_id: string`

          Tagged ID of the member the spend limit applies to.

      - `SpendLimitSeatTierScope object`

        - `type: "seat_tier"`

          default: seat_tier

        - `seat_tier: string`

      - `SpendLimitRBACGroupScope object`

        - `type: "rbac_group"`

          default: rbac_group

        - `rbac_group_id: string`

      - `SpendLimitOrganizationServiceScope object`

        - `type: "organization_service"`

          default: organization_service

        - `service: string`

      - `SpendLimitOrganizationScope object`

        - `type: "organization"`

          default: organization

      - `SpendLimitWorkspaceScope object`

        Scope selecting one workspace of a Claude Console organization.

        - `type: "workspace"`

          Scope type. Always `workspace` for this scope.

          default: workspace

        - `workspace_id: string`

          Tagged ID of the workspace the spend limit applies to.

      - `SpendLimitUsageTierScope object`

        Scope of the monthly spend cap Anthropic sets for a Claude Console
        organization from its usage tier, or a higher cap Anthropic granted the
        organization. Read-only; its `created_at` and `updated_at` are the
        organization's creation time, so `amount` can change while `updated_at` stays
        the same.

        - `type: "usage_tier"`

          Scope type. Always `usage_tier` for this scope.

          default: usage_tier

    - `source: SpendLimitUserScope or SpendLimitSeatTierScope or SpendLimitRBACGroupScope or 4 more`

      - `SpendLimitUserScope object`

        Scope selecting a single member of the organization.

      - `SpendLimitSeatTierScope object`

      - `SpendLimitRBACGroupScope object`

      - `SpendLimitOrganizationServiceScope object`

      - `SpendLimitOrganizationScope object`

      - `SpendLimitWorkspaceScope object`

        Scope selecting one workspace of a Claude Console organization.

      - `SpendLimitUsageTierScope object`

        Scope of the monthly spend cap Anthropic sets for a Claude Console
        organization from its usage tier, or a higher cap Anthropic granted the
        organization. Read-only; its `created_at` and `updated_at` are the
        organization's creation time, so `amount` can change while `updated_at` stays
        the same.

    - `spend_limit_id: string`

  - `status: SpendLimitIncreaseRequestStatus`

    - `"approved"`

    - `"denied"`

    - `"pending"`
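In `spend_summary`, `amount` is an integer string or `null`, while `period_to_date_spend` may be fractional, so shell integer arithmetic cannot subtract one from the other. A minimal sketch of the remaining budget for the row's period, using `awk`; the helper name `remaining_minor_units` is hypothetical, and it assumes a `null` `amount` is passed in as the literal word `null`.

```bash
# Hypothetical helper: remaining budget in minor units (cents for USD).
# Usage: remaining_minor_units <amount|null> <period_to_date_spend>
remaining_minor_units() {
  # Assumption: a JSON null arrives as the literal string "null".
  if [ "$1" = null ]; then
    echo 'no limit for this period'
    return 0
  fi
  # Keep three decimals to match the precision of period_to_date_spend.
  # LC_ALL=C forces "." as the decimal separator.
  LC_ALL=C awk -v limit="$1" -v spent="$2" 'BEGIN { printf "%.3f\n", limit - spent }'
}

remaining_minor_units 50000 12050.5   # prints 37949.500
```

A `period_to_date_spend` of `"0"` can also mean the reading is temporarily unavailable, in which case this result overstates the remaining budget.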

### Example

```bash
curl "https://api.anthropic.com/v1/organizations/spend_limit_increase_requests/$SPEND_LIMIT_INCREASE_REQUEST_ID" \
    -H 'anthropic-version: 2026-10-21' \
    -H "Authorization: Bearer $ANTHROPIC_API_KEY"
```

#### Response (200)

```json
{
  "id": "id",
  "actor": {
    "deleted": true,
    "email_address": "email_address",
    "name": "name",
    "type": "user_actor",
    "user_id": "user_01WxYzAbCdEfGhJkMnPqRsTu"
  },
  "created_at": "2019-12-27T18:11:19.117Z",
  "period": "daily",
  "resolution": {
    "type": "decision"
  },
  "resolved_at": "2019-12-27T18:11:19.117Z",
  "resolved_by": {
    "deleted": true,
    "email_address": "email_address",
    "name": "name",
    "type": "user_actor",
    "user_id": "user_01WxYzAbCdEfGhJkMnPqRsTu"
  },
  "spend_summary": {
    "actor": {
      "deleted": true,
      "email_address": "email_address",
      "name": "name",
      "type": "user_actor",
      "user_id": "user_01WxYzAbCdEfGhJkMnPqRsTu"
    },
    "amount": "50000",
    "auto_raise": {
      "expires_at": "2019-12-27T18:11:19.117Z",
      "reverts_to": {
        "amount": "50000",
        "type": "amount"
      },
      "spend_limit_increase_request_id": "spend_limit_increase_request_id"
    },
    "currency": "USD",
    "period": "daily",
    "period_to_date_spend": "12050.5",
    "scope": {
      "type": "user",
      "user_id": "user_01WxYzAbCdEfGhJkMnPqRsTu"
    },
    "source": {
      "type": "user",
      "user_id": "user_01WxYzAbCdEfGhJkMnPqRsTu"
    },
    "spend_limit_id": "spend_limit_id"
  },
  "status": "approved",
  "type": "spend_limit_increase_request"
}
```
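Both `spend_summary` and its `auto_raise` can be `null`, and `reverts_to` has two variants. A minimal sketch that reports what the revert will do, assuming `jq` is installed; the helper name `describe_auto_raise` and its output wording are hypothetical.

```bash
# Hypothetical helper: read a single request on stdin and describe its automatic raise.
describe_auto_raise() {
  # In jq, indexing null yields null, so a null spend_summary takes the first branch.
  jq -r '.spend_summary.auto_raise as $raise
    | if $raise == null then
        "no automatic raise reported"
      elif $raise.reverts_to.type == "amount" then
        "reverts to \($raise.reverts_to.amount) after \($raise.expires_at)"
      else
        "limit removed after \($raise.expires_at); any inherited limit applies"
      end'
}
```

The output says "after" because the revert happens some time later than `expires_at`, so a past timestamp does not mean the limit has already been reverted.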

## Approve Spend Limit Increase Request

**POST** `/v1/organizations/spend_limit_increase_requests/{spend_limit_increase_request_id}/approve`

Approve a pending spend limit increase request.

Writes a per-user spend limit at `amount` for the requester and
transitions the request to `approved`. `period` defaults to the period
the member was blocked on. Anthropic emails the requester unless
`suppress_notification` is set.

### Path parameters

- `spend_limit_increase_request_id: string`

  ID of the spend limit increase request.

### Headers

- `"anthropic-version": optional string`

  The version of the Claude API you want to use.

  Read more about [versioning and our version history](https://platform.claude.com/docs/en/api/versioning?sdk=http).

### Body parameters

- `amount: string`

  New per-user spend limit, as a non-negative integer decimal string in minor currency units (cents for USD).

- `period: optional SpendLimitPeriod or null`

  Period the new limit applies to. Defaults to the period the member was blocked on.

  - `"daily"`

  - `"monthly"`

  - `"weekly"`

- `suppress_notification: optional boolean`

  When set, Anthropic does not email the requester.
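`amount` is a string of minor units rather than a JSON number, which is easy to get wrong. A minimal sketch of an approval that validates it before sending; the helper name `approve_request` is hypothetical, and the JSON `Content-Type` header is an assumption.

```bash
# Hypothetical helper: approve a pending request without emailing the requester.
# Usage: approve_request <spend_limit_increase_request_id> <amount_in_minor_units>
approve_request() {
  # Reject anything that is not a non-negative integer, such as "500.00".
  case $2 in
    '' | *[!0-9]*)
      echo 'amount must be a non-negative integer in minor units' >&2
      return 2
      ;;
  esac

  # -d makes curl send a POST. `period` is omitted, so its default applies.
  # Assumption: the body is sent as JSON.
  curl -fsS "https://api.anthropic.com/v1/organizations/spend_limit_increase_requests/$1/approve" \
      -H 'Content-Type: application/json' \
      -H 'anthropic-version: 2026-10-21' \
      -H "Authorization: Bearer $ANTHROPIC_API_KEY" \
      -d "{\"amount\": \"$2\", \"suppress_notification\": true}"
}
```

For an organization billed in USD, `approve_request "$SPEND_LIMIT_INCREASE_REQUEST_ID" 50000` would request a limit of $500.00.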

### Returns

- `type: "spend_limit_increase_request"`

  default: spend_limit_increase_request

- `id: string`

- `actor: SpendLimitIncreaseRequestActor`

  Who submitted the increase request.

  - `SpendLimitUserActor object`

    A user within the organization. `name` and `email_address` are
    null when the underlying account is unavailable or has been deleted;
    `deleted` is true only for deleted accounts.

    - `type: "user_actor"`

      Actor type. Always `user_actor`.

      default: user_actor

    - `deleted: boolean`

      True only when the underlying account has been deleted.

      default: false

    - `email_address: string or null`

      The user's email address. Null when the account is unavailable or has been deleted.

    - `name: string or null`

      The user's current display name. Null when the account is unavailable, has been deleted, or has no name set.

    - `user_id: string`

      Tagged ID of the user.

  - `SpendLimitScopedAPIKeyActor object`

    A scoped Admin API key acting on behalf of the organization.

    - `type: "scoped_api_key_actor"`

      default: scoped_api_key_actor

    - `scoped_api_key_id: string`

- `created_at: string`

  format: date-time

- `period: SpendLimitPeriod`

  - `"daily"`

  - `"monthly"`

  - `"weekly"`

- `resolution: SpendLimitIncreaseRequestResolution or null`

  How the request was resolved, or `null` while it is pending.

  - `SpendLimitIncreaseRequestDecisionResolution object`

    The request was resolved in some way other than automatic approval: an
    approve or deny call to this API, an admin's action in claude.ai, or an
    action by Anthropic.

    - `type: "decision"`

      Always `decision` for this variant.

      default: decision

  - `SpendLimitIncreaseRequestAutoApprovalResolution object`

    The request was approved automatically under the organization's
    auto-approval setting. The member's per-user limit for the request's
    `period` was raised by a fixed amount for the rest of that period. While
    the raise is in place, that limit's `auto_raise` field says when it
    expires.

    - `type: "auto_approval"`

      Always `auto_approval` for this variant.

      default: auto_approval

    - `amount: string`

      The per-user limit the approval set, as a non-negative integer decimal string in the minor unit of `currency`.

    - `currency: string`

      ISO 4217 code of the currency of `amount` and `increase_amount`.

    - `increase_amount: string`

      The amount the approval added to the limit that blocked the member, as a non-negative integer decimal string in the minor unit of `currency`.

- `resolved_at: string or null`

  format: date-time

- `resolved_by: SpendLimitIncreaseRequestResolvedBy or null`

  Who approved or denied the increase request.

  - `SpendLimitUserActor object`

    A user within the organization. `name` and `email_address` are
    null when the underlying account is unavailable or has been deleted;
    `deleted` is true only for deleted accounts.

  - `SpendLimitScopedAPIKeyActor object`

    A scoped Admin API key acting on behalf of the organization.

- `spend_limit: SpendLimit or null`

  A configured spend limit: a cap on metered spend for one scope and period.

  - `type: "spend_limit"`

    Object type. Always `spend_limit`.

    default: spend_limit

  - `id: string`

    Unique tagged ID of the spend limit (`spl_...`).

  - `amount: string or null`

    Limit amount as a non-negative integer decimal string in the minor unit of `currency` (cents for USD): `"50000"` is $500.00. `null` means no numeric cap is configured at this scope; see the effective-limit report for whether a limit applies.

  - `auto_raise: SpendLimitAutoRaise or null`

    Read-only. The automatic raise on this limit, or `null` if it has none. Only a Claude Enterprise member's per-user limit can have one. The raise is set when the member's spend limit increase request is approved automatically, and Anthropic reverts the limit some time after the raise's `expires_at`.

    Setting the limit to a different amount before the revert, through this API or in claude.ai, ends the raise permanently: this field becomes `null` and the limit is not reverted, even if a later write sets the raised amount again. Setting the same amount leaves the raise in place, and the limit still reverts. A later period's automatic approval can start a new raise on the same limit.

    - `expires_at: string`

      RFC 3339 datetime at which the raise expires: the start of the limit's next period. The limit keeps the raised amount until Anthropic reverts it some time later, so this timestamp can be in the past.

      format: date-time

    - `reverts_to: SpendLimitAutoRaiseRevertsTo`

      What the revert does: restore the member's earlier per-user amount, or remove this limit so an inherited one applies again.

      - `SpendLimitAutoRaiseRevertsToAmount object`

        The member had a per-user limit before the raise. The revert restores
        this amount.

        - `type: "amount"`

          Always `amount` for this variant.

          default: amount

        - `amount: string`

          The per-user limit the member had before the raise, as a non-negative integer decimal string in the minor unit of the limit's `currency`.

      - `SpendLimitAutoRaiseRevertsToInherited object`

        The member had no per-user limit for this period before the raise. The
        revert removes this limit, and any inherited limit applies again.

        - `type: "inherited"`

          Always `inherited` for this variant.

          default: inherited

    - `spend_limit_increase_request_id: string`

      Tagged ID (`slir_...`) of the spend limit increase request whose automatic approval set this limit.

  - `created_at: string`

    RFC 3339 datetime at which the spend limit was created.

    format: date-time

  - `currency: string`

    ISO 4217 code of the organization's billing currency; the unit for `amount`.

  - `is_enabled: boolean`

    Read-only. `false` when extra usage is switched off for this organization (`organization` limit); `amount` is kept and applies again when it's switched back on. Always `true` for other limits.

  - `period: SpendLimitPeriod`

    Length of the window the limit resets over. `amount` caps spend within each period.

  - `scope: SpendLimitUserScope or SpendLimitSeatTierScope or SpendLimitRBACGroupScope or 4 more`

    What the limit applies to. A tagged union on `type`; each variant carries the identifier for its scope.

    - `SpendLimitUserScope object`

      Scope selecting a single member of the organization.

      - `type: "user"`

        Scope type. Always `user` for this scope.

        default: user

      - `user_id: string`

        Tagged ID of the member the spend limit applies to.

    - `SpendLimitSeatTierScope object`

      - `type: "seat_tier"`

        default: seat_tier

      - `seat_tier: string`

    - `SpendLimitRBACGroupScope object`

      - `type: "rbac_group"`

        default: rbac_group

      - `rbac_group_id: string`

    - `SpendLimitOrganizationServiceScope object`

      - `type: "organization_service"`

        default: organization_service

      - `service: string`

    - `SpendLimitOrganizationScope object`

      - `type: "organization"`

        default: organization

    - `SpendLimitWorkspaceScope object`

      Scope selecting one workspace of a Claude Console organization.

      - `type: "workspace"`

        Scope type. Always `workspace` for this scope.

        default: workspace

      - `workspace_id: string`

        Tagged ID of the workspace the spend limit applies to.

    - `SpendLimitUsageTierScope object`

      Scope of the monthly spend cap Anthropic sets for a Claude Console
      organization from its usage tier, or a higher cap Anthropic granted the
      organization. Read-only; its `created_at` and `updated_at` are the
      organization's creation time, so `amount` can change while `updated_at` stays
      the same.

      - `type: "usage_tier"`

        Scope type. Always `usage_tier` for this scope.

        default: usage_tier

  - `updated_at: string`

    RFC 3339 datetime at which the spend limit was last modified.

    format: date-time

- `spend_summary: SpendSummary or null`

  Per-member effective-limit report row (`GET /spend_limits/effective`).

  - `actor: SpendLimitUserActor or SpendLimitScopedAPIKeyActor`

    - `SpendLimitUserActor object`

      A user within the organization. `name` and `email_address` are
      null when the underlying account is unavailable or has been deleted;
      `deleted` is true only for deleted accounts.

    - `SpendLimitScopedAPIKeyActor object`

      A scoped Admin API key acting on behalf of the organization.

  - `amount: string or null`

    Effective limit amount as a non-negative integer decimal string in the minor unit of `currency` (cents for USD). `null` means no limit applies for this row's `period`. Each period resolves independently, so another period may still cap this member.

  - `auto_raise: SpendLimitAutoRaise or null`

    The `auto_raise` of the limit that `spend_limit_id` identifies: `null` unless `source` is the member's own per-user limit (type `user`) and that limit has an automatic raise.

  - `currency: string`

    ISO 4217 code of the organization's billing currency; the unit for `amount` and `period_to_date_spend`.

  - `period: SpendLimitPeriod`

    Period this row's effective limit and spend are reported for.

  - `period_to_date_spend: string`

    The member's spend so far in the current period, as a non-negative decimal string in the minor unit of `currency` (cents for USD). Metered usage is not rounded to whole cents, so the value may carry fractional minor units up to three decimal places (e.g. `"12050.5"`). Reads as `"0"` when the spend reading is temporarily unavailable.

  - `scope: SpendLimitUserScope or SpendLimitSeatTierScope or SpendLimitRBACGroupScope or 4 more`

    - `SpendLimitUserScope object`

      Scope selecting a single member of the organization.

    - `SpendLimitSeatTierScope object`

    - `SpendLimitRBACGroupScope object`

    - `SpendLimitOrganizationServiceScope object`

    - `SpendLimitOrganizationScope object`

    - `SpendLimitWorkspaceScope object`

      Scope selecting one workspace of a Claude Console organization.

    - `SpendLimitUsageTierScope object`

      Scope of the monthly spend cap Anthropic sets for a Claude Console
      organization from its usage tier, or a higher cap Anthropic granted the
      organization. Read-only; its `created_at` and `updated_at` are the
      organization's creation time, so `amount` can change while `updated_at` stays
      the same.

  - `source: SpendLimitUserScope or SpendLimitSeatTierScope or SpendLimitRBACGroupScope or 4 more`

    - `SpendLimitUserScope object`

      Scope selecting a single member of the organization.

    - `SpendLimitSeatTierScope object`

    - `SpendLimitRBACGroupScope object`

    - `SpendLimitOrganizationServiceScope object`

    - `SpendLimitOrganizationScope object`

    - `SpendLimitWorkspaceScope object`

      Scope selecting one workspace of a Claude Console organization.

    - `SpendLimitUsageTierScope object`

      Scope of the monthly spend cap Anthropic sets for a Claude Console
      organization from its usage tier, or a higher cap Anthropic granted the
      organization. Read-only; its `created_at` and `updated_at` are the
      organization's creation time, so `amount` can change while `updated_at` stays
      the same.

  - `spend_limit_id: string`

- `status: SpendLimitIncreaseRequestStatus`

  - `"approved"`

  - `"denied"`

  - `"pending"`
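
Both `amount` and `period_to_date_spend` in `spend_summary` are decimal strings in minor units, so they are best compared with exact arithmetic. The sketch below shows one way to compute the remaining headroom; the helper name `remaining_minor_units` and the clamp at zero are assumptions made for illustration.

```python
from decimal import Decimal
from typing import Optional


def remaining_minor_units(summary: dict) -> Optional[Decimal]:
    """Hypothetical helper: headroom left in this row's period, in minor units."""
    if summary["amount"] is None:
        # No limit for this period; another period may still cap the member.
        return None
    # Decimal keeps fractional minor units such as "12050.5" exact.
    remaining = Decimal(summary["amount"]) - Decimal(summary["period_to_date_spend"])
    # Assumption: clamp at zero in case spend has passed the limit.
    return max(remaining, Decimal(0))


summary = {"amount": "50000", "period_to_date_spend": "12050.5", "currency": "USD"}
left = remaining_minor_units(summary)
print(left)        # 37949.5 (cents)
print(left / 100)  # 379.495 (USD)
```

Because `period_to_date_spend` reads as `"0"` when the reading is temporarily unavailable, the result can overstate the real headroom.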

### Errors

Any method can also return the general [HTTP errors](https://platform.claude.com/docs/en/api/errors?sdk=http).

Each code below is the value of `error.details.error_code` in the response body.

- `sandbox_egress_restricted` (HTTP status 403)

  The request came from a Claude sandbox with restricted network access, which is not allowed to call this endpoint. Send it from outside the sandbox, or from a sandbox with unrestricted network access.
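
A client can tell this error apart from other 403 responses by reading `error.details.error_code`. A minimal sketch follows; the helper names are hypothetical, the sample body is trimmed to that one path, and it assumes `details` may be absent on general HTTP errors.

```python
import json
from typing import Optional


def error_code(body: str) -> Optional[str]:
    """Hypothetical helper: return error.details.error_code, or None if absent."""
    error = json.loads(body).get("error") or {}
    # Assumption: general HTTP errors may omit `details` entirely.
    details = error.get("details") or {}
    return details.get("error_code")


def is_sandbox_restricted(status: int, body: str) -> bool:
    """Hypothetical helper: True only for the 403 sandbox egress error."""
    return status == 403 and error_code(body) == "sandbox_egress_restricted"


# Trimmed sample body; a real error response may carry more fields.
sample = '{"error": {"details": {"error_code": "sandbox_egress_restricted"}}}'
print(is_sandbox_restricted(403, sample))  # True
```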

### Example

```bash
curl https://api.anthropic.com/v1/organizations/spend_limit_increase_requests/$SPEND_LIMIT_INCREASE_REQUEST_ID/approve \
    -H 'Content-Type: application/json' \
    -H 'anthropic-version: 2026-10-21' \
    -H "Authorization: Bearer $ANTHROPIC_API_KEY" \
    -d '{
          "amount": "50000",
          "period": "monthly"
        }'
```

#### Response (200)

```json
{
  "id": "id",
  "actor": {
    "deleted": true,
    "email_address": "email_address",
    "name": "name",
    "type": "user_actor",
    "user_id": "user_01WxYzAbCdEfGhJkMnPqRsTu"
  },
  "created_at": "2019-12-27T18:11:19.117Z",
  "period": "daily",
  "resolution": {
    "type": "decision"
  },
  "resolved_at": "2019-12-27T18:11:19.117Z",
  "resolved_by": {
    "deleted": true,
    "email_address": "email_address",
    "name": "name",
    "type": "user_actor",
    "user_id": "user_01WxYzAbCdEfGhJkMnPqRsTu"
  },
  "spend_limit": {
    "id": "id",
    "amount": "50000",
    "auto_raise": {
      "expires_at": "2019-12-27T18:11:19.117Z",
      "reverts_to": {
        "amount": "50000",
        "type": "amount"
      },
      "spend_limit_increase_request_id": "spend_limit_increase_request_id"
    },
    "created_at": "2019-12-27T18:11:19.117Z",
    "currency": "USD",
    "is_enabled": true,
    "period": "daily",
    "scope": {
      "type": "user",
      "user_id": "user_01WxYzAbCdEfGhJkMnPqRsTu"
    },
    "type": "spend_limit",
    "updated_at": "2019-12-27T18:11:19.117Z"
  },
  "spend_summary": {
    "actor": {
      "deleted": true,
      "email_address": "email_address",
      "name": "name",
      "type": "user_actor",
      "user_id": "user_01WxYzAbCdEfGhJkMnPqRsTu"
    },
    "amount": "50000",
    "auto_raise": {
      "expires_at": "2019-12-27T18:11:19.117Z",
      "reverts_to": {
        "amount": "50000",
        "type": "amount"
      },
      "spend_limit_increase_request_id": "spend_limit_increase_request_id"
    },
    "currency": "USD",
    "period": "daily",
    "period_to_date_spend": "12050.5",
    "scope": {
      "type": "user",
      "user_id": "user_01WxYzAbCdEfGhJkMnPqRsTu"
    },
    "source": {
      "type": "user",
      "user_id": "user_01WxYzAbCdEfGhJkMnPqRsTu"
    },
    "spend_limit_id": "spend_limit_id"
  },
  "status": "approved",
  "type": "spend_limit_increase_request"
}
```
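
The same call can be assembled with the Python standard library. This is a sketch, assuming the `amount` body parameter uses the same minor-unit string format as the response and that the currency has two decimal places; the helper names, request ID, and key are hypothetical placeholders.

```python
import json
import urllib.request
from decimal import Decimal

BASE = "https://api.anthropic.com/v1/organizations/spend_limit_increase_requests"


def to_minor_units(major: str, digits: int = 2) -> str:
    """Hypothetical helper: convert "500.00" to "50000" (digits=2 assumes USD-like currencies)."""
    minor = Decimal(major) * 10**digits
    if minor < 0 or minor != minor.to_integral_value():
        raise ValueError("amount must be a non-negative whole number of minor units")
    return str(int(minor))


def build_approve_request(request_id: str, api_key: str, amount: str, period: str):
    """Hypothetical helper: build (but do not send) the approve request."""
    return urllib.request.Request(
        f"{BASE}/{request_id}/approve",
        data=json.dumps({"amount": amount, "period": period}).encode(),
        headers={
            "Content-Type": "application/json",
            "anthropic-version": "2026-10-21",
            "Authorization": f"Bearer {api_key}",
        },
        method="POST",
    )


# Placeholder ID and key, for illustration only.
req = build_approve_request("slir_example", "sk-placeholder", to_minor_units("500.00"), "monthly")
print(req.data.decode())  # {"amount": "50000", "period": "monthly"}
```

Passing `req` to `urllib.request.urlopen` sends it.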

## Deny Spend Limit Increase Request

**POST** `/v1/organizations/spend_limit_increase_requests/{spend_limit_increase_request_id}/deny`

Deny a pending spend limit increase request.

The call is idempotent for a request that is already `denied`; denying a
request that is already `approved` returns HTTP 400. Anthropic emails the
requester unless `suppress_notification` is set.
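
These rules can be summarized as a small lookup from a request's current status to the expected result of a deny call. The table and function names below are hypothetical, and the 200 for an already `denied` request is an assumption inferred from the call being idempotent.

```python
# Hypothetical table: current status -> (expected HTTP status, status afterwards).
DENY_OUTCOMES = {
    "pending": (200, "denied"),
    "denied": (200, "denied"),      # Assumption: idempotent repeat returns 200.
    "approved": (400, "approved"),  # Rejected; the request stays approved.
}


def deny_should_succeed(status: str) -> bool:
    """Hypothetical helper: True when a deny call is expected to be accepted."""
    http_status, _ = DENY_OUTCOMES[status]
    return http_status == 200


print([s for s in DENY_OUTCOMES if deny_should_succeed(s)])  # ['pending', 'denied']
```

A request can be approved between reading its status and calling deny, so the 400 still needs handling.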

### Path parameters

- `spend_limit_increase_request_id: string`

  ID of the spend limit increase request.

### Headers

- `"anthropic-version": optional string`

  The version of the Claude API you want to use.

  Read more about versioning and our version history [here](https://platform.claude.com/docs/en/api/versioning?sdk=http).

### Body parameters

- `suppress_notification: optional boolean`

  When set, Anthropic does not email the requester about the denial.

### Returns

- `SpendLimitIncreaseRequest object`

  - `type: "spend_limit_increase_request"`

    default: spend_limit_increase_request

  - `id: string`

  - `actor: SpendLimitIncreaseRequestActor`

    Who submitted the increase request.

    - `SpendLimitUserActor object`

      A user within the organization. `name` and `email_address` are
      null when the underlying account is unavailable or has been deleted;
      `deleted` is true only for deleted accounts.

      - `type: "user_actor"`

        Actor type. Always `user_actor`.

        default: user_actor

      - `deleted: boolean`

        True only when the underlying account has been deleted.

        default: false

      - `email_address: string or null`

        The user's email address. Null when the account is unavailable or has been deleted.

      - `name: string or null`

        The user's current display name. Null when the account is unavailable, has been deleted, or has no name set.

      - `user_id: string`

        Tagged ID of the user.

    - `SpendLimitScopedAPIKeyActor object`

      A scoped Admin API key acting on behalf of the organization.

      - `type: "scoped_api_key_actor"`

        default: scoped_api_key_actor

      - `scoped_api_key_id: string`

  - `created_at: string`

    format: date-time

  - `period: SpendLimitPeriod`

    - `"daily"`

    - `"monthly"`

    - `"weekly"`

  - `resolution: SpendLimitIncreaseRequestResolution or null`

    How the request was resolved, or `null` while it is pending.

    - `SpendLimitIncreaseRequestDecisionResolution object`

      The request was resolved in some way other than automatic approval: an
      approve or deny call to this API, an admin's action in claude.ai, or an
      action by Anthropic.

      - `type: "decision"`

        Always `decision` for this variant.

        default: decision

    - `SpendLimitIncreaseRequestAutoApprovalResolution object`

      The request was approved automatically under the organization's
      auto-approval setting. The member's per-user limit for the request's
      `period` was raised by a fixed amount for the rest of that period. While
      the raise is in place, that limit's `auto_raise` field says when it
      expires.

      - `type: "auto_approval"`

        Always `auto_approval` for this variant.

        default: auto_approval

      - `amount: string`

        The per-user limit the approval set, as a non-negative integer decimal string in the minor unit of `currency`.

      - `currency: string`

        ISO 4217 code of the currency of `amount` and `increase_amount`.

      - `increase_amount: string`

        The amount the approval added to the limit that blocked the member, as a non-negative integer decimal string in the minor unit of `currency`.

  - `resolved_at: string or null`

    format: date-time

  - `resolved_by: SpendLimitIncreaseRequestResolvedBy or null`

    Who approved or denied the increase request.

    - `SpendLimitUserActor object`

      A user within the organization. `name` and `email_address` are
      null when the underlying account is unavailable or has been deleted;
      `deleted` is true only for deleted accounts.

    - `SpendLimitScopedAPIKeyActor object`

      A scoped Admin API key acting on behalf of the organization.

  - `spend_summary: SpendSummary or null`

    Per-member effective-limit report row (`GET /spend_limits/effective`).

    - `actor: SpendLimitUserActor or SpendLimitScopedAPIKeyActor`

      - `SpendLimitUserActor object`

        A user within the organization. `name` and `email_address` are
        null when the underlying account is unavailable or has been deleted;
        `deleted` is true only for deleted accounts.

      - `SpendLimitScopedAPIKeyActor object`

        A scoped Admin API key acting on behalf of the organization.

    - `amount: string or null`

      Effective limit amount as a non-negative integer decimal string in the minor unit of `currency` (cents for USD). `null` means no limit applies for this row's `period`. Each period resolves independently, so another period may still cap this member.

    - `auto_raise: SpendLimitAutoRaise or null`

      The `auto_raise` of the limit that `spend_limit_id` identifies: `null` unless `source` is the member's own per-user limit (type `user`) and that limit has an automatic raise.

      - `expires_at: string`

        RFC 3339 datetime at which the raise expires: the start of the limit's next period. The limit keeps the raised amount until Anthropic reverts it some time later, so this value can be in the past.

        format: date-time

      - `reverts_to: SpendLimitAutoRaiseRevertsTo`

        What the revert does: restore the member's earlier per-user amount, or remove this limit so an inherited one applies again.

        - `SpendLimitAutoRaiseRevertsToAmount object`

          The member had a per-user limit before the raise. The revert restores
          this amount.

          - `type: "amount"`

            Always `amount` for this variant.

            default: amount

          - `amount: string`

            The per-user limit the member had before the raise, as a non-negative integer decimal string in the minor unit of the limit's `currency`.

        - `SpendLimitAutoRaiseRevertsToInherited object`

          The member had no per-user limit for this period before the raise. The
          revert removes this limit, and any inherited limit applies again.

          - `type: "inherited"`

            Always `inherited` for this variant.

            default: inherited

      - `spend_limit_increase_request_id: string`

        Tagged ID (`slir_...`) of the spend limit increase request whose automatic approval set this limit.

    - `currency: string`

      ISO 4217 code of the organization's billing currency; the unit for `amount` and `period_to_date_spend`.

    - `period: SpendLimitPeriod`

      Period this row's effective limit and spend are reported for.

    - `period_to_date_spend: string`

      The member's spend so far in the current period, as a non-negative decimal string in the minor unit of `currency` (cents for USD). Metered usage is not rounded to whole cents, so the value may carry fractional minor units up to three decimal places (e.g. `"12050.5"`). Reads as `"0"` when the spend reading is temporarily unavailable.

    - `scope: SpendLimitUserScope or SpendLimitSeatTierScope or SpendLimitRBACGroupScope or 4 more`

      - `SpendLimitUserScope object`

        Scope selecting a single member of the organization.

        - `type: "user"`

          Scope type. Always `user` for this scope.

          default: user

        - `user_id: string`

          Tagged ID of the member the spend limit applies to.

      - `SpendLimitSeatTierScope object`

        - `type: "seat_tier"`

          default: seat_tier

        - `seat_tier: string`

      - `SpendLimitRBACGroupScope object`

        - `type: "rbac_group"`

          default: rbac_group

        - `rbac_group_id: string`

      - `SpendLimitOrganizationServiceScope object`

        - `type: "organization_service"`

          default: organization_service

        - `service: string`

      - `SpendLimitOrganizationScope object`

        - `type: "organization"`

          default: organization

      - `SpendLimitWorkspaceScope object`

        Scope selecting one workspace of a Claude Console organization.

        - `type: "workspace"`

          Scope type. Always `workspace` for this scope.

          default: workspace

        - `workspace_id: string`

          Tagged ID of the workspace the spend limit applies to.

      - `SpendLimitUsageTierScope object`

        Scope of the monthly spend cap Anthropic sets for a Claude Console
        organization from its usage tier, or a higher cap Anthropic granted the
        organization. Read-only; its `created_at` and `updated_at` are the
        organization's creation time, so `amount` can change while `updated_at` stays
        the same.

        - `type: "usage_tier"`

          Scope type. Always `usage_tier` for this scope.

          default: usage_tier

    - `source: SpendLimitUserScope or SpendLimitSeatTierScope or SpendLimitRBACGroupScope or 4 more`

      - `SpendLimitUserScope object`

        Scope selecting a single member of the organization.

      - `SpendLimitSeatTierScope object`

      - `SpendLimitRBACGroupScope object`

      - `SpendLimitOrganizationServiceScope object`

      - `SpendLimitOrganizationScope object`

      - `SpendLimitWorkspaceScope object`

        Scope selecting one workspace of a Claude Console organization.

      - `SpendLimitUsageTierScope object`

        Scope of the monthly spend cap Anthropic sets for a Claude Console
        organization from its usage tier, or a higher cap Anthropic granted the
        organization. Read-only; its `created_at` and `updated_at` are the
        organization's creation time, so `amount` can change while `updated_at` stays
        the same.

    - `spend_limit_id: string`

  - `status: SpendLimitIncreaseRequestStatus`

    - `"approved"`

    - `"denied"`

    - `"pending"`
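
`scope` and `source` share the same tagged union, where `type` decides which field (if any) holds the identifier. One possible way to render either field as a short label is sketched below; the table name, helper name, label format, and fallback for unknown types are assumptions.

```python
# Hypothetical table: scope `type` -> name of its identifier field (None if it has none).
SCOPE_ID_FIELD = {
    "user": "user_id",
    "seat_tier": "seat_tier",
    "rbac_group": "rbac_group_id",
    "organization_service": "service",
    "organization": None,
    "workspace": "workspace_id",
    "usage_tier": None,
}


def describe_scope(scope: dict) -> str:
    """Hypothetical helper: "type:identifier", or just "type" when there is no identifier."""
    kind = scope["type"]
    # Assumption: an unrecognized type falls back to the bare type string.
    field = SCOPE_ID_FIELD.get(kind)
    return f"{kind}:{scope[field]}" if field else kind


print(describe_scope({"type": "user", "user_id": "user_01WxYzAbCdEfGhJkMnPqRsTu"}))
# user:user_01WxYzAbCdEfGhJkMnPqRsTu
print(describe_scope({"type": "organization"}))  # organization
```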

### Errors

Any method can also return the general [HTTP errors](https://platform.claude.com/docs/en/api/errors?sdk=http).

Each code below is the value of `error.details.error_code` in the response body.

- `sandbox_egress_restricted` (HTTP status 403)

  The request came from a Claude sandbox with restricted network access, which is not allowed to call this endpoint. Send it from outside the sandbox, or from a sandbox with unrestricted network access.

### Example

```bash
curl "https://api.anthropic.com/v1/organizations/spend_limit_increase_requests/$SPEND_LIMIT_INCREASE_REQUEST_ID/deny" \
    -H 'Content-Type: application/json' \
    -H 'anthropic-version: 2026-10-21' \
    -H "Authorization: Bearer $ANTHROPIC_API_KEY" \
    -d '{}'
```

#### Response (200)

```json
{
  "id": "id",
  "actor": {
    "deleted": true,
    "email_address": "email_address",
    "name": "name",
    "type": "user_actor",
    "user_id": "user_01WxYzAbCdEfGhJkMnPqRsTu"
  },
  "created_at": "2019-12-27T18:11:19.117Z",
  "period": "daily",
  "resolution": {
    "type": "decision"
  },
  "resolved_at": "2019-12-27T18:11:19.117Z",
  "resolved_by": {
    "deleted": true,
    "email_address": "email_address",
    "name": "name",
    "type": "user_actor",
    "user_id": "user_01WxYzAbCdEfGhJkMnPqRsTu"
  },
  "spend_summary": {
    "actor": {
      "deleted": true,
      "email_address": "email_address",
      "name": "name",
      "type": "user_actor",
      "user_id": "user_01WxYzAbCdEfGhJkMnPqRsTu"
    },
    "amount": "50000",
    "auto_raise": {
      "expires_at": "2019-12-27T18:11:19.117Z",
      "reverts_to": {
        "amount": "50000",
        "type": "amount"
      },
      "spend_limit_increase_request_id": "spend_limit_increase_request_id"
    },
    "currency": "USD",
    "period": "daily",
    "period_to_date_spend": "12050.5",
    "scope": {
      "type": "user",
      "user_id": "user_01WxYzAbCdEfGhJkMnPqRsTu"
    },
    "source": {
      "type": "user",
      "user_id": "user_01WxYzAbCdEfGhJkMnPqRsTu"
    },
    "spend_limit_id": "spend_limit_id"
  },
  "status": "approved",
  "type": "spend_limit_increase_request"
}
```
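
Because denying an already `denied` request is idempotent, resending after a dropped connection should be safe. The sketch below denies a request with an optional `suppress_notification` and retries only connection-level failures; the function name, retry count, timeout, and the injectable `send` parameter are assumptions added for illustration.

```python
import json
import urllib.error
import urllib.request

BASE = "https://api.anthropic.com/v1/organizations/spend_limit_increase_requests"


def deny(request_id, api_key, suppress_notification=False, attempts=3,
         send=urllib.request.urlopen):
    """Hypothetical helper: deny a request and return the parsed response body."""
    body = {"suppress_notification": True} if suppress_notification else {}
    req = urllib.request.Request(
        f"{BASE}/{request_id}/deny",
        data=json.dumps(body).encode(),
        headers={
            "Content-Type": "application/json",
            "anthropic-version": "2026-10-21",
            "Authorization": f"Bearer {api_key}",
        },
        method="POST",
    )
    for attempt in range(attempts):  # Assumption: three tries, no backoff.
        try:
            with send(req, timeout=30) as resp:  # Assumption: 30-second timeout.
                return json.load(resp)
        except urllib.error.HTTPError:
            # The server answered (e.g. 400 if already approved); do not retry.
            raise
        except OSError:
            # Connection-level failure; retry unless this was the last attempt.
            if attempt == attempts - 1:
                raise
```

`HTTPError` is itself a subclass of `OSError`, so it must be caught first.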

## Domain types

### Spend Limit Increase Request

- `SpendLimitIncreaseRequest object`

  - `type: "spend_limit_increase_request"`

    default: spend_limit_increase_request

  - `id: string`

  - `actor: SpendLimitIncreaseRequestActor`

    Who submitted the increase request.

    - `SpendLimitUserActor object`

      A user within the organization. `name` and `email_address` are
      null when the underlying account is unavailable or has been deleted;
      `deleted` is true only for deleted accounts.

      - `type: "user_actor"`

        Actor type. Always `user_actor`.

        default: user_actor

      - `deleted: boolean`

        True only when the underlying account has been deleted.

        default: false

      - `email_address: string or null`

        The user's email address. Null when the account is unavailable or has been deleted.

      - `name: string or null`

        The user's current display name. Null when the account is unavailable, has been deleted, or has no name set.

      - `user_id: string`

        Tagged ID of the user.

    - `SpendLimitScopedAPIKeyActor object`

      A scoped Admin API key acting on behalf of the organization.

      - `type: "scoped_api_key_actor"`

        default: scoped_api_key_actor

      - `scoped_api_key_id: string`

  - `created_at: string`

    format: date-time

  - `period: SpendLimitPeriod`

    - `"daily"`

    - `"monthly"`

    - `"weekly"`

  - `resolution: SpendLimitIncreaseRequestResolution or null`

    How the request was resolved, or `null` while it is pending.

    - `SpendLimitIncreaseRequestDecisionResolution object`

      The request was resolved in some way other than automatic approval: an
      approve or deny call to this API, an admin's action in claude.ai, or an
      action by Anthropic.

      - `type: "decision"`

        Always `decision` for this variant.

        default: decision

    - `SpendLimitIncreaseRequestAutoApprovalResolution object`

      The request was approved automatically under the organization's
      auto-approval setting. The member's per-user limit for the request's
      `period` was raised by a fixed amount for the rest of that period. While
      the raise is in place, that limit's `auto_raise` field says when it
      expires.

      - `type: "auto_approval"`

        Always `auto_approval` for this variant.

        default: auto_approval

      - `amount: string`

        The per-user limit the approval set, as a non-negative integer decimal string in the minor unit of `currency`.

      - `currency: string`

        ISO 4217 code of the currency of `amount` and `increase_amount`.

      - `increase_amount: string`

        The amount the approval added to the limit that blocked the member, as a non-negative integer decimal string in the minor unit of `currency`.

  - `resolved_at: string or null`

    format: date-time

  - `resolved_by: SpendLimitIncreaseRequestResolvedBy or null`

    Who approved or denied the increase request.

    - `SpendLimitUserActor object`

      A user within the organization. `name` and `email_address` are
      null when the underlying account is unavailable or has been deleted;
      `deleted` is true only for deleted accounts.

    - `SpendLimitScopedAPIKeyActor object`

      A scoped Admin API key acting on behalf of the organization.

  - `spend_summary: SpendSummary or null`

    Per-member effective-limit report row (`GET /spend_limits/effective`).

    - `actor: SpendLimitUserActor or SpendLimitScopedAPIKeyActor`

      - `SpendLimitUserActor object`

        A user within the organization. `name` and `email_address` are
        null when the underlying account is unavailable or has been deleted;
        `deleted` is true only for deleted accounts.

      - `SpendLimitScopedAPIKeyActor object`

        A scoped Admin API key acting on behalf of the organization.

    - `amount: string or null`

      Effective limit amount as a non-negative integer decimal string in the minor unit of `currency` (cents for USD). `null` means no limit applies for this row's `period`. Each period resolves independently, so another period may still cap this member.

    - `auto_raise: SpendLimitAutoRaise or null`

      The `auto_raise` of the limit that `spend_limit_id` identifies: `null` unless `source` is the member's own per-user limit (type `user`) and that limit has an automatic raise.

      - `expires_at: string`

        RFC 3339 datetime at which the raise expires: the start of the limit's next period. The limit keeps the raised amount until Anthropic reverts it some time later, so this value can be in the past.

        format: date-time

      - `reverts_to: SpendLimitAutoRaiseRevertsTo`

        What the revert does: restore the member's earlier per-user amount, or remove this limit so an inherited one applies again.

        - `SpendLimitAutoRaiseRevertsToAmount object`

          The member had a per-user limit before the raise. The revert restores
          this amount.

          - `type: "amount"`

            Always `amount` for this variant.

            default: amount

          - `amount: string`

            The per-user limit the member had before the raise, as a non-negative integer decimal string in the minor unit of the limit's `currency`.

        - `SpendLimitAutoRaiseRevertsToInherited object`

          The member had no per-user limit for this period before the raise. The
          revert removes this limit, and any inherited limit applies again.

          - `type: "inherited"`

            Always `inherited` for this variant.

            default: inherited

      - `spend_limit_increase_request_id: string`

        Tagged ID (`slir_...`) of the spend limit increase request whose automatic approval set this limit.

    - `currency: string`

      ISO 4217 code of the organization's billing currency; the unit for `amount` and `period_to_date_spend`.

    - `period: SpendLimitPeriod`

      Period this row's effective limit and spend are reported for.

    - `period_to_date_spend: string`

      The member's spend so far in the current period, as a non-negative decimal string in the minor unit of `currency` (cents for USD). Metered usage is not rounded to whole cents, so the value may carry fractional minor units up to three decimal places (e.g. `"12050.5"`). Reads as `"0"` when the spend reading is temporarily unavailable.

    - `scope: SpendLimitUserScope or SpendLimitSeatTierScope or SpendLimitRBACGroupScope or 4 more`

      - `SpendLimitUserScope object`

        Scope selecting a single member of the organization.

        - `type: "user"`

          Scope type. Always `user` for this scope.

          default: user

        - `user_id: string`

          Tagged ID of the member the spend limit applies to.

      - `SpendLimitSeatTierScope object`

        - `type: "seat_tier"`

          default: seat_tier

        - `seat_tier: string`

      - `SpendLimitRBACGroupScope object`

        - `type: "rbac_group"`

          default: rbac_group

        - `rbac_group_id: string`

      - `SpendLimitOrganizationServiceScope object`

        - `type: "organization_service"`

          default: organization_service

        - `service: string`

      - `SpendLimitOrganizationScope object`

        - `type: "organization"`

          default: organization

      - `SpendLimitWorkspaceScope object`

        Scope selecting one workspace of a Claude Console organization.

        - `type: "workspace"`

          Scope type. Always `workspace` for this scope.

          default: workspace

        - `workspace_id: string`

          Tagged ID of the workspace the spend limit applies to.

      - `SpendLimitUsageTierScope object`

        Scope of the monthly spend cap Anthropic sets for a Claude Console
        organization from its usage tier, or a higher cap Anthropic granted the
        organization. Read-only; its `created_at` and `updated_at` are the
        organization's creation time, so `amount` can change while `updated_at` stays
        the same.

        - `type: "usage_tier"`

          Scope type. Always `usage_tier` for this scope.

          default: usage_tier

    - `source: SpendLimitUserScope or SpendLimitSeatTierScope or SpendLimitRBACGroupScope or 4 more`

      - `SpendLimitUserScope object`

        Scope selecting a single member of the organization.

      - `SpendLimitSeatTierScope object`

      - `SpendLimitRBACGroupScope object`

      - `SpendLimitOrganizationServiceScope object`

      - `SpendLimitOrganizationScope object`

      - `SpendLimitWorkspaceScope object`

        Scope selecting one workspace of a Claude Console organization.

      - `SpendLimitUsageTierScope object`

        Scope of the monthly spend cap Anthropic sets for a Claude Console
        organization from its usage tier, or a higher cap Anthropic granted the
        organization. Read-only; its `created_at` and `updated_at` are the
        organization's creation time, so `amount` can change while `updated_at` stays
        the same.

    - `spend_limit_id: string`

  - `status: SpendLimitIncreaseRequestStatus`

    - `"approved"`

    - `"denied"`

    - `"pending"`
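
Since `auto_raise.expires_at` can be in the past while the raised amount still applies, a non-null `auto_raise` has two states. A minimal sketch of reading it follows; the helper name and the state labels are hypothetical.

```python
from datetime import datetime, timezone


def describe_auto_raise(summary: dict, now: datetime) -> str:
    """Hypothetical helper: summarize spend_summary.auto_raise at time `now`."""
    auto_raise = summary["auto_raise"]
    if auto_raise is None:
        return "no automatic raise"
    # fromisoformat accepts a trailing "Z" only from Python 3.11, so normalize it.
    expires = datetime.fromisoformat(auto_raise["expires_at"].replace("Z", "+00:00"))
    # Past expires_at, the raised amount stays until Anthropic reverts it.
    state = "active" if now < expires else "revert pending"
    target = auto_raise["reverts_to"]
    if target["type"] == "amount":
        return f"{state}; reverts to {target['amount']}"
    return f"{state}; reverts to the inherited limit, if any"


summary = {
    "auto_raise": {
        "expires_at": "2019-12-27T18:11:19.117Z",
        "reverts_to": {"amount": "50000", "type": "amount"},
    }
}
print(describe_auto_raise(summary, datetime(2020, 1, 1, tzinfo=timezone.utc)))
# revert pending; reverts to 50000
```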

### Spend Limit Increase Request Actor

- `SpendLimitIncreaseRequestActor = SpendLimitUserActor or SpendLimitScopedAPIKeyActor`

  Who submitted the increase request.

  - `SpendLimitUserActor object`

    A user within the organization. `name` and `email_address` are
    null when the underlying account is unavailable or has been deleted;
    `deleted` is true only for deleted accounts.

    - `type: "user_actor"`

      Actor type. Always `user_actor`.

      default: user_actor

    - `deleted: boolean`

      True only when the underlying account has been deleted.

      default: false

    - `email_address: string or null`

      The user's email address. Null when the account is unavailable or has been deleted.

    - `name: string or null`

      The user's current display name. Null when the account is unavailable, has been deleted, or has no name set.

    - `user_id: string`

      Tagged ID of the user.

  - `SpendLimitScopedAPIKeyActor object`

    A scoped Admin API key acting on behalf of the organization.

    - `type: "scoped_api_key_actor"`

      default: scoped_api_key_actor

    - `scoped_api_key_id: string`
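
Both `name` and `email_address` can be null, so display code needs a fallback. The sketch below shows one way to label either actor variant; the helper name, label wording, and fallback order are assumptions.

```python
def actor_label(actor: dict) -> str:
    """Hypothetical helper: a human-readable label for either actor variant."""
    if actor["type"] == "scoped_api_key_actor":
        return f"API key {actor['scoped_api_key_id']}"
    if actor["deleted"]:
        # Deleted accounts have null name and email_address.
        return f"deleted user {actor['user_id']}"
    # Assumption: prefer name, then email, then the always-present user_id.
    return actor["name"] or actor["email_address"] or actor["user_id"]


unavailable = {
    "type": "user_actor",
    "deleted": False,  # Unavailable, but not deleted.
    "name": None,
    "email_address": None,
    "user_id": "user_01WxYzAbCdEfGhJkMnPqRsTu",
}
print(actor_label(unavailable))  # user_01WxYzAbCdEfGhJkMnPqRsTu
```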

### Spend Limit Increase Request Auto Approval Resolution

- `SpendLimitIncreaseRequestAutoApprovalResolution object`

  The request was approved automatically under the organization's
  auto-approval setting. The member's per-user limit for the request's
  `period` was raised by a fixed amount for the rest of that period. While
  the raise is in place, that limit's `auto_raise` field says when it
  expires.

  - `type: "auto_approval"`

    Always `auto_approval` for this variant.

    default: auto_approval

  - `amount: string`

    The per-user limit the approval set, as a non-negative integer decimal string in the minor unit of `currency`.

  - `currency: string`

    ISO 4217 code of the currency of `amount` and `increase_amount`.

  - `increase_amount: string`

    The amount the approval added to the limit that blocked the member, as a non-negative integer decimal string in the minor unit of `currency`.
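
The earlier limit is not returned in this object, but it can plausibly be derived from the two amounts. This sketch assumes `amount` equals the earlier limit plus `increase_amount`; the helper name and the sample values are hypothetical.

```python
def limit_before_raise(resolution: dict) -> int:
    """Hypothetical helper: the limit in effect before the raise, in minor units."""
    # Both fields are integer strings, so plain int arithmetic is exact.
    # Assumption: amount == earlier limit + increase_amount.
    return int(resolution["amount"]) - int(resolution["increase_amount"])


# Hypothetical values, for illustration only.
resolution = {
    "type": "auto_approval",
    "amount": "60000",
    "currency": "USD",
    "increase_amount": "10000",
}
print(limit_before_raise(resolution))  # 50000
```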

### Spend Limit Increase Request Decision Resolution

- `SpendLimitIncreaseRequestDecisionResolution object`

  The request was resolved in some way other than automatic approval: an
  approve or deny call to this API, an admin's action in claude.ai, or an
  action by Anthropic.

  - `type: "decision"`

    Always `decision` for this variant.

    default: decision

### Spend Limit Increase Request Resolution

- `SpendLimitIncreaseRequestResolution = SpendLimitIncreaseRequestDecisionResolution or SpendLimitIncreaseRequestAutoApprovalResolution`

  How the request was resolved: `auto_approval` when it was approved automatically under the organization's auto-approval setting, and `decision` for every other resolution (an approve or deny call to this API, an admin's action in claude.ai, or an action by Anthropic).

  - `SpendLimitIncreaseRequestDecisionResolution object`

    The request was resolved in some way other than automatic approval: an
    approve or deny call to this API, an admin's action in claude.ai, or an
    action by Anthropic.

    - `type: "decision"`

      Always `decision` for this variant.

      default: decision

  - `SpendLimitIncreaseRequestAutoApprovalResolution object`

    The request was approved automatically under the organization's
    auto-approval setting. The member's per-user limit for the request's
    `period` was raised by a fixed amount for the rest of that period. While
    the raise is in place, that limit's `auto_raise` field says when it
    expires.

    - `type: "auto_approval"`

      Always `auto_approval` for this variant.

      default: auto_approval

    - `amount: string`

      The per-user limit the approval set, as a non-negative integer decimal string in the minor unit of `currency`.

    - `currency: string`

      ISO 4217 code of the currency of `amount` and `increase_amount`.

    - `increase_amount: string`

      The amount the approval added to the limit that blocked the member, as a non-negative integer decimal string in the minor unit of `currency`.
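
The `type` field tells the two variants apart, and only `auto_approval` carries amounts. A minimal sketch of branching on it, assuming the response has already been parsed into a `dict`; the function name, the message wording, and the sample values are hypothetical.

```python
from typing import Optional


def describe_resolution(resolution: Optional[dict]) -> str:
    """Hypothetical helper: summarize a request's `resolution` field."""
    if resolution is None:
        # `resolution` is null while the request is pending.
        return "pending"
    kind = resolution["type"]
    if kind == "decision":
        # No amounts here; the request's `status` says approved or denied.
        return "resolved by decision"
    if kind == "auto_approval":
        return (
            f"auto-approved: +{resolution['increase_amount']} "
            f"to {resolution['amount']} ({resolution['currency']} minor units)"
        )
    # Assumption: surface unrecognized variants instead of guessing.
    raise ValueError(f"unknown resolution type: {kind}")


# Hypothetical sample values.
sample = {
    "type": "auto_approval",
    "amount": "60000",
    "currency": "USD",
    "increase_amount": "10000",
}
print(describe_resolution(sample))
```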

### Spend Limit Increase Request Resolved By

- `SpendLimitIncreaseRequestResolvedBy = SpendLimitUserActor or SpendLimitScopedAPIKeyActor`

  Who approved or denied the increase request.

  - `SpendLimitUserActor object`

    A user within the organization. `name` and `email_address` are
    null when the underlying account is unavailable or has been deleted;
    `deleted` is true only for deleted accounts.

    - `type: "user_actor"`

      Actor type. Always `user_actor`.

      default: user_actor

    - `deleted: boolean`

      True only when the underlying account has been deleted.

      default: false

    - `email_address: string or null`

      The user's email address. Null when the account is unavailable or has been deleted.

    - `name: string or null`

      The user's current display name. Null when the account is unavailable, has been deleted, or has no name set.

    - `user_id: string`

      Tagged ID of the user.

  - `SpendLimitScopedAPIKeyActor object`

    A scoped Admin API key acting on behalf of the organization.

    - `type: "scoped_api_key_actor"`

      default: scoped_api_key_actor

    - `scoped_api_key_id: string`
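
Because `name` and `email_address` can both be null, a display label needs a fallback. One possible approach is sketched here; the fallback order (name, then email, then `user_id`), the function name, and the sample ID are assumptions, not API behavior.

```python
def actor_label(actor: dict) -> str:
    """Hypothetical helper: build a display label for either actor variant."""
    if actor["type"] == "scoped_api_key_actor":
        return f"API key {actor['scoped_api_key_id']}"
    if actor["type"] != "user_actor":
        raise ValueError(f"unknown actor type: {actor['type']}")
    # Assumption: prefer name, then email; `user_id` is never null.
    label = actor["name"] or actor["email_address"] or actor["user_id"]
    # Null fields alone do not imply deletion; only `deleted` does.
    return f"{label} (deleted)" if actor["deleted"] else label


# Hypothetical sample: a deleted account with a placeholder ID.
deleted_user = {
    "type": "user_actor",
    "deleted": True,
    "email_address": None,
    "name": None,
    "user_id": "user_example",
}
print(actor_label(deleted_user))  # user_example (deleted)
```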

### Spend Limit Increase Request Status

- `SpendLimitIncreaseRequestStatus = "approved" or "denied" or "pending"`

  - `"approved"`

  - `"denied"`

  - `"pending"`
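
These values are also what the list endpoint's `status[]` query parameter accepts. A minimal sketch of building that request path, assuming the array is sent by repeating the `status[]` key once per value; the function name is hypothetical.

```python
from urllib.parse import urlencode

STATUSES = {"approved", "denied", "pending"}
LIST_PATH = "/v1/organizations/spend_limit_increase_requests"


def list_path(*statuses: str) -> str:
    """Hypothetical helper: list-endpoint path filtered by status."""
    unknown = set(statuses) - STATUSES
    if unknown:
        raise ValueError(f"unknown status: {sorted(unknown)}")
    if not statuses:
        # Omitting the filter returns requests in every status.
        return LIST_PATH
    # Assumption: array values are encoded as repeated `status[]` keys.
    query = urlencode([("status[]", status) for status in statuses])
    return f"{LIST_PATH}?{query}"


print(list_path("pending"))
```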

### Increase Request Approve Response

- `IncreaseRequestApproveResponse object`

  - `type: "spend_limit_increase_request"`

    default: spend_limit_increase_request

  - `id: string`

  - `actor: SpendLimitIncreaseRequestActor`

    Who submitted the increase request.

    - `SpendLimitUserActor object`

      A user within the organization. `name` and `email_address` are
      null when the underlying account is unavailable or has been deleted;
      `deleted` is true only for deleted accounts.

      - `type: "user_actor"`

        Actor type. Always `user_actor`.

        default: user_actor

      - `deleted: boolean`

        True only when the underlying account has been deleted.

        default: false

      - `email_address: string or null`

        The user's email address. Null when the account is unavailable or has been deleted.

      - `name: string or null`

        The user's current display name. Null when the account is unavailable, has been deleted, or has no name set.

      - `user_id: string`

        Tagged ID of the user.

    - `SpendLimitScopedAPIKeyActor object`

      A scoped Admin API key acting on behalf of the organization.

      - `type: "scoped_api_key_actor"`

        default: scoped_api_key_actor

      - `scoped_api_key_id: string`

  - `created_at: string`

    format: date-time

  - `period: SpendLimitPeriod`

    - `"daily"`

    - `"monthly"`

    - `"weekly"`

  - `resolution: SpendLimitIncreaseRequestResolution or null`

    How the request was resolved, or `null` while it is pending.

    - `SpendLimitIncreaseRequestDecisionResolution object`

      The request was resolved in some way other than automatic approval: an
      approve or deny call to this API, an admin's action in claude.ai, or an
      action by Anthropic.

      - `type: "decision"`

        Always `decision` for this variant.

        default: decision

    - `SpendLimitIncreaseRequestAutoApprovalResolution object`

      The request was approved automatically under the organization's
      auto-approval setting. The member's per-user limit for the request's
      `period` was raised by a fixed amount for the rest of that period. While
      the raise is in place, that limit's `auto_raise` field gives the raise's
      expiry time.

      - `type: "auto_approval"`

        Always `auto_approval` for this variant.

        default: auto_approval

      - `amount: string`

        The per-user limit the approval set, as a non-negative integer decimal string in the minor unit of `currency`.

      - `currency: string`

        ISO 4217 code of the currency of `amount` and `increase_amount`.

      - `increase_amount: string`

        The amount the approval added to the limit that blocked the member, as a non-negative integer decimal string in the minor unit of `currency`.

  - `resolved_at: string or null`

    format: date-time

  - `resolved_by: SpendLimitIncreaseRequestResolvedBy or null`

    Who approved or denied the increase request.

    - `SpendLimitUserActor object`

      A user within the organization. `name` and `email_address` are
      null when the underlying account is unavailable or has been deleted;
      `deleted` is true only for deleted accounts.

    - `SpendLimitScopedAPIKeyActor object`

      A scoped Admin API key acting on behalf of the organization.

  - `spend_limit: SpendLimit or null`

    A configured spend limit: a cap on metered spend for one scope and period.

    - `type: "spend_limit"`

      Object type. Always `spend_limit`.

      default: spend_limit

    - `id: string`

      Unique tagged ID of the spend limit (`spl_...`).

    - `amount: string or null`

      Limit amount as a non-negative integer decimal string in the minor unit of `currency` (cents for USD): `"50000"` is $500.00. `null` means no numeric cap is configured at this scope; see the effective report for whether a limit applies.

    - `auto_raise: SpendLimitAutoRaise or null`

      Read-only. The automatic raise on this limit, or `null` if it has none. Only a Claude Enterprise member's per-user limit can have one. The raise is set when the member's spend-limit increase request is approved automatically, and Anthropic reverts the limit some time after the raise's `expires_at`.

      Setting the limit to a different amount before the revert, through this API or in claude.ai, ends the raise for good: this field becomes `null` and the limit is not reverted, even if a later write sets the raised amount again. Setting the same amount leaves the raise in place, and the limit still reverts. A later period's automatic approval can start a new raise on the same limit.

      - `expires_at: string`

        RFC 3339 datetime at which the raise expires: the start of the limit's next period. The limit keeps the raised amount until Anthropic reverts it some time later, so `expires_at` can be in the past.

        format: date-time

      - `reverts_to: SpendLimitAutoRaiseRevertsTo`

        What the revert does: restore the member's earlier per-user amount, or remove this limit so an inherited one applies again.

        - `SpendLimitAutoRaiseRevertsToAmount object`

          The member had a per-user limit before the raise. The revert restores
          that earlier limit, given in `amount`.

          - `type: "amount"`

            Always `amount` for this variant.

            default: amount

          - `amount: string`

            The per-user limit the member had before the raise, as a non-negative integer decimal string in the minor unit of the limit's `currency`.

        - `SpendLimitAutoRaiseRevertsToInherited object`

          The member had no per-user limit for this period before the raise. The
          revert removes this limit, and any inherited limit applies again.

          - `type: "inherited"`

            Always `inherited` for this variant.

            default: inherited

      - `spend_limit_increase_request_id: string`

        Tagged ID (`slir_...`) of the spend-limit increase request whose automatic approval set this limit.

    - `created_at: string`

      RFC 3339 datetime at which the spend limit was created.

      format: date-time

    - `currency: string`

      ISO 4217 code of the organization's billing currency; the unit for `amount`.

    - `is_enabled: boolean`

      Read-only. For the `organization` limit, `false` when extra usage is switched off for this organization; `amount` is kept and applies again when extra usage is switched back on. Always `true` for other limits.

    - `period: SpendLimitPeriod`

      Length of the window after which the limit resets. `amount` caps spend within each period.

    - `scope: SpendLimitUserScope or SpendLimitSeatTierScope or SpendLimitRBACGroupScope or 4 more`

      What the limit applies to. A tagged union on `type`; each variant carries the identifier for its scope.

      - `SpendLimitUserScope object`

        Scope selecting a single member of the organization.

        - `type: "user"`

          Scope type. Always `user` for this scope.

          default: user

        - `user_id: string`

          Tagged ID of the member the spend limit applies to.

      - `SpendLimitSeatTierScope object`

        - `type: "seat_tier"`

          default: seat_tier

        - `seat_tier: string`

      - `SpendLimitRBACGroupScope object`

        - `type: "rbac_group"`

          default: rbac_group

        - `rbac_group_id: string`

      - `SpendLimitOrganizationServiceScope object`

        - `type: "organization_service"`

          default: organization_service

        - `service: string`

      - `SpendLimitOrganizationScope object`

        - `type: "organization"`

          default: organization

      - `SpendLimitWorkspaceScope object`

        Scope selecting one workspace of a Claude Console organization.

        - `type: "workspace"`

          Scope type. Always `workspace` for this scope.

          default: workspace

        - `workspace_id: string`

          Tagged ID of the workspace the spend limit applies to.

      - `SpendLimitUsageTierScope object`

        Scope of the monthly spend cap Anthropic sets for a Claude Console
        organization from its usage tier, or a higher cap Anthropic granted the
        organization. Read-only; the limit's `created_at` and `updated_at` are the
        organization's creation time, so `amount` can change while `updated_at` stays
        the same.

        - `type: "usage_tier"`

          Scope type. Always `usage_tier` for this scope.

          default: usage_tier

    - `updated_at: string`

      RFC 3339 datetime at which the spend limit was last modified.

      format: date-time

  - `spend_summary: SpendSummary or null`

    Per-member effective-limit report row (`GET /spend_limits/effective`).

    - `actor: SpendLimitUserActor or SpendLimitScopedAPIKeyActor`

      - `SpendLimitUserActor object`

        A user within the organization. `name` and `email_address` are
        null when the underlying account is unavailable or has been deleted;
        `deleted` is true only for deleted accounts.

      - `SpendLimitScopedAPIKeyActor object`

        A scoped Admin API key acting on behalf of the organization.

    - `amount: string or null`

      Effective limit amount as a non-negative integer decimal string in the minor unit of `currency` (cents for USD). `null` means no limit applies for this row's `period`. Each period resolves independently, so another period may still cap this member.

    - `auto_raise: SpendLimitAutoRaise or null`

      The `auto_raise` of the limit that `spend_limit_id` identifies: `null` unless `source` is the member's own per-user limit (type `user`) and that limit has an automatic raise.

    - `currency: string`

      ISO 4217 code of the organization's billing currency; the unit for `amount` and `period_to_date_spend`.

    - `period: SpendLimitPeriod`

      Period this row's effective limit and spend are reported for.

    - `period_to_date_spend: string`

      The member's spend so far in the current period, as a non-negative decimal string in the minor unit of `currency` (cents for USD). May carry fractional minor units up to three decimal places (e.g. `"12050.5"`), because metered usage is not rounded to whole cents. Reads as `"0"` when the spend reading is temporarily unavailable.

    - `scope: SpendLimitUserScope or SpendLimitSeatTierScope or SpendLimitRBACGroupScope or 4 more`

      - `SpendLimitUserScope object`

        Scope selecting a single member of the organization.

      - `SpendLimitSeatTierScope object`

      - `SpendLimitRBACGroupScope object`

      - `SpendLimitOrganizationServiceScope object`

      - `SpendLimitOrganizationScope object`

      - `SpendLimitWorkspaceScope object`

        Scope selecting one workspace of a Claude Console organization.

      - `SpendLimitUsageTierScope object`

        Scope of the monthly spend cap Anthropic sets for a Claude Console
        organization from its usage tier, or a higher cap Anthropic granted the
        organization. Read-only; the limit's `created_at` and `updated_at` are the
        organization's creation time, so `amount` can change while `updated_at` stays
        the same.

    - `source: SpendLimitUserScope or SpendLimitSeatTierScope or SpendLimitRBACGroupScope or 4 more`

      - `SpendLimitUserScope object`

        Scope selecting a single member of the organization.

      - `SpendLimitSeatTierScope object`

      - `SpendLimitRBACGroupScope object`

      - `SpendLimitOrganizationServiceScope object`

      - `SpendLimitOrganizationScope object`

      - `SpendLimitWorkspaceScope object`

        Scope selecting one workspace of a Claude Console organization.

      - `SpendLimitUsageTierScope object`

        Scope of the monthly spend cap Anthropic sets for a Claude Console
        organization from its usage tier, or a higher cap Anthropic granted the
        organization. Read-only; the limit's `created_at` and `updated_at` are the
        organization's creation time, so `amount` can change while `updated_at` stays
        the same.

    - `spend_limit_id: string`

  - `status: SpendLimitIncreaseRequestStatus`

    - `"approved"`

    - `"denied"`

    - `"pending"`
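
Two parts of this response need care when read: `spend_summary` mixes an integer `amount` with a possibly fractional `period_to_date_spend`, and an `auto_raise` can still be present after its `expires_at`. A minimal sketch of handling both, assuming a parsed JSON response; the helper names, the clamp at zero, the message wording, and the sample values are hypothetical.

```python
from datetime import datetime, timezone
from decimal import Decimal
from typing import Optional


def remaining_minor_units(summary: dict) -> Optional[Decimal]:
    """Hypothetical helper: headroom left in this row's period."""
    if summary["amount"] is None:
        # No limit for this period; another period may still cap the member.
        return None
    # Decimal keeps fractional minor units such as "12050.5" exact.
    remaining = Decimal(summary["amount"]) - Decimal(summary["period_to_date_spend"])
    # Assumption: report zero rather than a negative value when over the limit.
    return max(remaining, Decimal(0))


def describe_auto_raise(auto_raise: Optional[dict], now: datetime) -> str:
    """Hypothetical helper: state of a raise and what its revert will do."""
    if auto_raise is None:
        return "no automatic raise"
    # Replace "Z" so fromisoformat also parses it before Python 3.11.
    expires_at = datetime.fromisoformat(auto_raise["expires_at"].replace("Z", "+00:00"))
    # Past `expires_at`, the raised amount still holds until the revert happens.
    state = "awaiting revert" if now >= expires_at else "active"
    target = auto_raise["reverts_to"]
    if target["type"] == "amount":
        return f"{state}; reverts to {target['amount']}"
    if target["type"] == "inherited":
        return f"{state}; limit will be removed"
    raise ValueError(f"unknown reverts_to type: {target['type']}")


# Hypothetical sample values; only the fields used above are included.
summary = {
    "amount": "60000",
    "period_to_date_spend": "12050.5",
    "auto_raise": {
        "expires_at": "2030-02-01T00:00:00Z",
        "reverts_to": {"type": "amount", "amount": "50000"},
    },
}
now = datetime(2030, 1, 15, tzinfo=timezone.utc)
print(remaining_minor_units(summary))  # 47949.5
print(describe_auto_raise(summary["auto_raise"], now))  # active; reverts to 50000
```

Since `period_to_date_spend` reads as `"0"` when the spend reading is temporarily unavailable, the computed headroom can overstate what is actually left.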