---
title: Installation Settings
url: https://platform.claude.com/docs/en/api/organization/plugins/installation_settings
---

# Installation Settings

## List Plugin Installation Settings

**GET** `/v1/organizations/plugins/{plugin_id}/installation_settings`

List an organization-owned Plugin's installation settings, most recently created
first. The settings determine which members the Plugin is for.

The list holds the Plugin's own organization-wide setting (absent while the Plugin
inherits its marketplace's default) and each RBAC Group's own setting. A
member-owned Plugin has shares instead of installation settings, so this path
returns 404 for it.
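
Because the organization-wide setting is absent while the Plugin inherits its marketplace's default, an empty result for the `organization` target type is one way to detect inheritance. A minimal sketch, assuming an empty result is returned as `"data": []`; the function name and its exit codes are hypothetical.

```bash
# Hypothetical helper. Usage: inherits_marketplace_default PLUGIN_ID
# Exit codes: 0 = inherits the default, 1 = holds its own setting,
# 2 = request failed (for example, a 404 for a member-owned Plugin).
inherits_marketplace_default() {
  local body compact
  body=$(curl -sS --fail \
    "https://api.anthropic.com/v1/organizations/plugins/$1/installation_settings?target_type=organization" \
    -H 'anthropic-version: 2026-10-21' \
    -H "Authorization: Bearer $ANTHROPIC_API_KEY") || return 2

  # Drop whitespace so compact and pretty-printed JSON match the same pattern.
  compact=$(printf '%s' "$body" | tr -d ' \t\r\n')

  # Assumption: an empty result is serialized as "data": [].
  case "$compact" in
    *'"data":[]'*) return 0 ;;
    *) return 1 ;;
  esac
}
```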

**Accepted credentials:** an Admin API key with the `read:plugins` or `read:org_audit` scope, or a Compliance Access Key with the `read:compliance_org_data` scope. The `read:compliance_org_data` scope is accepted only while the Compliance API is enabled.

**Rate limit:** 300 requests per minute for the organization the key was created in (the parent organization, if the key has no organization of its own), shared by all Plugins API `GET` and validation requests.

The `anthropic-beta: ce-plugins-2026-09-01` header is accepted but not required. A request without it must send `anthropic-version`. The Plugins API is available to Claude Enterprise organizations only. It is not available to Claude Platform (Claude Console) organizations, or to organizations with HIPAA readiness enabled.
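
The header rule amounts to sending at least one of the two headers on every request. A minimal sketch of a wrapper that always does so; the `plugins_get` function and the `USE_PLUGINS_BETA` variable are hypothetical.

```bash
# Hypothetical wrapper. Usage: plugins_get PATH
plugins_get() {
  # Without the beta header, anthropic-version is mandatory, so default to it.
  local header='anthropic-version: 2026-10-21'

  # USE_PLUGINS_BETA is a hypothetical switch that sends the beta header instead.
  if [ "${USE_PLUGINS_BETA:-}" = 1 ]; then
    header='anthropic-beta: ce-plugins-2026-09-01'
  fi

  curl -sS --fail "https://api.anthropic.com$1" \
    -H "$header" \
    -H "Authorization: Bearer $ANTHROPIC_API_KEY"
}
```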

### Path parameters

- `plugin_id: string`

  ID of the Plugin (prefixed `plugin_`).

### Query parameters

- `limit: optional number`

  Number of items to return per page.

  Defaults to `20`. Ranges from `1` to `100`.

  default: 20, minimum: 1, maximum: 100

- `organization_id: optional string`

  A child organization to read instead of the organization the key was created in, given as the organization's UUID or its `org_`-prefixed ID. This applies to a `read:org_audit` or `read:compliance_org_data` key created for all of a parent organization's linked organizations. A value in neither format returns a 400; an organization that is not a child of the key's parent, or where the Plugins API is not available, returns a 404.

  Any other key may pass only its own organization's ID here; another organization returns a 404. A key with no organization of its own must always pass `organization_id`.

- `page: optional string`

  Optionally set to the `next_page` token from the previous response.

  maxLength: 2048

- `target_type: optional "organization" or "rbac_group"`

  Return only settings for this kind of target: `organization` (the organization-wide setting) or `rbac_group` (RBAC Groups' own settings).

  - `"organization"`

  - `"rbac_group"`
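
These parameters can be combined in one request. A minimal sketch that lists only RBAC Group settings at the maximum page size and passes `organization_id` only when one is given; the function name is hypothetical.

```bash
# Hypothetical helper. Usage: list_group_settings PLUGIN_ID [ORGANIZATION_ID]
list_group_settings() {
  local plugin_id="$1" org_id="${2:-}"

  # Collect the query parameters in the positional arguments.
  set -- --data-urlencode 'target_type=rbac_group' --data-urlencode 'limit=100'
  if [ -n "$org_id" ]; then
    set -- "$@" --data-urlencode "organization_id=$org_id"
  fi

  # -G sends the encoded parameters as a query string on a GET request.
  curl -sS --fail -G \
    "https://api.anthropic.com/v1/organizations/plugins/$plugin_id/installation_settings" \
    "$@" \
    -H 'anthropic-version: 2026-10-21' \
    -H "Authorization: Bearer $ANTHROPIC_API_KEY"
}
```

A key with no organization of its own would always supply the second argument.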

### Headers

- `"anthropic-version": optional string`

  The version of the Claude API you want to use. Required when the request does not send the `anthropic-beta: ce-plugins-2026-09-01` header.

  Read more about versioning and our version history [here](https://platform.claude.com/docs/en/api/versioning?sdk=http).

### Returns

- `data: array of PluginInstallationSetting`

  - `type: "plugin_installation_setting"`

    Always `plugin_installation_setting`.

    default: plugin_installation_setting

  - `created_at: string`

    When the target was first given a setting for this Plugin.

    format: date-time

  - `installation_preference: PluginInstallationPreference`

    The setting the target holds for this Plugin. One of `required`, `auto_install`, `available`, `not_available`; a value this API does not yet name is returned as stored.

    - `"auto_install"`

    - `"available"`

    - `"not_available"`

    - `"required"`

  - `plugin_id: string`

    The Plugin's ID.

  - `target: PluginInstallationTarget`

    Whose setting this is: `organization` (the Plugin's own organization-wide setting) or `rbac_group` (one RBAC Group's own setting).

    - `PluginTargetOrganization object`

      - `type: "organization"`

        Every member of the organization.

        default: organization

    - `PluginTargetRBACGroup object`

      - `type: "rbac_group"`

        An RBAC Group.

        default: rbac_group

      - `rbac_group_id: string`

        The RBAC Group's ID.

  - `updated_at: string`

    When the target's setting last changed.

    format: date-time

- `next_page: string or null`

  Token to pass as `page` in the next request to retrieve the next page of data.
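
Reading every setting means feeding each `next_page` token back in as `page`. A minimal sketch, assuming a `null` `next_page` marks the last page; the function name is hypothetical, and the `sed` expression stands in for a proper JSON parser.

```bash
# Hypothetical helper. Usage: list_all_settings PLUGIN_ID
# Prints the body of every page in order.
list_all_settings() {
  local plugin_id="$1" page="" body
  while :; do
    set -- --data-urlencode 'limit=100'
    # The first request has no token; later requests pass the previous one.
    if [ -n "$page" ]; then
      set -- "$@" --data-urlencode "page=$page"
    fi

    body=$(curl -sS --fail -G \
      "https://api.anthropic.com/v1/organizations/plugins/$plugin_id/installation_settings" \
      "$@" \
      -H 'anthropic-version: 2026-10-21' \
      -H "Authorization: Bearer $ANTHROPIC_API_KEY") || return 1
    printf '%s\n' "$body"

    # Matches only a quoted token, so "next_page": null leaves page empty.
    page=$(printf '%s\n' "$body" | sed -n 's/.*"next_page": *"\([^"]*\)".*/\1/p')

    # Assumption: no token means this was the last page.
    [ -n "$page" ] || break
  done
}
```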

### Example

```bash
# PLUGIN_ID is the Plugin's ID (prefixed plugin_).
curl "https://api.anthropic.com/v1/organizations/plugins/$PLUGIN_ID/installation_settings" \
    -H 'anthropic-version: 2026-10-21' \
    -H "Authorization: Bearer $ANTHROPIC_API_KEY"
```

#### Response (200)

```json
{
  "data": [
    {
      "created_at": "2026-03-14T09:26:53.589793Z",
      "installation_preference": "auto_install",
      "plugin_id": "plugin_01JyHfbRkZvD1gW7oTqXc3Ne",
      "target": {
        "type": "organization"
      },
      "type": "plugin_installation_setting",
      "updated_at": "2026-03-14T09:26:53.589793Z"
    }
  ],
  "next_page": "page_MjAyNi0wOS0xNlQxNDowNTowOVo"
}
```

## Set Plugin Installation Setting

**POST** `/v1/organizations/plugins/{plugin_id}/installation_settings/{target}`

Set or change an organization-owned Plugin's installation setting for the whole
organization or for one RBAC Group.

If the target's own setting already has the value being written, nothing changes.

A member-owned Plugin has shares instead of installation settings, so this path
returns 404 for it.

Send a Plugin's installation-setting writes one at a time. If several writes for the
same Plugin arrive at the same time, the server handles them one after another and
can answer some of them with `503` instead of applying them. That `503` carries
`x-should-retry: true`, and the write is safe to repeat: wait a second or two, then
send it again.
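
The retry rule can be sketched as a loop that repeats the write only when a `503` carries `x-should-retry: true`. The function name and the cap of five attempts are assumptions for illustration.

```bash
# Hypothetical helper. Usage: set_setting_with_retry PLUGIN_ID TARGET PREFERENCE
# Prints the final HTTP status and succeeds only on 200.
set_setting_with_retry() {
  local plugin_id="$1" target="$2" preference="$3" attempt out code
  # Assumption: give up after five attempts.
  for attempt in 1 2 3 4 5; do
    # -D - prints the response headers; -w appends the status as the last line.
    out=$(curl -sS -o /dev/null -D - -w '%{http_code}' \
      "https://api.anthropic.com/v1/organizations/plugins/$plugin_id/installation_settings/$target" \
      -H 'Content-Type: application/json' \
      -H 'anthropic-version: 2026-10-21' \
      -H "Authorization: Bearer $ANTHROPIC_API_KEY" \
      -d "{\"installation_preference\": \"$preference\"}") || return 1
    code=$(printf '%s\n' "$out" | tail -n 1)

    # Stop unless the server answered 503 and asked for a retry.
    if [ "$code" != 503 ] ||
       ! printf '%s\n' "$out" | grep -qi '^x-should-retry: *true'; then
      break
    fi
    if [ "$attempt" -lt 5 ]; then
      sleep 2
    fi
  done
  echo "$code"
  [ "$code" = 200 ]
}
```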

**Accepted credentials:** an Admin API key with the `write:plugins` scope.

**Rate limit:** 60 requests per minute per organization, shared by all Plugins API requests that create, change, or delete something.
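
Sixty requests per minute averages out to one write per second. A minimal sketch that applies one value to several RBAC Groups, one write at a time with a one-second pause; the function name is hypothetical, and the pacing assumes nothing else in the organization is using the shared limit.

```bash
# Hypothetical helper. Usage: set_for_groups PLUGIN_ID PREFERENCE GROUP_ID...
set_for_groups() {
  local plugin_id="$1" preference="$2" group_id
  shift 2

  # Writes for the same Plugin go out sequentially, never in parallel.
  for group_id in "$@"; do
    curl -sS --fail -o /dev/null \
      "https://api.anthropic.com/v1/organizations/plugins/$plugin_id/installation_settings/$group_id" \
      -H 'Content-Type: application/json' \
      -H 'anthropic-version: 2026-10-21' \
      -H "Authorization: Bearer $ANTHROPIC_API_KEY" \
      -d "{\"installation_preference\": \"$preference\"}" || return 1
    echo "set $group_id"

    # Assumption: this script is the organization's only writer, so pausing
    # one second per write keeps it within 60 requests per minute.
    sleep 1
  done
}
```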

The `anthropic-beta: ce-plugins-2026-09-01` header is accepted but not required. A request without it must send `anthropic-version`. The Plugins API is available to Claude Enterprise organizations only. It is not available to Claude Platform (Claude Console) organizations, or to organizations with HIPAA readiness enabled.

### Path parameters

- `plugin_id: string`

  ID of the Plugin (prefixed `plugin_`).

- `target: string`

  The target whose setting is written: the literal `organization` for the Plugin's organization-wide setting, or an RBAC Group's ID (prefixed `rbac_group_`) for that group's own setting. Writing the `organization` target stops the Plugin from inheriting its marketplace's default, even when the value written equals that default.
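
Both path parameters have a recognizable shape, so a client can check them before sending a write. A minimal sketch; the function name is hypothetical, and it checks only the documented prefixes, not whether the IDs exist.

```bash
# Hypothetical helper. Usage: setting_url PLUGIN_ID TARGET
setting_url() {
  case "$1" in
    plugin_?*) ;;
    *) echo "not a Plugin ID: $1" >&2; return 1 ;;
  esac

  # TARGET is the literal "organization" or a full RBAC Group ID.
  case "$2" in
    organization | rbac_group_?*) ;;
    *) echo "not a target: $2" >&2; return 1 ;;
  esac

  printf 'https://api.anthropic.com/v1/organizations/plugins/%s/installation_settings/%s\n' "$1" "$2"
}

setting_url plugin_01JyHfbRkZvD1gW7oTqXc3Ne organization
```

The check rejects the bare word `rbac_group`, which names a target type rather than a specific group.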

### Headers

- `"anthropic-version": optional string`

  The version of the Claude API you want to use. Required when the request does not send the `anthropic-beta: ce-plugins-2026-09-01` header.

  Read more about versioning and our version history [here](https://platform.claude.com/docs/en/api/versioning?sdk=http).

### Body parameters

- `installation_preference: PluginInstallationPreference`

  The installation setting to give the target for this Plugin: one of `required`, `auto_install`, `available`, `not_available`.

  - `"auto_install"`

  - `"available"`

  - `"not_available"`

  - `"required"`
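
Since the body carries a single field with four listed values, it can be validated and built in a few lines. A minimal sketch; the function name is hypothetical.

```bash
# Hypothetical helper. Usage: setting_body PREFERENCE
setting_body() {
  case "$1" in
    required | auto_install | available | not_available)
      # The listed values need no JSON escaping.
      printf '{"installation_preference": "%s"}\n' "$1"
      ;;
    *)
      echo "unlisted installation_preference: $1" >&2
      return 1
      ;;
  esac
}

setting_body required
# prints {"installation_preference": "required"}
```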

### Returns

- `PluginInstallationSetting object`

  The installation setting an organization-owned Plugin holds for one
  target. It has no ID of its own: it is addressed by the Plugin's ID and the
  target.

  - `type: "plugin_installation_setting"`

    Always `plugin_installation_setting`.

    default: plugin_installation_setting

  - `created_at: string`

    When the target was first given a setting for this Plugin.

    format: date-time

  - `installation_preference: PluginInstallationPreference`

    The setting the target holds for this Plugin. One of `required`, `auto_install`, `available`, `not_available`; a value this API does not yet name is returned as stored.

    - `"auto_install"`

    - `"available"`

    - `"not_available"`

    - `"required"`

  - `plugin_id: string`

    The Plugin's ID.

  - `target: PluginInstallationTarget`

    Whose setting this is: `organization` (the Plugin's own organization-wide setting) or `rbac_group` (one RBAC Group's own setting).

    - `PluginTargetOrganization object`

      - `type: "organization"`

        Every member of the organization.

        default: organization

    - `PluginTargetRBACGroup object`

      - `type: "rbac_group"`

        An RBAC Group.

        default: rbac_group

      - `rbac_group_id: string`

        The RBAC Group's ID.

  - `updated_at: string`

    When the target's setting last changed.

    format: date-time

### Errors

Any method can also return the general [HTTP errors](https://platform.claude.com/docs/en/api/errors?sdk=http).

Each code below is the value of `error.details.error_code` in the response body.

- `sandbox_egress_restricted` (HTTP status 403)

  The request came from a Claude sandbox with restricted network access, which is not allowed to make this request. Send it from outside the sandbox, or from a sandbox with unrestricted network access.
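
A client can branch on `error.details.error_code` to tell this error apart from other failures. A minimal sketch; the function name and messages are hypothetical, the sample body is trimmed to the documented field, and the `sed` expression stands in for a proper JSON parser.

```bash
# Hypothetical helper: reads an error response body on stdin.
explain_error() {
  local code
  # Assumption: "error_code" appears once, under error.details.
  code=$(sed -n 's/.*"error_code": *"\([^"]*\)".*/\1/p')

  case "$code" in
    sandbox_egress_restricted) echo 'retry from outside the restricted sandbox' ;;
    '') echo 'no error_code; see the general HTTP errors' ;;
    *) echo "unhandled error_code: $code" ;;
  esac
}

# Hypothetical body, reduced to the documented path.
echo '{"error": {"details": {"error_code": "sandbox_egress_restricted"}}}' | explain_error
# prints retry from outside the restricted sandbox
```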

### Example

```bash
# TARGET is "organization" or an RBAC Group's ID; -d makes this a POST request.
curl "https://api.anthropic.com/v1/organizations/plugins/$PLUGIN_ID/installation_settings/$TARGET" \
    -H 'Content-Type: application/json' \
    -H 'anthropic-version: 2026-10-21' \
    -H "Authorization: Bearer $ANTHROPIC_API_KEY" \
    -d '{
          "installation_preference": "required"
        }'
```

#### Response (200)

```json
{
  "created_at": "2026-03-14T09:26:53.589793Z",
  "installation_preference": "auto_install",
  "plugin_id": "plugin_01JyHfbRkZvD1gW7oTqXc3Ne",
  "target": {
    "type": "organization"
  },
  "type": "plugin_installation_setting",
  "updated_at": "2026-03-14T09:26:53.589793Z"
}
```

## Remove Plugin Installation Setting

**DELETE** `/v1/organizations/plugins/{plugin_id}/installation_settings/{target}`

Remove an organization-owned Plugin's own installation setting for the whole
organization or for one RBAC Group.

Removing the `organization` target returns the Plugin to its marketplace's default
installation setting and leaves the groups' settings in place. Removing a group's
setting makes the group's members fall back to the Plugin's organization-wide setting
or to the settings of their other groups.

This path returns 404 for a target that holds no setting of its own (a Plugin that
already inherits its marketplace's default holds no `organization` setting) and for a
member-owned Plugin.

A removal counts as one of the Plugin's installation-setting writes: send all of those
writes one at a time. If several arrive for the same Plugin at the same time, the server
handles them one after another and can answer some of them with `503` and
`x-should-retry: true` instead of applying them; wait a second or two and send the
removal again. A `404` on the repeat means the setting is already gone.
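
A `404` therefore means something different on a repeat than on the first attempt. A minimal sketch that keeps the two cases apart; the function name, its messages, and the cap of five attempts are assumptions for illustration.

```bash
# Hypothetical helper. Usage: remove_setting PLUGIN_ID TARGET
remove_setting() {
  local plugin_id="$1" target="$2" attempt out code
  # Assumption: give up after five attempts.
  for attempt in 1 2 3 4 5; do
    # -D - prints the response headers; -w appends the status as the last line.
    out=$(curl -sS -o /dev/null -D - -w '%{http_code}' -X DELETE \
      "https://api.anthropic.com/v1/organizations/plugins/$plugin_id/installation_settings/$target" \
      -H 'anthropic-version: 2026-10-21' \
      -H "Authorization: Bearer $ANTHROPIC_API_KEY") || return 1
    code=$(printf '%s\n' "$out" | tail -n 1)

    if [ "$code" = 200 ]; then
      echo 'removed'
      return 0
    elif [ "$code" = 404 ] && [ "$attempt" -gt 1 ]; then
      # On a repeat, 404 means the setting is already gone.
      echo 'already gone'
      return 0
    elif [ "$code" = 503 ] &&
         printf '%s\n' "$out" | grep -qi '^x-should-retry: *true'; then
      sleep 2
    else
      # Includes a first-attempt 404: no own setting, or a member-owned Plugin.
      break
    fi
  done
  echo "failed: $code"
  return 1
}
```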

**Accepted credentials:** an Admin API key with the `write:plugins` scope.

**Rate limit:** 60 requests per minute per organization, shared by all Plugins API requests that create, change, or delete something.

The `anthropic-beta: ce-plugins-2026-09-01` header is accepted but not required. A request without it must send `anthropic-version`. The Plugins API is available to Claude Enterprise organizations only. It is not available to Claude Platform (Claude Console) organizations, or to organizations with HIPAA readiness enabled.

### Path parameters

- `plugin_id: string`

  ID of the Plugin (prefixed `plugin_`).

- `target: string`

  The target whose own setting is removed: the literal `organization` for the Plugin's organization-wide setting, or an RBAC Group's ID (prefixed `rbac_group_`) for that group's own setting. Removing the `organization` setting returns the Plugin to its marketplace's default.

### Headers

- `"anthropic-version": optional string`

  The version of the Claude API you want to use. Required when the request does not send the `anthropic-beta: ce-plugins-2026-09-01` header.

  Read more about versioning and our version history [here](https://platform.claude.com/docs/en/api/versioning?sdk=http).

### Returns

- `DeletedPluginInstallationSetting object`

  Confirmation that one target's installation setting was removed, naming
  the Plugin and the target in place of an ID.

  - `type: "plugin_installation_setting_deleted"`

    Always `plugin_installation_setting_deleted`.

    default: plugin_installation_setting_deleted

  - `plugin_id: string`

    The Plugin's ID.

  - `target: PluginInstallationTarget`

    Whose setting was removed.

    - `PluginTargetOrganization object`

      - `type: "organization"`

        Every member of the organization.

        default: organization

    - `PluginTargetRBACGroup object`

      - `type: "rbac_group"`

        An RBAC Group.

        default: rbac_group

      - `rbac_group_id: string`

        The RBAC Group's ID.

### Errors

Any method can also return the general [HTTP errors](https://platform.claude.com/docs/en/api/errors?sdk=http).

Each code below is the value of `error.details.error_code` in the response body.

- `sandbox_egress_restricted` (HTTP status 403)

  The request came from a Claude sandbox with restricted network access, which is not allowed to make this request. Send it from outside the sandbox, or from a sandbox with unrestricted network access.

### Example

```bash
# TARGET is "organization" or an RBAC Group's ID.
curl "https://api.anthropic.com/v1/organizations/plugins/$PLUGIN_ID/installation_settings/$TARGET" \
    -X DELETE \
    -H 'anthropic-version: 2026-10-21' \
    -H "Authorization: Bearer $ANTHROPIC_API_KEY"
```

#### Response (200)

```json
{
  "plugin_id": "plugin_01JyHfbRkZvD1gW7oTqXc3Ne",
  "target": {
    "type": "organization"
  },
  "type": "plugin_installation_setting_deleted"
}
```

## Domain types

### Deleted Plugin Installation Setting

- `DeletedPluginInstallationSetting object`

  Confirmation that one target's installation setting was removed, naming
  the Plugin and the target in place of an ID.

  - `type: "plugin_installation_setting_deleted"`

    Always `plugin_installation_setting_deleted`.

    default: plugin_installation_setting_deleted

  - `plugin_id: string`

    The Plugin's ID.

  - `target: PluginInstallationTarget`

    Whose setting was removed.

    - `PluginTargetOrganization object`

      - `type: "organization"`

        Every member of the organization.

        default: organization

    - `PluginTargetRBACGroup object`

      - `type: "rbac_group"`

        An RBAC Group.

        default: rbac_group

      - `rbac_group_id: string`

        The RBAC Group's ID.

### Plugin Installation Setting

- `PluginInstallationSetting object`

  The installation setting an organization-owned Plugin holds for one
  target. It has no ID of its own: it is addressed by the Plugin's ID and the
  target.

  - `type: "plugin_installation_setting"`

    Always `plugin_installation_setting`.

    default: plugin_installation_setting

  - `created_at: string`

    When the target was first given a setting for this Plugin.

    format: date-time

  - `installation_preference: PluginInstallationPreference`

    The setting the target holds for this Plugin. One of `required`, `auto_install`, `available`, `not_available`; a value this API does not yet name is returned as stored.

    - `"auto_install"`

    - `"available"`

    - `"not_available"`

    - `"required"`

  - `plugin_id: string`

    The Plugin's ID.

  - `target: PluginInstallationTarget`

    Whose setting this is: `organization` (the Plugin's own organization-wide setting) or `rbac_group` (one RBAC Group's own setting).

    - `PluginTargetOrganization object`

      - `type: "organization"`

        Every member of the organization.

        default: organization

    - `PluginTargetRBACGroup object`

      - `type: "rbac_group"`

        An RBAC Group.

        default: rbac_group

      - `rbac_group_id: string`

        The RBAC Group's ID.

  - `updated_at: string`

    When the target's setting last changed.

    format: date-time
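
Because a setting has no ID of its own, the path that addresses it has to be rebuilt from `plugin_id` and `target`. A minimal sketch for a single object, assuming `rbac_group_id` is the same ID the `{target}` path segment accepts; the function name and the sample group ID are hypothetical, and the `sed` expressions stand in for a proper JSON parser.

```bash
# Hypothetical helper: reads one PluginInstallationSetting object on stdin.
setting_path() {
  local json plugin_id group_id
  json=$(cat)
  plugin_id=$(printf '%s\n' "$json" | sed -n 's/.*"plugin_id": *"\([^"]*\)".*/\1/p')

  # Only an rbac_group target carries rbac_group_id.
  group_id=$(printf '%s\n' "$json" | sed -n 's/.*"rbac_group_id": *"\([^"]*\)".*/\1/p')

  # Assumption: the group ID is usable as {target}; otherwise use the literal.
  printf '/v1/organizations/plugins/%s/installation_settings/%s\n' \
    "$plugin_id" "${group_id:-organization}"
}

# rbac_group_example is a hypothetical group ID; other fields are omitted.
echo '{"plugin_id": "plugin_01JyHfbRkZvD1gW7oTqXc3Ne", "target": {"type": "rbac_group", "rbac_group_id": "rbac_group_example"}}' | setting_path
```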