---
title: Invites
url: https://platform.claude.com/docs/en/api/organization/invites
---

# Invites

## Create Invite

**POST** `/v1/organizations/invites`

Invite a user to join the organization by email.

On plans that draw members from a finite pool of purchased seats, the invite automatically consumes a seat from the lowest tier with availability; there is no seat-tier parameter. When no seat is free, the request fails with a 400 error instead of purchasing a seat.
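
The seat rule can be modeled in a few lines, which may help predict whether an invite will succeed. This is a sketch of the described behavior, not the server's implementation; the `pick_seat_tier` helper, the tier names, and the `tier:free_seats` argument format are all hypothetical.

```bash
# Hypothetical model of the seat rule. Arguments are "tier:free_seats" pairs,
# assumed to be ordered from the lowest tier to the highest.
pick_seat_tier() {
  local entry
  for entry in "$@"; do
    # The first tier with at least one free seat is used.
    if [ "${entry##*:}" -gt 0 ]; then
      echo "${entry%%:*}"
      return 0
    fi
  done
  # No tier has a free seat: no seat is purchased and the request fails.
  echo "no free seat: expect HTTP 400" >&2
  return 1
}

pick_seat_tier tier_1:0 tier_2:3   # prints: tier_2
```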

### Headers

- `"anthropic-version": optional string`

  The version of the Claude API you want to use.

  Read more in the [versioning and version history guide](https://platform.claude.com/docs/en/api/versioning?sdk=http).

### Body parameters

- `email: string`

  Email address of the User to invite.

  format: email

- `role: "billing" or "claude_code_user" or "developer" or 2 more`

  Role for the invited User.

  The accepted values depend on the organization type. Console and API organizations accept `user`, `developer`, `billing`, and `claude_code_user`; `admin` cannot be assigned through the API. Claude Enterprise organizations accept `user` and `managed`; inviting with the `managed` role requires the `write:rbac_groups` scope in addition to `write:members`.

  - `"billing"`

  - `"claude_code_user"`

  - `"developer"`

  - `"managed"`

  - `"user"`

- `rbac_group_ids: optional array of string`

  RBAC group IDs to assign to the User when the Invite is accepted. A non-empty array is accepted only for a Claude Enterprise organization with RBAC groups, and requires the key to carry the `write:rbac_groups` scope.

  maxItems: 100
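
The `role` and `rbac_group_ids` rules interact, so a client may want to check them before sending a request. The following is a minimal sketch of such a check; the `check_invite` helper and the `console` and `enterprise` labels are hypothetical, and `enterprise` is assumed to mean a Claude Enterprise organization with RBAC groups.

```bash
# Hypothetical pre-flight check. Usage: check_invite ORG_TYPE ROLE GROUP_COUNT
# ORG_TYPE is an assumed label: "console" (Console and API) or "enterprise".
check_invite() {
  local org_type="$1" role="$2" group_count="$3"

  # Accepted roles depend on the organization type.
  case "$org_type:$role" in
    console:user|console:developer|console:billing|console:claude_code_user) ;;
    enterprise:user|enterprise:managed) ;;
    *) echo "role '$role' is not accepted for $org_type" >&2; return 1 ;;
  esac

  # rbac_group_ids holds at most 100 items.
  if [ "$group_count" -gt 100 ]; then
    echo "too many RBAC groups" >&2
    return 1
  fi

  # A non-empty rbac_group_ids is accepted only for Claude Enterprise.
  if [ "$group_count" -gt 0 ] && [ "$org_type" != enterprise ]; then
    echo "RBAC groups require Claude Enterprise" >&2
    return 1
  fi

  # The managed role and a non-empty group list both need an extra scope.
  if [ "$role" = managed ] || [ "$group_count" -gt 0 ]; then
    echo "ok: needs write:rbac_groups"
  else
    echo "ok"
  fi
}

check_invite console developer 0    # prints: ok
check_invite enterprise managed 0   # prints: ok: needs write:rbac_groups
```

Passing this check does not guarantee success, since the API also enforces seat, domain, and member limits.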

### Returns

- `OrganizationInvite object`

  - `type: "invite"`

    Object type.

    For Invites, this is always `"invite"`.

    default: invite

  - `id: string`

    ID of the Invite.

  - `accepted_at: string or null`

    RFC 3339 datetime string indicating when the Invite was accepted, or null if it has not been accepted.

    format: date-time

  - `created_by: OrganizationInviteActor or null`

    Who sent the Invite: a User, a service account, an API key, or Anthropic. Null if the sender isn't recorded.

    - `OrganizationInviteUserActor object`

      - `type: "user_actor"`

        Actor type. Always `"user_actor"` for a User.

        default: user_actor

      - `user_id: string`

        ID of the User who sent the Invite.

    - `OrganizationInviteServiceAccountActor object`

      - `type: "service_account_actor"`

        Actor type. Always `"service_account_actor"` for a service account.

        default: service_account_actor

      - `service_account_id: string`

        ID of the service account that sent the Invite.

    - `OrganizationInviteAdminAPIKeyActor object`

      - `type: "admin_api_key_actor"`

        Actor type. Always `"admin_api_key_actor"` for an Admin API key.

        default: admin_api_key_actor

      - `admin_api_key_id: string`

        ID of the Admin API key that sent the Invite.

    - `OrganizationInviteAPIActor object`

      - `type: "api_actor"`

        Actor type. Always `"api_actor"` for an API key.

        default: api_actor

      - `api_key_id: string`

        ID of the API key that sent the Invite.

    - `OrganizationInviteAnthropicActor object`

      - `type: "anthropic_actor"`

        Actor type. Always `"anthropic_actor"` for Anthropic staff.

        default: anthropic_actor

      - `email_address: unknown or null`

        Always null. Anthropic staff aren't named.

  - `email: string`

    Email of the User being invited.

  - `expires_at: string`

    RFC 3339 datetime string indicating when the Invite expires.

    format: date-time

  - `invited_at: string`

    RFC 3339 datetime string indicating when the Invite was created.

    format: date-time

  - `rbac_group_ids: array of string`

    RBAC group IDs recorded on the Invite (Claude Enterprise organizations), to be assigned to the User when the Invite is accepted. `[]` when none.

  - `role: OrganizationRole`

    Organization role of the User.

    - `"admin"`

    - `"billing"`

    - `"claude_code_user"`

    - `"developer"`

    - `"managed"`

    - `"membership_admin"`

    - `"owner"`

    - `"primary_owner"`

    - `"user"`

  - `status: "accepted" or "deleted" or "expired" or "pending"`

    Status of the Invite.

    - `"accepted"`

    - `"deleted"`

    - `"expired"`

    - `"pending"`

### Errors

Any method can also return the general [HTTP errors](https://platform.claude.com/docs/en/api/errors?sdk=http).

Each code below is the value of `error.details.error_code` in the response body.

- `already_member` (HTTP status 400)

  The email address already belongs to a user in the organization. The message names the user.

- `cannot_invite_emails_with_unverified_domains` (HTTP status 400)

  The email address's domain is not one of the verified domains of the organization's parent organization.

- `email_domain_not_allowed` (HTTP status 400)

  The organization restricts invites to an allowed list of email domains, and the list is empty or does not include the email address's domain.

- `invite_already_exists` (HTTP status 400)

  A pending invite already exists for the email address. The message names the invite.

- `org_member_limit_exceeded` (HTTP status 400)

  The organization has reached the member limit that Anthropic set for it. Pending invites count toward the limit.

- `rbac_group_grants_owner_access` (HTTP status 400)

  A role attached to an RBAC Group in the request grants owner access. This API does not add members to such a group (directly or through an invite), remove its members, or delete it. Make the change in the organization's admin settings in Claude.

- `rbac_group_owner_access_unconfirmed` (HTTP status 400)

  The API could not finish checking whether an RBAC Group in the request grants owner access, so it made no change. Retrying the same request will not help. Make the change in the organization's admin settings in Claude.

- `sandbox_egress_restricted` (HTTP status 403)

  The request came from a Claude sandbox with restricted network access, and such sandboxes are not allowed to make this request. Send it from outside the sandbox, or from a sandbox with unrestricted network access.
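
A caller can branch on `error.details.error_code` to decide what to do next. This is a minimal sketch: the `explain_invite_error` helper and its grouping of codes are hypothetical, the sample body is trimmed to the one documented field, and the `sed` extraction assumes `error_code` appears once in the body.

```bash
# Hypothetical helper: reads an error response body on stdin, prints a next step.
explain_invite_error() {
  local code
  # Assumes a single "error_code" key in the body.
  code=$(sed -n 's/.*"error_code"[[:space:]]*:[[:space:]]*"\([^"]*\)".*/\1/p')
  case "$code" in
    already_member|invite_already_exists)
      echo "skip: already a member or already invited" ;;
    cannot_invite_emails_with_unverified_domains|email_domain_not_allowed)
      echo "fix: email domain is not permitted" ;;
    org_member_limit_exceeded)
      echo "blocked: member limit reached" ;;
    rbac_group_grants_owner_access|rbac_group_owner_access_unconfirmed)
      echo "manual: use the admin settings in Claude" ;;
    sandbox_egress_restricted)
      echo "move: send from outside the restricted sandbox" ;;
    *)
      echo "other: see the general HTTP errors" ;;
  esac
}

# prints: skip: already a member or already invited
echo '{"error": {"details": {"error_code": "already_member"}}}' | explain_invite_error
```

A real JSON parser such as `jq` is sturdier than `sed`; `sed` is used here only to avoid an extra dependency.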

### Example

```bash
curl https://api.anthropic.com/v1/organizations/invites \
    -H 'Content-Type: application/json' \
    -H 'anthropic-version: 2026-10-21' \
    -H "Authorization: Bearer $ANTHROPIC_API_KEY" \
    -d '{
          "email": "user@example.com",
          "role": "user"
        }'
```

#### Response (200)

```json
{
  "id": "invite_015gWxCN9Hfg2QhZwTK7Mdeu",
  "accepted_at": "2019-12-27T18:11:19.117Z",
  "created_by": {
    "type": "user_actor",
    "user_id": "user_01WxYzAbCdEfGhJkMnPqRsTu"
  },
  "email": "user@example.com",
  "expires_at": "2024-11-20T23:58:27.427722Z",
  "invited_at": "2024-10-30T23:58:27.427722Z",
  "rbac_group_ids": [
    "string"
  ],
  "role": "admin",
  "status": "pending",
  "type": "invite"
}
```
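
For a Claude Enterprise organization with RBAC groups, a request might also set the `managed` role and a group to assign on acceptance. This sketch assumes a key that carries both `write:members` and `write:rbac_groups`; the `invite_managed_user` helper and the `$RBAC_GROUP_ID` variable are hypothetical.

```bash
# Hypothetical helper. Usage: invite_managed_user EMAIL GROUP_ID
# Assumes neither argument contains characters that need JSON escaping.
invite_managed_user() {
  local email="$1" group_id="$2"
  curl https://api.anthropic.com/v1/organizations/invites \
      -H 'Content-Type: application/json' \
      -H 'anthropic-version: 2026-10-21' \
      -H "Authorization: Bearer $ANTHROPIC_API_KEY" \
      -d "{\"email\": \"$email\", \"role\": \"managed\", \"rbac_group_ids\": [\"$group_id\"]}"
}

# Example call (RBAC_GROUP_ID is a placeholder for one of your group IDs):
# invite_managed_user user@example.com "$RBAC_GROUP_ID"
```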

## List Invites

**GET** `/v1/organizations/invites`

List the organization's invites.

### Query parameters

- `after_id: optional string`

  ID of the object to use as a cursor for pagination. When provided, returns the page of results immediately after this object.

- `before_id: optional string`

  ID of the object to use as a cursor for pagination. When provided, returns the page of results immediately before this object.

- `email: optional string`

  Filter by the email address the Invite was sent to. Matches the same way as the Users list's `email` filter (normalized, case-insensitive).

  format: email

- `limit: optional number`

  Number of items to return per page.

  Defaults to `20`. Ranges from `1` to `1000`.

  default: 20, minimum: 1, maximum: 1000

- `"roles[]": optional array of string`

  Filter to Invites whose `role` equals one of the supplied values. Repeat the parameter to supply several values; they are combined with OR.

  Accepted values depend on the organization type: Console and API organizations accept `user`, `developer`, `billing`, `admin`, and `claude_code_user`; Claude Enterprise organizations accept `user`, `owner`, `primary_owner`, `membership_admin`, and `managed`.

- `"statuses[]": optional array of "accepted" or "expired" or "pending"`

  Filter by Invite status. Repeat the parameter to supply several values; they are combined with OR. Omit it to return `pending`, `accepted`, and `expired` Invites alike.

  - `"accepted"`

  - `"expired"`

  - `"pending"`
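
The array filters are sent by repeating the parameter once per value. The sketch below asks for unaccepted invites in two roles; the `list_unaccepted_invites` helper is hypothetical, and the roles assume a Console or API organization.

```bash
# Hypothetical helper. -G appends each --data-urlencode value to the query string.
list_unaccepted_invites() {
  curl -G https://api.anthropic.com/v1/organizations/invites \
      -H 'anthropic-version: 2026-10-21' \
      -H "Authorization: Bearer $ANTHROPIC_API_KEY" \
      --data-urlencode 'statuses[]=pending' \
      --data-urlencode 'statuses[]=expired' \
      --data-urlencode 'roles[]=user' \
      --data-urlencode 'roles[]=developer' \
      --data-urlencode 'limit=100'
}

# Example call:
# list_unaccepted_invites
```

If you write the brackets directly in the URL instead, pass `-g` (`--globoff`) so that curl does not treat `[]` as a URL glob pattern.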

### Headers

- `"anthropic-version": optional string`

  The version of the Claude API you want to use.

  Read more in the [versioning and version history guide](https://platform.claude.com/docs/en/api/versioning?sdk=http).

### Returns

- `data: array of OrganizationInvite`

  - `type: "invite"`

    Object type.

    For Invites, this is always `"invite"`.

    default: invite

  - `id: string`

    ID of the Invite.

  - `accepted_at: string or null`

    RFC 3339 datetime string indicating when the Invite was accepted, or null if it has not been accepted.

    format: date-time

  - `created_by: OrganizationInviteActor or null`

    Who sent the Invite: a User, a service account, an API key, or Anthropic. Null if the sender isn't recorded.

    - `OrganizationInviteUserActor object`

      - `type: "user_actor"`

        Actor type. Always `"user_actor"` for a User.

        default: user_actor

      - `user_id: string`

        ID of the User who sent the Invite.

    - `OrganizationInviteServiceAccountActor object`

      - `type: "service_account_actor"`

        Actor type. Always `"service_account_actor"` for a service account.

        default: service_account_actor

      - `service_account_id: string`

        ID of the service account that sent the Invite.

    - `OrganizationInviteAdminAPIKeyActor object`

      - `type: "admin_api_key_actor"`

        Actor type. Always `"admin_api_key_actor"` for an Admin API key.

        default: admin_api_key_actor

      - `admin_api_key_id: string`

        ID of the Admin API key that sent the Invite.

    - `OrganizationInviteAPIActor object`

      - `type: "api_actor"`

        Actor type. Always `"api_actor"` for an API key.

        default: api_actor

      - `api_key_id: string`

        ID of the API key that sent the Invite.

    - `OrganizationInviteAnthropicActor object`

      - `type: "anthropic_actor"`

        Actor type. Always `"anthropic_actor"` for Anthropic staff.

        default: anthropic_actor

      - `email_address: unknown or null`

        Always null. Anthropic staff aren't named.

  - `email: string`

    Email of the User being invited.

  - `expires_at: string`

    RFC 3339 datetime string indicating when the Invite expires.

    format: date-time

  - `invited_at: string`

    RFC 3339 datetime string indicating when the Invite was created.

    format: date-time

  - `rbac_group_ids: array of string`

    RBAC group IDs recorded on the Invite (Claude Enterprise organizations), to be assigned to the User when the Invite is accepted. `[]` when none.

  - `role: OrganizationRole`

    Organization role of the User.

    - `"admin"`

    - `"billing"`

    - `"claude_code_user"`

    - `"developer"`

    - `"managed"`

    - `"membership_admin"`

    - `"owner"`

    - `"primary_owner"`

    - `"user"`

  - `status: "accepted" or "deleted" or "expired" or "pending"`

    Status of the Invite.

    - `"accepted"`

    - `"deleted"`

    - `"expired"`

    - `"pending"`

- `first_id: string or null`

  First ID in the `data` list. Can be used as the `before_id` for the previous page.

- `has_more: boolean`

  Indicates whether there are more results in the requested page direction.

- `last_id: string or null`

  Last ID in the `data` list. Can be used as the `after_id` for the next page.
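
To read every invite, a client can pass each page's `last_id` as the next request's `after_id` until `has_more` is false. This is a minimal sketch of that forward cursor loop; the `list_all_invites` helper is hypothetical, and it assumes invite IDs are safe to place in a URL unescaped and that `has_more` and `last_id` each appear once per response.

```bash
# Hypothetical helper: prints each page of invites as raw JSON.
list_all_invites() {
  local base="https://api.anthropic.com/v1/organizations/invites"
  local after_id="" page
  while :; do
    # Add after_id only once a cursor is known (assumed URL-safe).
    page=$(curl -sS --fail "$base?limit=1000${after_id:+&after_id=$after_id}" \
        -H 'anthropic-version: 2026-10-21' \
        -H "Authorization: Bearer $ANTHROPIC_API_KEY") || return 1
    printf '%s\n' "$page"

    # Stop when the response does not report more results.
    printf '%s\n' "$page" | grep -Eq '"has_more"[[:space:]]*:[[:space:]]*true' || break

    # Use last_id as the next cursor; stop if it is null or missing.
    after_id=$(printf '%s\n' "$page" |
        sed -n 's/.*"last_id"[[:space:]]*:[[:space:]]*"\([^"]*\)".*/\1/p')
    [ -n "$after_id" ] || break
  done
}

# Example call:
# list_all_invites
```

Paging backward works the same way with `first_id` and `before_id`.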

### Example

```bash
curl https://api.anthropic.com/v1/organizations/invites \
    -H 'anthropic-version: 2026-10-21' \
    -H "Authorization: Bearer $ANTHROPIC_API_KEY"
```

#### Response (200)

```json
{
  "data": [
    {
      "id": "invite_015gWxCN9Hfg2QhZwTK7Mdeu",
      "accepted_at": "2019-12-27T18:11:19.117Z",
      "created_by": {
        "type": "user_actor",
        "user_id": "user_01WxYzAbCdEfGhJkMnPqRsTu"
      },
      "email": "user@example.com",
      "expires_at": "2024-11-20T23:58:27.427722Z",
      "invited_at": "2024-10-30T23:58:27.427722Z",
      "rbac_group_ids": [
        "string"
      ],
      "role": "admin",
      "status": "pending",
      "type": "invite"
    }
  ],
  "first_id": "first_id",
  "has_more": true,
  "last_id": "last_id"
}
```

## Get Invite

**GET** `/v1/organizations/invites/{invite_id}`

Retrieve an invite by ID.

### Path parameters

- `invite_id: string`

  ID of the Invite.

### Headers

- `"anthropic-version": optional string`

  The version of the Claude API you want to use.

  Read more in the [versioning and version history guide](https://platform.claude.com/docs/en/api/versioning?sdk=http).

### Returns

- `OrganizationInvite object`

  - `type: "invite"`

    Object type.

    For Invites, this is always `"invite"`.

    default: invite

  - `id: string`

    ID of the Invite.

  - `accepted_at: string or null`

    RFC 3339 datetime string indicating when the Invite was accepted, or null if it has not been accepted.

    format: date-time

  - `created_by: OrganizationInviteActor or null`

    Who sent the Invite: a User, a service account, an API key, or Anthropic. Null if the sender isn't recorded.

    - `OrganizationInviteUserActor object`

      - `type: "user_actor"`

        Actor type. Always `"user_actor"` for a User.

        default: user_actor

      - `user_id: string`

        ID of the User who sent the Invite.

    - `OrganizationInviteServiceAccountActor object`

      - `type: "service_account_actor"`

        Actor type. Always `"service_account_actor"` for a service account.

        default: service_account_actor

      - `service_account_id: string`

        ID of the service account that sent the Invite.

    - `OrganizationInviteAdminAPIKeyActor object`

      - `type: "admin_api_key_actor"`

        Actor type. Always `"admin_api_key_actor"` for an Admin API key.

        default: admin_api_key_actor

      - `admin_api_key_id: string`

        ID of the Admin API key that sent the Invite.

    - `OrganizationInviteAPIActor object`

      - `type: "api_actor"`

        Actor type. Always `"api_actor"` for an API key.

        default: api_actor

      - `api_key_id: string`

        ID of the API key that sent the Invite.

    - `OrganizationInviteAnthropicActor object`

      - `type: "anthropic_actor"`

        Actor type. Always `"anthropic_actor"` for Anthropic staff.

        default: anthropic_actor

      - `email_address: unknown or null`

        Always null. Anthropic staff aren't named.

  - `email: string`

    Email of the User being invited.

  - `expires_at: string`

    RFC 3339 datetime string indicating when the Invite expires.

    format: date-time

  - `invited_at: string`

    RFC 3339 datetime string indicating when the Invite was created.

    format: date-time

  - `rbac_group_ids: array of string`

    RBAC group IDs recorded on the Invite (Claude Enterprise organizations), to be assigned to the User when the Invite is accepted. `[]` when none.

  - `role: OrganizationRole`

    Organization role of the User.

    - `"admin"`

    - `"billing"`

    - `"claude_code_user"`

    - `"developer"`

    - `"managed"`

    - `"membership_admin"`

    - `"owner"`

    - `"primary_owner"`

    - `"user"`

  - `status: "accepted" or "deleted" or "expired" or "pending"`

    Status of the Invite.

    - `"accepted"`

    - `"deleted"`

    - `"expired"`

    - `"pending"`

### Example

```bash
curl "https://api.anthropic.com/v1/organizations/invites/$INVITE_ID" \
    -H 'anthropic-version: 2026-10-21' \
    -H "Authorization: Bearer $ANTHROPIC_API_KEY"
```

#### Response (200)

```json
{
  "id": "invite_015gWxCN9Hfg2QhZwTK7Mdeu",
  "accepted_at": "2019-12-27T18:11:19.117Z",
  "created_by": {
    "type": "user_actor",
    "user_id": "user_01WxYzAbCdEfGhJkMnPqRsTu"
  },
  "email": "user@example.com",
  "expires_at": "2024-11-20T23:58:27.427722Z",
  "invited_at": "2024-10-30T23:58:27.427722Z",
  "rbac_group_ids": [
    "string"
  ],
  "role": "admin",
  "status": "pending",
  "type": "invite"
}
```

## Delete Invite

**DELETE** `/v1/organizations/invites/{invite_id}`

Delete a pending invite.

### Path parameters

- `invite_id: string`

  ID of the Invite.

### Headers

- `"anthropic-version": optional string`

  The version of the Claude API you want to use.

  Read more in the [versioning and version history guide](https://platform.claude.com/docs/en/api/versioning?sdk=http).

### Returns

- `type: "invite_deleted"`

  Deleted object type.

  For Invites, this is always `"invite_deleted"`.

  default: invite_deleted

- `invite_id: string`

  ID of the Invite.

- `id: string`

  **Deprecated**: Use `invite_id` instead; `id` always has the same value.

  ID of the Invite.

### Errors

Any method can also return the general [HTTP errors](https://platform.claude.com/docs/en/api/errors?sdk=http).

Each code below is the value of `error.details.error_code` in the response body.

- `sandbox_egress_restricted` (HTTP status 403)

  The request came from a Claude sandbox with restricted network access, and such sandboxes are not allowed to make this request. Send it from outside the sandbox, or from a sandbox with unrestricted network access.

### Example

```bash
curl "https://api.anthropic.com/v1/organizations/invites/$INVITE_ID" \
    -X DELETE \
    -H 'anthropic-version: 2026-10-21' \
    -H "Authorization: Bearer $ANTHROPIC_API_KEY"
```

#### Response (200)

```json
{
  "id": "invite_015gWxCN9Hfg2QhZwTK7Mdeu",
  "invite_id": "invite_015gWxCN9Hfg2QhZwTK7Mdeu",
  "type": "invite_deleted"
}
```
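
Because this endpoint deletes pending invites, a script may want to retrieve the invite first and delete it only when its `status` is `pending`. This is a minimal sketch; the `revoke_if_pending` helper is hypothetical, and it assumes `status` appears once in the retrieved invite.

```bash
# Hypothetical helper. Usage: revoke_if_pending INVITE_ID
revoke_if_pending() {
  local url="https://api.anthropic.com/v1/organizations/invites/$1"
  local invite invite_status

  # Retrieve the invite; give up on any HTTP error.
  invite=$(curl -sS --fail "$url" \
      -H 'anthropic-version: 2026-10-21' \
      -H "Authorization: Bearer $ANTHROPIC_API_KEY") || return 1

  # Assumes a single "status" key in the body.
  invite_status=$(printf '%s\n' "$invite" |
      sed -n 's/.*"status"[[:space:]]*:[[:space:]]*"\([^"]*\)".*/\1/p')

  if [ "$invite_status" != pending ]; then
    echo "skipped: status is $invite_status"
    return 0
  fi

  curl -sS --fail "$url" \
      -X DELETE \
      -H 'anthropic-version: 2026-10-21' \
      -H "Authorization: Bearer $ANTHROPIC_API_KEY"
}

# Example call:
# revoke_if_pending "$INVITE_ID"
```

The invite could be accepted between the two calls, so callers should still check the result of the `DELETE` request.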

## Domain types

### Already Member Error Details

- `AlreadyMemberErrorDetails object`

  - `error_code: "already_member"`

### Cannot Invite Emails With Unverified Domains Error Details

- `CannotInviteEmailsWithUnverifiedDomainsErrorDetails object`

  - `error_code: "cannot_invite_emails_with_unverified_domains"`

### Email Domain Not Allowed Error Details

- `EmailDomainNotAllowedErrorDetails object`

  - `error_code: "email_domain_not_allowed"`

### Invite Already Exists Error Details

- `InviteAlreadyExistsErrorDetails object`

  - `error_code: "invite_already_exists"`

### Organization Invite

- `OrganizationInvite object`

  - `type: "invite"`

    Object type.

    For Invites, this is always `"invite"`.

    default: invite

  - `id: string`

    ID of the Invite.

  - `accepted_at: string or null`

    RFC 3339 datetime string indicating when the Invite was accepted, or null if it has not been accepted.

    format: date-time

  - `created_by: OrganizationInviteActor or null`

    Who sent the Invite: a User, a service account, an API key, or Anthropic. Null if the sender isn't recorded.

    - `OrganizationInviteUserActor object`

      - `type: "user_actor"`

        Actor type. Always `"user_actor"` for a User.

        default: user_actor

      - `user_id: string`

        ID of the User who sent the Invite.

    - `OrganizationInviteServiceAccountActor object`

      - `type: "service_account_actor"`

        Actor type. Always `"service_account_actor"` for a service account.

        default: service_account_actor

      - `service_account_id: string`

        ID of the service account that sent the Invite.

    - `OrganizationInviteAdminAPIKeyActor object`

      - `type: "admin_api_key_actor"`

        Actor type. Always `"admin_api_key_actor"` for an Admin API key.

        default: admin_api_key_actor

      - `admin_api_key_id: string`

        ID of the Admin API key that sent the Invite.

    - `OrganizationInviteAPIActor object`

      - `type: "api_actor"`

        Actor type. Always `"api_actor"` for an API key.

        default: api_actor

      - `api_key_id: string`

        ID of the API key that sent the Invite.

    - `OrganizationInviteAnthropicActor object`

      - `type: "anthropic_actor"`

        Actor type. Always `"anthropic_actor"` for Anthropic staff.

        default: anthropic_actor

      - `email_address: unknown or null`

        Always null. Anthropic staff aren't named.

  - `email: string`

    Email of the User being invited.

  - `expires_at: string`

    RFC 3339 datetime string indicating when the Invite expires.

    format: date-time

  - `invited_at: string`

    RFC 3339 datetime string indicating when the Invite was created.

    format: date-time

  - `rbac_group_ids: array of string`

    RBAC group IDs recorded on the Invite (Claude Enterprise organizations), to be assigned to the User when the Invite is accepted. `[]` when none.

  - `role: OrganizationRole`

    Organization role of the User.

    - `"admin"`

    - `"billing"`

    - `"claude_code_user"`

    - `"developer"`

    - `"managed"`

    - `"membership_admin"`

    - `"owner"`

    - `"primary_owner"`

    - `"user"`

  - `status: "accepted" or "deleted" or "expired" or "pending"`

    Status of the Invite.

    - `"accepted"`

    - `"deleted"`

    - `"expired"`

    - `"pending"`

### Organization Invite Actor

- `OrganizationInviteActor = OrganizationInviteUserActor or OrganizationInviteServiceAccountActor or OrganizationInviteAdminAPIKeyActor or 2 more`

  - `OrganizationInviteUserActor object`

    - `type: "user_actor"`

      Actor type. Always `"user_actor"` for a User.

      default: user_actor

    - `user_id: string`

      ID of the User who sent the Invite.

  - `OrganizationInviteServiceAccountActor object`

    - `type: "service_account_actor"`

      Actor type. Always `"service_account_actor"` for a service account.

      default: service_account_actor

    - `service_account_id: string`

      ID of the service account that sent the Invite.

  - `OrganizationInviteAdminAPIKeyActor object`

    - `type: "admin_api_key_actor"`

      Actor type. Always `"admin_api_key_actor"` for an Admin API key.

      default: admin_api_key_actor

    - `admin_api_key_id: string`

      ID of the Admin API key that sent the Invite.

  - `OrganizationInviteAPIActor object`

    - `type: "api_actor"`

      Actor type. Always `"api_actor"` for an API key.

      default: api_actor

    - `api_key_id: string`

      ID of the API key that sent the Invite.

  - `OrganizationInviteAnthropicActor object`

    - `type: "anthropic_actor"`

      Actor type. Always `"anthropic_actor"` for Anthropic staff.

      default: anthropic_actor

    - `email_address: unknown or null`

      Always null. Anthropic staff aren't named.
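
The `type` field tells a client which variant it received and therefore which ID field to read. This is a minimal sketch of that dispatch; the `json_field` and `describe_sender` helpers are hypothetical, and the input is assumed to be the `created_by` value alone, not the whole Invite.

```bash
# Hypothetical helper: prints the string value of KEY. Usage: json_field KEY JSON
# Assumes a flat object whose values contain no escaped quotes.
json_field() {
  printf '%s\n' "$2" | sed -n "s/.*\"$1\"[[:space:]]*:[[:space:]]*\"\([^\"]*\)\".*/\1/p"
}

# Hypothetical helper: takes the created_by value and names the sender.
describe_sender() {
  case "$(json_field type "$1")" in
    user_actor)            echo "user $(json_field user_id "$1")" ;;
    service_account_actor) echo "service account $(json_field service_account_id "$1")" ;;
    admin_api_key_actor)   echo "Admin API key $(json_field admin_api_key_id "$1")" ;;
    api_actor)             echo "API key $(json_field api_key_id "$1")" ;;
    anthropic_actor)       echo "Anthropic staff" ;;  # no identifier is exposed
    *)                     echo "unknown sender" ;;   # null or unrecognized type
  esac
}

# prints: user user_01WxYzAbCdEfGhJkMnPqRsTu
describe_sender '{"type": "user_actor", "user_id": "user_01WxYzAbCdEfGhJkMnPqRsTu"}'
describe_sender 'null'   # prints: unknown sender
```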

### Organization Invite Admin API Key Actor

- `OrganizationInviteAdminAPIKeyActor object`

  - `type: "admin_api_key_actor"`

    Actor type. Always `"admin_api_key_actor"` for an Admin API key.

    default: admin_api_key_actor

  - `admin_api_key_id: string`

    ID of the Admin API key that sent the Invite.

### Organization Invite Anthropic Actor

- `OrganizationInviteAnthropicActor object`

  - `type: "anthropic_actor"`

    Actor type. Always `"anthropic_actor"` for Anthropic staff.

    default: anthropic_actor

  - `email_address: unknown or null`

    Always null. Anthropic staff aren't named.

### Organization Invite API Actor

- `OrganizationInviteAPIActor object`

  - `type: "api_actor"`

    Actor type. Always `"api_actor"` for an API key.

    default: api_actor

  - `api_key_id: string`

    ID of the API key that sent the Invite.

### Organization Invite Service Account Actor

- `OrganizationInviteServiceAccountActor object`

  - `type: "service_account_actor"`

    Actor type. Always `"service_account_actor"` for a service account.

    default: service_account_actor

  - `service_account_id: string`

    ID of the service account that sent the Invite.

### Organization Invite User Actor

- `OrganizationInviteUserActor object`

  - `type: "user_actor"`

    Actor type. Always `"user_actor"` for a User.

    default: user_actor

  - `user_id: string`

    ID of the User who sent the Invite.

### Invite Delete Response

- `InviteDeleteResponse object`

  - `type: "invite_deleted"`

    Deleted object type.

    For Invites, this is always `"invite_deleted"`.

    default: invite_deleted

  - `invite_id: string`

    ID of the Invite.

  - `id: string`

    **Deprecated**: Use `invite_id` instead; `id` always has the same value.

    ID of the Invite.

## Errors

### already_member

HTTP status 400

- `error_code: "already_member"`

  The email address already belongs to a user in the organization. The message names the user.

  - `details: AlreadyMemberErrorDetails`

    - `error_code: "already_member"`

### cannot_invite_emails_with_unverified_domains

HTTP status 400

- `error_code: "cannot_invite_emails_with_unverified_domains"`

  The email address's domain is not one of the verified domains of the organization's parent organization.

  - `details: CannotInviteEmailsWithUnverifiedDomainsErrorDetails`

    - `error_code: "cannot_invite_emails_with_unverified_domains"`

### email_domain_not_allowed

HTTP status 400

- `error_code: "email_domain_not_allowed"`

  The organization restricts invites to an allowed list of email domains, and the list is empty or does not include the email address's domain.

  - `details: EmailDomainNotAllowedErrorDetails`

    - `error_code: "email_domain_not_allowed"`

### invite_already_exists

HTTP status 400

- `error_code: "invite_already_exists"`

  A pending invite already exists for the email address. The message names the invite.

  - `details: InviteAlreadyExistsErrorDetails`

    - `error_code: "invite_already_exists"`