---
title: Issuers
url: https://platform.claude.com/docs/en/api/organization/federation/issuers
---

# Issuers

## Create Federation Issuer

**POST** `/v1/organizations/federation_issuers`

**Requires an OAuth access token with the `org:admin` scope**, from `ant auth login --scope org:admin` or a workload identity federation rule; Admin API keys are not accepted. See [Manage WIF with the Admin API](https://platform.claude.com/docs/en/manage-claude/wif-admin-api?sdk=http).

Register an OIDC issuer that Anthropic will trust for workload identity
federation in your organization.

The `jwks` field controls how the issuer's signing keys are obtained and
takes one of three shapes selected by `type`: `discovery` (resolve keys
through OIDC discovery), `explicit_url` (fetch keys from a fixed JWKS
URL), or `inline` (provide a static key set). When `jwks.type` is
`discovery` and no `discovery_base` is set, the issuer URL must be
publicly reachable over HTTPS so Anthropic can fetch the discovery
document; for `explicit_url` and `inline` modes the issuer URL is only
matched as the JWT's `iss` claim and is not fetched.
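
The three shapes differ only in where the keys come from. The sketch below builds a request body for each `jwks.type` using the field names documented on this page. The `issuer_body` helper, the issuer name, and the URLs are hypothetical, and the sketch assumes the string values need no JSON escaping.

```bash
# Hypothetical helper: print a create-issuer request body for one jwks type.
# Assumption: name and URLs contain no quotes or backslashes (no JSON escaping is done).
issuer_body() {
  local name="$1" issuer_url="$2" jwks_type="$3" key_source="${4:-}" jwks
  case "$jwks_type" in
    discovery)
      if [ -n "$key_source" ]; then
        # key_source is the discovery_base, used when it differs from issuer_url.
        jwks=$(printf '{"type":"discovery","discovery_base":"%s"}' "$key_source")
      else
        jwks='{"type":"discovery"}'
      fi
      ;;
    explicit_url)
      # key_source is the fixed JWKS endpoint.
      jwks=$(printf '{"type":"explicit_url","url":"%s"}' "$key_source")
      ;;
    inline)
      # key_source is a raw JSON array holding at least one JWK object.
      jwks=$(printf '{"type":"inline","keys":%s}' "$key_source")
      ;;
    *)
      echo "unknown jwks type: $jwks_type" >&2
      return 1
      ;;
  esac
  printf '{"name":"%s","issuer_url":"%s","jwks":%s}\n' "$name" "$issuer_url" "$jwks"
}

# Hypothetical private issuer: its URL is only matched against iss, and keys come from a fixed URL.
issuer_body internal-idp https://idp.example.internal explicit_url https://keys.example.com/jwks.json
```

The output can be passed to `curl` with `-d "$(issuer_body ...)"`.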

### Headers

- `"anthropic-version": optional string`

  The version of the Claude API you want to use.

  See [API versioning](https://platform.claude.com/docs/en/api/versioning?sdk=http) for details and the version history.

### Body parameters

- `issuer_url: string`

  The `iss` claim value that incoming JWTs must match exactly.

  minLength: 1

- `name: string`

  Slug identifier (lowercase, digits, hyphens). Unique within the organization; a duplicate name returns 409.

  minLength: 1, maxLength: 255

- `check_jti: optional boolean or null`

  Whether the jwt-bearer exchange enforces single use of each `jti` value (replay protection) for tokens from this issuer. Defaults to true. Applies only to assertions that carry a `jti` claim; assertions without one are accepted with no single-use check.

- `jwks: optional JWKSDiscovery or JWKSExplicitURL or JWKSInline`

  How signing keys are obtained. Defaults to OIDC discovery.

  - `JWKSDiscovery object`

    JWKS via the issuer's OIDC discovery document.

    - `type: "discovery"`

    - `ca_cert_pem: optional string or null`

      Optional custom CA (PEM) for TLS verification of the JWKS fetch.

      maxLength: 8192

    - `discovery_base: optional string or null`

      Set when the discovery URL differs from `issuer_url`.

  - `JWKSExplicitURL object`

    JWKS fetched from a fixed endpoint.

    - `type: "explicit_url"`

    - `url: string`

      JWKS endpoint.

      minLength: 1

    - `ca_cert_pem: optional string or null`

      Optional custom CA (PEM) for TLS verification of the JWKS fetch.

      maxLength: 8192

  - `JWKSInline object`

    JWKS supplied directly; no network fetch.

    - `type: "inline"`

    - `keys: array of map[unknown]`

      Inline JWK objects.

      minItems: 1

- `max_jwt_lifetime_seconds: optional number or null`

  Maximum allowed time between `iat` and `exp` for assertions from this issuer (1 to 176400 seconds, i.e. up to 49h). Defaults to 3600 (1h). Assertions must carry both `iat` and `exp`; an assertion without `iat` is rejected.

  minimum: 1, maximum: 176400
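
To choose a value for `max_jwt_lifetime_seconds`, compare it with the `exp - iat` difference of the tokens your issuer mints. The following is a minimal local check, not Anthropic's validation logic. The `lifetime_ok` helper and the timestamps are hypothetical, and treating the limit as inclusive is an assumption.

```bash
# Hypothetical helper: succeed if a token's iat-to-exp span fits the issuer's limit.
# Arguments: iat, exp (Unix seconds), and the limit (defaults to 3600, as documented).
lifetime_ok() {
  local iat="$1" exp="$2" max="${3:-3600}"
  # Both claims are required.
  if [ -z "$iat" ] || [ -z "$exp" ]; then
    return 1
  fi
  # Assumption: a span exactly equal to the limit is allowed.
  [ $((exp - iat)) -le "$max" ]
}

lifetime_ok 1700000000 1700000600 && echo "10 minute token fits the default limit"
lifetime_ok 1700000000 1700007200 || echo "2 hour token exceeds the default limit"
```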

### Returns

- `FederationIssuer object`

  Registered external OIDC identity provider.

  Records an external IdP the organization trusts for the RFC 7523
  jwt-bearer grant. The `issuer_url` must match the JWT `iss` claim exactly.

  - `type: "federation_issuer"`

    default: federation_issuer

  - `id: string`

    Tagged ID of the federation issuer.

  - `archived_at: string or null`

    If set, all rules referencing this issuer reject token exchange.

    format: date-time

  - `archived_by_actor_id: string or null`

    Tagged ID (`user_`/`svac_`) of the actor that archived this issuer.

  - `check_jti: boolean`

    Whether the jwt-bearer exchange enforces single use of each `jti` value (replay protection) for tokens from this issuer. Applies only to assertions that carry a `jti` claim; assertions without one are accepted with no single-use check.

  - `created_at: string`

    When this issuer was created.

    format: date-time

  - `created_by_actor_id: string or null`

    Tagged ID (`user_`/`svac_`) of the actor that created this issuer.

  - `issuer_url: string`

    The `iss` claim value. Incoming JWTs must match exactly.

  - `jwks: JWKSDiscovery or JWKSExplicitURL or JWKSInline`

    How signing keys are obtained for signature verification.

    - `JWKSDiscovery object`

      JWKS via the issuer's OIDC discovery document.

      - `type: "discovery"`

      - `ca_cert_pem: optional string or null`

        Optional custom CA (PEM) for TLS verification of the JWKS fetch.

        maxLength: 8192

      - `discovery_base: optional string or null`

        Set when the discovery URL differs from `issuer_url`.

    - `JWKSExplicitURL object`

      JWKS fetched from a fixed endpoint.

      - `type: "explicit_url"`

      - `url: string`

        JWKS endpoint.

        minLength: 1

      - `ca_cert_pem: optional string or null`

        Optional custom CA (PEM) for TLS verification of the JWKS fetch.

        maxLength: 8192

    - `JWKSInline object`

      JWKS supplied directly; no network fetch.

      - `type: "inline"`

      - `keys: array of map[unknown]`

        Inline JWK objects.

        minItems: 1

  - `jwks_polling_disabled_at: string or null`

    If set, Anthropic's JWKS poller has paused polling for this issuer after repeated fetch failures. Re-enable by sending `jwks_polling_disabled: false` via the issuer update endpoint (POST) once the upstream JWKS endpoint is fixed. You may need a Console session for this if the issuer backs a rule with any scope other than `workspace:developer` or `workspace:inference`. See [Permissions and constraints](https://platform.claude.com/docs/en/manage-claude/wif-admin-api?sdk=http#permissions-and-constraints).

    format: date-time

  - `max_jwt_lifetime_seconds: number`

    Maximum allowed time between `iat` and `exp` for assertions from this issuer (1 to 176400 seconds, i.e. up to 49h). Assertions must carry both `iat` and `exp`; an assertion without `iat` is rejected.

  - `name: string`

    Admin-chosen slug identifier.

  - `poll_status: FederationIssuerPollStatus or null`

    Live state of Anthropic's JWKS polling for this issuer. Populated on both single-issuer retrieval and list responses, including archived issuers. Typically null for inline-key issuers (no polling), or when poll status is temporarily unavailable or polling has not started yet.

    - `consecutive_failures: number`

      Consecutive fetch failures since the last success.

    - `last_fetched_at: string or null`

      When the last successful fetch completed.

      format: date-time

    - `next_poll_at: string or null`

      When the next fetch is scheduled. Null if paused.

      format: date-time

  - `updated_at: string`

    When this issuer was last updated.

    format: date-time

  - `updated_by_actor_id: string or null`

    Tagged ID (`user_`/`svac_`) of the actor that last updated this issuer.

### Errors

Any method can also return the general [HTTP errors](https://platform.claude.com/docs/en/api/errors?sdk=http).

Each code below is the value of `error.details.error_code` in the response body.

- `sandbox_egress_restricted` (HTTP status 403)

  The request came from a Claude sandbox with restricted network access, and such sandboxes cannot call this endpoint. Send it from outside the sandbox, or from a sandbox with unrestricted network access.
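
A script can branch on `error.details.error_code` instead of the HTTP status alone. In this sketch the `explain_error` helper is hypothetical, the sample body is reduced to the one documented path, and the `sed` match assumes `error_code` appears once in the body; a JSON parser is more robust.

```bash
# Hypothetical helper: print a hint for an error response body passed as $1.
explain_error() {
  local code
  # Assumption: "error_code" occurs once, with its value on the same line.
  code=$(printf '%s\n' "$1" | sed -n 's/.*"error_code": *"\([^"]*\)".*/\1/p')
  case "$code" in
    sandbox_egress_restricted)
      echo "resend from outside the sandbox or from an unrestricted sandbox"
      ;;
    *)
      echo "see the general HTTP errors"
      ;;
  esac
}

# Abbreviated sample body containing only error.details.error_code.
explain_error '{"error":{"details":{"error_code":"sandbox_egress_restricted"}}}'
```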

### Example

```bash
curl https://api.anthropic.com/v1/organizations/federation_issuers \
    -H 'Content-Type: application/json' \
    -H 'anthropic-version: 2026-10-21' \
    -H "Authorization: Bearer $ANTHROPIC_API_KEY" \
    -d '{
          "issuer_url": "https://token.actions.githubusercontent.com",
          "name": "github-actions"
        }'
```

#### Response (200)

```json
{
  "id": "fdis_01SDCCSbTxrXDpWc1phhtcfK",
  "archived_at": "2019-12-27T18:11:19.117Z",
  "archived_by_actor_id": "archived_by_actor_id",
  "check_jti": true,
  "created_at": "2024-10-30T23:58:27.427722Z",
  "created_by_actor_id": "created_by_actor_id",
  "issuer_url": "https://token.actions.githubusercontent.com",
  "jwks": {
    "type": "discovery",
    "ca_cert_pem": "ca_cert_pem",
    "discovery_base": "discovery_base"
  },
  "jwks_polling_disabled_at": "2019-12-27T18:11:19.117Z",
  "max_jwt_lifetime_seconds": 0,
  "name": "github-actions",
  "poll_status": {
    "consecutive_failures": 0,
    "last_fetched_at": "2019-12-27T18:11:19.117Z",
    "next_poll_at": "2019-12-27T18:11:19.117Z"
  },
  "type": "federation_issuer",
  "updated_at": "2024-10-30T23:58:27.427722Z",
  "updated_by_actor_id": "updated_by_actor_id"
}
```

## List Federation Issuers

**GET** `/v1/organizations/federation_issuers`

**Requires an OAuth access token with the `org:admin` scope**, from `ant auth login --scope org:admin` or a workload identity federation rule; Admin API keys are not accepted. See [Manage WIF with the Admin API](https://platform.claude.com/docs/en/manage-claude/wif-admin-api?sdk=http).

List federation issuers in your organization.

Archived issuers are excluded unless `include_archived=true`.

### Query parameters

- `include_archived: optional boolean`

  Include archived resources. Defaults to false.

  default: false

- `limit: optional number`

  Number of results per page.

  default: 20, minimum: 1, maximum: 100

- `page: optional string`

  Opaque cursor from a previous response's `next_page`.

### Headers

- `"anthropic-version": optional string`

  The version of the Claude API you want to use.

  See [API versioning](https://platform.claude.com/docs/en/api/versioning?sdk=http) for details and the version history.

### Returns

- `data: array of FederationIssuer`

  - `type: "federation_issuer"`

    default: federation_issuer

  - `id: string`

    Tagged ID of the federation issuer.

  - `archived_at: string or null`

    If set, all rules referencing this issuer reject token exchange.

    format: date-time

  - `archived_by_actor_id: string or null`

    Tagged ID (`user_`/`svac_`) of the actor that archived this issuer.

  - `check_jti: boolean`

    Whether the jwt-bearer exchange enforces single use of each `jti` value (replay protection) for tokens from this issuer. Applies only to assertions that carry a `jti` claim; assertions without one are accepted with no single-use check.

  - `created_at: string`

    When this issuer was created.

    format: date-time

  - `created_by_actor_id: string or null`

    Tagged ID (`user_`/`svac_`) of the actor that created this issuer.

  - `issuer_url: string`

    The `iss` claim value. Incoming JWTs must match exactly.

  - `jwks: JWKSDiscovery or JWKSExplicitURL or JWKSInline`

    How signing keys are obtained for signature verification.

    - `JWKSDiscovery object`

      JWKS via the issuer's OIDC discovery document.

      - `type: "discovery"`

      - `ca_cert_pem: optional string or null`

        Optional custom CA (PEM) for TLS verification of the JWKS fetch.

        maxLength: 8192

      - `discovery_base: optional string or null`

        Set when the discovery URL differs from `issuer_url`.

    - `JWKSExplicitURL object`

      JWKS fetched from a fixed endpoint.

      - `type: "explicit_url"`

      - `url: string`

        JWKS endpoint.

        minLength: 1

      - `ca_cert_pem: optional string or null`

        Optional custom CA (PEM) for TLS verification of the JWKS fetch.

        maxLength: 8192

    - `JWKSInline object`

      JWKS supplied directly; no network fetch.

      - `type: "inline"`

      - `keys: array of map[unknown]`

        Inline JWK objects.

        minItems: 1

  - `jwks_polling_disabled_at: string or null`

    If set, Anthropic's JWKS poller has paused polling for this issuer after repeated fetch failures. Re-enable by sending `jwks_polling_disabled: false` via the issuer update endpoint (POST) once the upstream JWKS endpoint is fixed. You may need a Console session for this if the issuer backs a rule with any scope other than `workspace:developer` or `workspace:inference`. See [Permissions and constraints](https://platform.claude.com/docs/en/manage-claude/wif-admin-api?sdk=http#permissions-and-constraints).

    format: date-time

  - `max_jwt_lifetime_seconds: number`

    Maximum allowed time between `iat` and `exp` for assertions from this issuer (1 to 176400 seconds, i.e. up to 49h). Assertions must carry both `iat` and `exp`; an assertion without `iat` is rejected.

  - `name: string`

    Admin-chosen slug identifier.

  - `poll_status: FederationIssuerPollStatus or null`

    Live state of Anthropic's JWKS polling for this issuer. Populated on both single-issuer retrieval and list responses, including archived issuers. Typically null for inline-key issuers (no polling), or when poll status is temporarily unavailable or polling has not started yet.

    - `consecutive_failures: number`

      Consecutive fetch failures since the last success.

    - `last_fetched_at: string or null`

      When the last successful fetch completed.

      format: date-time

    - `next_poll_at: string or null`

      When the next fetch is scheduled. Null if paused.

      format: date-time

  - `updated_at: string`

    When this issuer was last updated.

    format: date-time

  - `updated_by_actor_id: string or null`

    Tagged ID (`user_`/`svac_`) of the actor that last updated this issuer.

- `next_page: string or null`

  Opaque cursor for the next page, or null if no more results.
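
To collect every issuer, pass each response's `next_page` back as `page` until it is null. The sketch below prints all issuer IDs, including archived ones. The `list_all_issuer_ids` function and the `ANTHROPIC_OAUTH_TOKEN` variable (an `org:admin` OAuth access token) are hypothetical names, and the text matching assumes the cursor contains no escaped quotes; a JSON parser is more robust.

```bash
# Hypothetical helper: print the ID of every issuer, one per line, across all pages.
# Assumption: ANTHROPIC_OAUTH_TOKEN holds an org:admin OAuth access token.
list_all_issuer_ids() {
  local page="" body
  while :; do
    # -G sends the --data-urlencode values as query parameters on a GET request.
    body=$(curl -sS --fail -G https://api.anthropic.com/v1/organizations/federation_issuers \
      -H 'anthropic-version: 2026-10-21' \
      -H "Authorization: Bearer $ANTHROPIC_OAUTH_TOKEN" \
      --data-urlencode 'limit=100' \
      --data-urlencode 'include_archived=true' \
      ${page:+--data-urlencode "page=$page"}) || return 1
    printf '%s\n' "$body" | grep -o '"id": *"fdis_[^"]*"' | cut -d'"' -f4
    # A null next_page has no quoted value, so page becomes empty and the loop ends.
    page=$(printf '%s\n' "$body" | sed -n 's/.*"next_page": *"\([^"]*\)".*/\1/p')
    [ -n "$page" ] || break
  done
}
```

Call it as `list_all_issuer_ids`. Because the cursor is opaque, the sketch URL-encodes it and never inspects it.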

### Example

```bash
curl https://api.anthropic.com/v1/organizations/federation_issuers \
    -H 'anthropic-version: 2026-10-21' \
    -H "Authorization: Bearer $ANTHROPIC_API_KEY"
```

#### Response (200)

```json
{
  "data": [
    {
      "id": "fdis_01SDCCSbTxrXDpWc1phhtcfK",
      "archived_at": "2019-12-27T18:11:19.117Z",
      "archived_by_actor_id": "archived_by_actor_id",
      "check_jti": true,
      "created_at": "2024-10-30T23:58:27.427722Z",
      "created_by_actor_id": "created_by_actor_id",
      "issuer_url": "https://token.actions.githubusercontent.com",
      "jwks": {
        "type": "discovery",
        "ca_cert_pem": "ca_cert_pem",
        "discovery_base": "discovery_base"
      },
      "jwks_polling_disabled_at": "2019-12-27T18:11:19.117Z",
      "max_jwt_lifetime_seconds": 0,
      "name": "github-actions",
      "poll_status": {
        "consecutive_failures": 0,
        "last_fetched_at": "2019-12-27T18:11:19.117Z",
        "next_poll_at": "2019-12-27T18:11:19.117Z"
      },
      "type": "federation_issuer",
      "updated_at": "2024-10-30T23:58:27.427722Z",
      "updated_by_actor_id": "updated_by_actor_id"
    }
  ],
  "next_page": "next_page"
}
```

## Get Federation Issuer

**GET** `/v1/organizations/federation_issuers/{federation_issuer_id}`

**Requires an OAuth access token with the `org:admin` scope**, from `ant auth login --scope org:admin` or a workload identity federation rule; Admin API keys are not accepted. See [Manage WIF with the Admin API](https://platform.claude.com/docs/en/manage-claude/wif-admin-api?sdk=http).

Retrieve a federation issuer by its ID (`fdis_...`).

### Path parameters

- `federation_issuer_id: string`

  ID of the federation issuer.

### Headers

- `"anthropic-version": optional string`

  The version of the Claude API you want to use.

  See [API versioning](https://platform.claude.com/docs/en/api/versioning?sdk=http) for details and the version history.

### Returns

- `FederationIssuer object`

  Registered external OIDC identity provider.

  Records an external IdP the organization trusts for the RFC 7523
  jwt-bearer grant. The `issuer_url` must match the JWT `iss` claim exactly.

  - `type: "federation_issuer"`

    default: federation_issuer

  - `id: string`

    Tagged ID of the federation issuer.

  - `archived_at: string or null`

    If set, all rules referencing this issuer reject token exchange.

    format: date-time

  - `archived_by_actor_id: string or null`

    Tagged ID (`user_`/`svac_`) of the actor that archived this issuer.

  - `check_jti: boolean`

    Whether the jwt-bearer exchange enforces single use of each `jti` value (replay protection) for tokens from this issuer. Applies only to assertions that carry a `jti` claim; assertions without one are accepted with no single-use check.

  - `created_at: string`

    When this issuer was created.

    format: date-time

  - `created_by_actor_id: string or null`

    Tagged ID (`user_`/`svac_`) of the actor that created this issuer.

  - `issuer_url: string`

    The `iss` claim value. Incoming JWTs must match exactly.

  - `jwks: JWKSDiscovery or JWKSExplicitURL or JWKSInline`

    How signing keys are obtained for signature verification.

    - `JWKSDiscovery object`

      JWKS via the issuer's OIDC discovery document.

      - `type: "discovery"`

      - `ca_cert_pem: optional string or null`

        Optional custom CA (PEM) for TLS verification of the JWKS fetch.

        maxLength: 8192

      - `discovery_base: optional string or null`

        Set when the discovery URL differs from `issuer_url`.

    - `JWKSExplicitURL object`

      JWKS fetched from a fixed endpoint.

      - `type: "explicit_url"`

      - `url: string`

        JWKS endpoint.

        minLength: 1

      - `ca_cert_pem: optional string or null`

        Optional custom CA (PEM) for TLS verification of the JWKS fetch.

        maxLength: 8192

    - `JWKSInline object`

      JWKS supplied directly; no network fetch.

      - `type: "inline"`

      - `keys: array of map[unknown]`

        Inline JWK objects.

        minItems: 1

  - `jwks_polling_disabled_at: string or null`

    If set, Anthropic's JWKS poller has paused polling for this issuer after repeated fetch failures. Re-enable by sending `jwks_polling_disabled: false` via the issuer update endpoint (POST) once the upstream JWKS endpoint is fixed. You may need a Console session for this if the issuer backs a rule with any scope other than `workspace:developer` or `workspace:inference`. See [Permissions and constraints](https://platform.claude.com/docs/en/manage-claude/wif-admin-api?sdk=http#permissions-and-constraints).

    format: date-time

  - `max_jwt_lifetime_seconds: number`

    Maximum allowed time between `iat` and `exp` for assertions from this issuer (1 to 176400 seconds, i.e. up to 49h). Assertions must carry both `iat` and `exp`; an assertion without `iat` is rejected.

  - `name: string`

    Admin-chosen slug identifier.

  - `poll_status: FederationIssuerPollStatus or null`

    Live state of Anthropic's JWKS polling for this issuer. Populated on both single-issuer retrieval and list responses, including archived issuers. Typically null for inline-key issuers (no polling), or when poll status is temporarily unavailable or polling has not started yet.

    - `consecutive_failures: number`

      Consecutive fetch failures since the last success.

    - `last_fetched_at: string or null`

      When the last successful fetch completed.

      format: date-time

    - `next_poll_at: string or null`

      When the next fetch is scheduled. Null if paused.

      format: date-time

  - `updated_at: string`

    When this issuer was last updated.

    format: date-time

  - `updated_by_actor_id: string or null`

    Tagged ID (`user_`/`svac_`) of the actor that last updated this issuer.
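
Together, `jwks_polling_disabled_at` and `poll_status` indicate whether key fetching is working. One way to summarize them is sketched below. The function names, the status labels, and the `ANTHROPIC_OAUTH_TOKEN` variable (an `org:admin` OAuth access token) are hypothetical, and the text matching assumes a single issuer object.

```bash
# Hypothetical helper: summarize JWKS polling for the issuer JSON passed as $1.
poll_health() {
  local failures
  # A quoted timestamp (rather than null) means polling has been paused.
  if printf '%s\n' "$1" | grep -q '"jwks_polling_disabled_at": *"'; then
    echo "paused"
    return 0
  fi
  failures=$(printf '%s\n' "$1" | sed -n 's/.*"consecutive_failures": *\([0-9][0-9]*\).*/\1/p')
  if [ -z "$failures" ]; then
    # poll_status is null: inline keys, not started yet, or temporarily unavailable.
    echo "no status"
  elif [ "$failures" -gt 0 ]; then
    echo "failing ($failures)"
  else
    echo "healthy"
  fi
}

# Hypothetical wrapper: fetch the issuer whose ID is $1 and summarize it.
# Assumption: ANTHROPIC_OAUTH_TOKEN holds an org:admin OAuth access token.
check_issuer() {
  local body
  body=$(curl -sS --fail "https://api.anthropic.com/v1/organizations/federation_issuers/$1" \
    -H 'anthropic-version: 2026-10-21' \
    -H "Authorization: Bearer $ANTHROPIC_OAUTH_TOKEN") || return 1
  poll_health "$body"
}
```

Call it as `check_issuer "$FEDERATION_ISSUER_ID"`.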

### Example

```bash
curl https://api.anthropic.com/v1/organizations/federation_issuers/$FEDERATION_ISSUER_ID \
    -H 'anthropic-version: 2026-10-21' \
    -H "Authorization: Bearer $ANTHROPIC_API_KEY"
```

#### Response (200)

```json
{
  "id": "fdis_01SDCCSbTxrXDpWc1phhtcfK",
  "archived_at": "2019-12-27T18:11:19.117Z",
  "archived_by_actor_id": "archived_by_actor_id",
  "check_jti": true,
  "created_at": "2024-10-30T23:58:27.427722Z",
  "created_by_actor_id": "created_by_actor_id",
  "issuer_url": "https://token.actions.githubusercontent.com",
  "jwks": {
    "type": "discovery",
    "ca_cert_pem": "ca_cert_pem",
    "discovery_base": "discovery_base"
  },
  "jwks_polling_disabled_at": "2019-12-27T18:11:19.117Z",
  "max_jwt_lifetime_seconds": 0,
  "name": "github-actions",
  "poll_status": {
    "consecutive_failures": 0,
    "last_fetched_at": "2019-12-27T18:11:19.117Z",
    "next_poll_at": "2019-12-27T18:11:19.117Z"
  },
  "type": "federation_issuer",
  "updated_at": "2024-10-30T23:58:27.427722Z",
  "updated_by_actor_id": "updated_by_actor_id"
}
```

## Update Federation Issuer

**POST** `/v1/organizations/federation_issuers/{federation_issuer_id}`

**Requires an OAuth access token with the `org:admin` scope**, from `ant auth login --scope org:admin` or a workload identity federation rule; Admin API keys are not accepted. See [Manage WIF with the Admin API](https://platform.claude.com/docs/en/manage-claude/wif-admin-api?sdk=http).

Partially update a federation issuer.

Setting `jwks` replaces the entire JWKS configuration. Updating an
archived issuer returns 400; create a new issuer instead.

To update an issuer that backs a rule with a scope other than
`workspace:developer` or `workspace:inference`, you may need a Console
session. See [Permissions and
constraints](https://platform.claude.com/docs/en/manage-claude/wif-admin-api?sdk=http#permissions-and-constraints).
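
Because `jwks` is replaced as a whole, an update should include every JWKS field you want to keep. The sketch below builds an update body that changes the JWKS URL while resending the custom CA, on the assumption that an omitted `ca_cert_pem` would not be carried over. The `jwks_update_body` helper and its arguments are hypothetical.

```bash
# Hypothetical helper: print an update body for an explicit_url issuer with a custom CA.
# Arguments: the new JWKS URL and the path to a PEM file.
# Assumption: an omitted ca_cert_pem is not kept, so it is always resent.
jwks_update_body() {
  local url="$1" pem_file="$2" pem
  # JSON strings cannot contain raw newlines, so end each PEM line with an escaped \n.
  pem=$(tr -d '\r' < "$pem_file" | awk '{ printf "%s\\n", $0 }')
  printf '{"jwks":{"type":"explicit_url","url":"%s","ca_cert_pem":"%s"}}\n' "$url" "$pem"
}
```

The output can be sent to this endpoint with `-d "$(jwks_update_body "$url" "$pem_file")"`.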

### Path parameters

- `federation_issuer_id: string`

  ID of the federation issuer to update.

### Headers

- `"anthropic-version": optional string`

  The version of the Claude API you want to use.

  See [API versioning](https://platform.claude.com/docs/en/api/versioning?sdk=http) for details and the version history.

### Body parameters

- `check_jti: optional boolean or null`

  Whether the jwt-bearer exchange enforces single use of each `jti` value (replay protection) for tokens from this issuer. Applies only to assertions that carry a `jti` claim; assertions without one are accepted with no single-use check.

- `issuer_url: optional string or null`

  Replaces the `iss` claim value to match against. For discovery-mode issuers without a `discovery_base`, this is also the URL Anthropic fetches the OIDC discovery document and signing keys from, so changing it repoints the JWKS source. Changing the issuer URL to a well-known shared platform is rejected while any live rule under this issuer would not constrain tenant identity.

  minLength: 1

- `jwks: optional JWKSDiscovery or JWKSExplicitURL or JWKSInline or null`

  Replaces the entire JWKS configuration.

  - `JWKSDiscovery object`

    JWKS via the issuer's OIDC discovery document.

    - `type: "discovery"`

    - `ca_cert_pem: optional string or null`

      Optional custom CA (PEM) for TLS verification of the JWKS fetch.

      maxLength: 8192

    - `discovery_base: optional string or null`

      Set when the discovery URL differs from `issuer_url`.

  - `JWKSExplicitURL object`

    JWKS fetched from a fixed endpoint.

    - `type: "explicit_url"`

    - `url: string`

      JWKS endpoint.

      minLength: 1

    - `ca_cert_pem: optional string or null`

      Optional custom CA (PEM) for TLS verification of the JWKS fetch.

      maxLength: 8192

  - `JWKSInline object`

    JWKS supplied directly; no network fetch.

    - `type: "inline"`

    - `keys: array of map[unknown]`

      Inline JWK objects.

      minItems: 1

- `jwks_polling_disabled: optional boolean or null`

  Send `false` to re-enable polling after the system pauses it. Polling is only paused automatically, so sending `true` is rejected.

- `max_jwt_lifetime_seconds: optional number or null`

  Maximum allowed time between `iat` and `exp` for assertions from this issuer (1 to 176400 seconds, i.e. up to 49h). Assertions must carry both `iat` and `exp`; an assertion without `iat` is rejected.

  minimum: 1, maximum: 176400

- `name: optional string or null`

  Replaces the slug identifier (lowercase, digits, hyphens). Unique within the organization; a duplicate name returns 409.

  minLength: 1, maxLength: 255
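
Polling should be re-enabled only once the upstream JWKS endpoint is fixed. A minimal sketch: check that the endpoint responds, then send `jwks_polling_disabled: false`. The `resume_jwks_polling` function and the `ANTHROPIC_OAUTH_TOKEN` variable (an `org:admin` OAuth access token) are hypothetical names, and a successful fetch from your network does not prove that Anthropic can reach the endpoint.

```bash
# Hypothetical helper: re-enable polling for issuer $1 after checking the JWKS URL $2.
# Assumption: ANTHROPIC_OAUTH_TOKEN holds an org:admin OAuth access token.
resume_jwks_polling() {
  local issuer_id="$1" jwks_url="$2"
  # Local sanity check only; it does not test reachability from Anthropic.
  if ! curl -sS --fail -o /dev/null "$jwks_url"; then
    echo "JWKS endpoint is still failing; polling left paused" >&2
    return 1
  fi
  curl -sS --fail "https://api.anthropic.com/v1/organizations/federation_issuers/$issuer_id" \
    -H 'Content-Type: application/json' \
    -H 'anthropic-version: 2026-10-21' \
    -H "Authorization: Bearer $ANTHROPIC_OAUTH_TOKEN" \
    -d '{"jwks_polling_disabled": false}'
}
```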

### Returns

- `FederationIssuer object`

  Registered external OIDC identity provider.

  Records an external IdP the organization trusts for the RFC 7523
  jwt-bearer grant. The `issuer_url` must match the JWT `iss` claim exactly.

  - `type: "federation_issuer"`

    default: federation_issuer

  - `id: string`

    Tagged ID of the federation issuer.

  - `archived_at: string or null`

    If set, all rules referencing this issuer reject token exchange.

    format: date-time

  - `archived_by_actor_id: string or null`

    Tagged ID (`user_`/`svac_`) of the actor that archived this issuer.

  - `check_jti: boolean`

    Whether the jwt-bearer exchange enforces single use of each `jti` value (replay protection) for tokens from this issuer. Applies only to assertions that carry a `jti` claim; assertions without one are accepted with no single-use check.

  - `created_at: string`

    When this issuer was created.

    format: date-time

  - `created_by_actor_id: string or null`

    Tagged ID (`user_`/`svac_`) of the actor that created this issuer.

  - `issuer_url: string`

    The `iss` claim value. Incoming JWTs must match exactly.

  - `jwks: JWKSDiscovery or JWKSExplicitURL or JWKSInline`

    How signing keys are obtained for signature verification.

    - `JWKSDiscovery object`

      JWKS via the issuer's OIDC discovery document.

      - `type: "discovery"`

      - `ca_cert_pem: optional string or null`

        Optional custom CA (PEM) for TLS verification of the JWKS fetch.

        maxLength: 8192

      - `discovery_base: optional string or null`

        Set when the discovery URL differs from `issuer_url`.

    - `JWKSExplicitURL object`

      JWKS fetched from a fixed endpoint.

      - `type: "explicit_url"`

      - `url: string`

        JWKS endpoint.

        minLength: 1

      - `ca_cert_pem: optional string or null`

        Optional custom CA (PEM) for TLS verification of the JWKS fetch.

        maxLength: 8192

    - `JWKSInline object`

      JWKS supplied directly; no network fetch.

      - `type: "inline"`

      - `keys: array of map[unknown]`

        Inline JWK objects.

        minItems: 1

  - `jwks_polling_disabled_at: string or null`

    If set, Anthropic's JWKS poller has paused polling for this issuer after repeated fetch failures. Re-enable by sending `jwks_polling_disabled: false` via the issuer update endpoint (POST) once the upstream JWKS endpoint is fixed. You may need a Console session for this if the issuer backs a rule with any scope other than `workspace:developer` or `workspace:inference`. See [Permissions and constraints](https://platform.claude.com/docs/en/manage-claude/wif-admin-api?sdk=http#permissions-and-constraints).

    format: date-time

  - `max_jwt_lifetime_seconds: number`

    Maximum allowed time between `iat` and `exp` for assertions from this issuer (1 to 176400 seconds, i.e. up to 49h). Assertions must carry both `iat` and `exp`; an assertion without `iat` is rejected.

  - `name: string`

    Admin-chosen slug identifier.

  - `poll_status: FederationIssuerPollStatus or null`

    Live state of Anthropic's JWKS polling for this issuer. Populated on both single-issuer retrieval and list responses, including archived issuers. Typically null for inline-key issuers (no polling), or when poll status is temporarily unavailable or polling has not started yet.

    - `consecutive_failures: number`

      Consecutive fetch failures since the last success.

    - `last_fetched_at: string or null`

      When the last successful fetch completed.

      format: date-time

    - `next_poll_at: string or null`

      When the next fetch is scheduled. Null if paused.

      format: date-time

  - `updated_at: string`

    When this issuer was last updated.

    format: date-time

  - `updated_by_actor_id: string or null`

    Tagged ID (`user_`/`svac_`) of the actor that last updated this issuer.

### Errors

Any method can also return the general [HTTP errors](https://platform.claude.com/docs/en/api/errors?sdk=http).

Each code below is the value of `error.details.error_code` in the response body.

- `sandbox_egress_restricted` (HTTP status 403)

  The request came from a Claude sandbox with restricted network access, and such sandboxes cannot call this endpoint. Send it from outside the sandbox, or from a sandbox with unrestricted network access.

### Example

```bash
curl https://api.anthropic.com/v1/organizations/federation_issuers/$FEDERATION_ISSUER_ID \
    -H 'Content-Type: application/json' \
    -H 'anthropic-version: 2026-10-21' \
    -H "Authorization: Bearer $ANTHROPIC_API_KEY" \
    -d '{}'
```

#### Response (200)

```json
{
  "id": "fdis_01SDCCSbTxrXDpWc1phhtcfK",
  "archived_at": "2019-12-27T18:11:19.117Z",
  "archived_by_actor_id": "archived_by_actor_id",
  "check_jti": true,
  "created_at": "2024-10-30T23:58:27.427722Z",
  "created_by_actor_id": "created_by_actor_id",
  "issuer_url": "https://token.actions.githubusercontent.com",
  "jwks": {
    "type": "discovery",
    "ca_cert_pem": "ca_cert_pem",
    "discovery_base": "discovery_base"
  },
  "jwks_polling_disabled_at": "2019-12-27T18:11:19.117Z",
  "max_jwt_lifetime_seconds": 0,
  "name": "github-actions",
  "poll_status": {
    "consecutive_failures": 0,
    "last_fetched_at": "2019-12-27T18:11:19.117Z",
    "next_poll_at": "2019-12-27T18:11:19.117Z"
  },
  "type": "federation_issuer",
  "updated_at": "2024-10-30T23:58:27.427722Z",
  "updated_by_actor_id": "updated_by_actor_id"
}
```

## Archive Federation Issuer

**POST** `/v1/organizations/federation_issuers/{federation_issuer_id}/archive`

**Requires an OAuth access token with the `org:admin` scope**, from `ant auth login --scope org:admin` or a workload identity federation rule; Admin API keys are not accepted. See [Manage WIF with the Admin API](https://platform.claude.com/docs/en/manage-claude/wif-admin-api?sdk=http).

Archive a federation issuer.

This operation is idempotent: re-archiving returns the issuer with its
original `archived_at`. It returns 400 if any live (non-archived)
federation rule still references the issuer. Because a rule's issuer
cannot be changed, archive those rules first, and recreate them against
another issuer if you still need them.
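
Since archiving is idempotent, a cleanup script can call it without first checking `archived_at`. The sketch below branches on the HTTP status. The `archive_issuer` function is a hypothetical name, and the `ANTHROPIC_API_KEY` variable must hold an `org:admin` OAuth access token; success returns 200, and a 400 may have causes other than live rules.

```bash
# Hypothetical helper: archive the issuer whose ID is $1.
# ANTHROPIC_API_KEY must hold an org:admin OAuth access token.
archive_issuer() {
  local http_status
  # Discard the body and keep only the HTTP status code.
  http_status=$(curl -sS -o /dev/null -w '%{http_code}' -X POST \
    "https://api.anthropic.com/v1/organizations/federation_issuers/$1/archive" \
    -H 'Content-Length: 0' \
    -H 'anthropic-version: 2026-10-21' \
    -H "Authorization: Bearer $ANTHROPIC_API_KEY") || return 1
  case "$http_status" in
    200)
      # Success status; re-archiving also returns the issuer.
      echo "archived"
      ;;
    400)
      echo "rejected: check for live rules that still reference $1" >&2
      return 1
      ;;
    *)
      echo "unexpected status $http_status" >&2
      return 1
      ;;
  esac
}
```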

### Path parameters

- `federation_issuer_id: string`

  ID of the federation issuer to archive.

### Headers

- `"anthropic-version": optional string`

  The version of the Claude API you want to use.

  See [API versioning](https://platform.claude.com/docs/en/api/versioning?sdk=http) for details and the version history.

### Returns

- `FederationIssuer object`

  Registered external OIDC identity provider.

  Records an external IdP the organization trusts for the RFC 7523
  jwt-bearer grant. The `issuer_url` must match the JWT `iss` claim exactly.

  - `type: "federation_issuer"`

    default: federation_issuer

  - `id: string`

    Tagged ID of the federation issuer.

  - `archived_at: string or null`

    If set, all rules referencing this issuer reject token exchange.

    format: date-time

  - `archived_by_actor_id: string or null`

    Tagged ID (`user_`/`svac_`) of the actor that archived this issuer.

  - `check_jti: boolean`

    Whether the jwt-bearer exchange enforces single use of each `jti` value (replay protection) for tokens from this issuer. Applies only to assertions that carry a `jti` claim; assertions without one are accepted with no single-use check.

  - `created_at: string`

    When this issuer was created.

    format: date-time

  - `created_by_actor_id: string or null`

    Tagged ID (`user_`/`svac_`) of the actor that created this issuer.

  - `issuer_url: string`

    The `iss` claim value. Incoming JWTs must match exactly.

  - `jwks: JWKSDiscovery or JWKSExplicitURL or JWKSInline`

    How signing keys are obtained for signature verification.

    - `JWKSDiscovery object`

      JWKS via the issuer's OIDC discovery document.

      - `type: "discovery"`

      - `ca_cert_pem: optional string or null`

        Optional custom CA (PEM) for TLS verification of the JWKS fetch.

        maxLength: 8192

      - `discovery_base: optional string or null`

        Base URL for OIDC discovery. Set it when the discovery URL differs from `issuer_url`.

    - `JWKSExplicitURL object`

      JWKS fetched from a fixed endpoint.

      - `type: "explicit_url"`

      - `url: string`

        JWKS endpoint.

        minLength: 1

      - `ca_cert_pem: optional string or null`

        Optional custom CA (PEM) for TLS verification of the JWKS fetch.

        maxLength: 8192

    - `JWKSInline object`

      JWKS supplied directly; no network fetch.

      - `type: "inline"`

      - `keys: array of map[unknown]`

        Inline JWK objects.

        minItems: 1

  - `jwks_polling_disabled_at: string or null`

    If set, Anthropic's JWKS poller has paused polling for this issuer after repeated fetch failures. Once the upstream JWKS endpoint is fixed, re-enable polling by sending `jwks_polling_disabled: false` to the issuer update endpoint (POST). You may need a Console session to do this if the issuer backs a rule with any scope other than `workspace:developer` or `workspace:inference`. See [Permissions and constraints](https://platform.claude.com/docs/en/manage-claude/wif-admin-api?sdk=http#permissions-and-constraints).

    format: date-time

  - `max_jwt_lifetime_seconds: number`

    Maximum allowed iat→exp spread for assertions from this issuer (1-176400 seconds, i.e. up to 49h). Assertions must carry both `iat` and `exp`; a missing `iat` is rejected.

  - `name: string`

    Admin-chosen slug identifier.

  - `poll_status: FederationIssuerPollStatus or null`

    Live state of Anthropic's JWKS polling for this issuer. Populated on both single-issuer retrieval and list responses, including archived issuers. Typically null for inline-key issuers (which are not polled), when poll status is temporarily unavailable, or when polling has not started yet.

    - `consecutive_failures: number`

      Consecutive fetch failures since the last success.

    - `last_fetched_at: string or null`

      When the last successful fetch completed.

      format: date-time

    - `next_poll_at: string or null`

      When the next fetch is scheduled. Null if paused.

      format: date-time

  - `updated_at: string`

    When this issuer was last updated.

    format: date-time

  - `updated_by_actor_id: string or null`

    Tagged ID (`user_`/`svac_`) of the actor that last updated this issuer.

### Errors

Any method can also return the general [HTTP errors](https://platform.claude.com/docs/en/api/errors?sdk=http).

Each code below is the value of `error.details.error_code` in the response body.

- `sandbox_egress_restricted` (HTTP status 403)

  The request came from a Claude sandbox with restricted network access, and such sandboxes are not allowed to make this request. Send it from outside the sandbox, or from a sandbox with unrestricted network access.
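
A script can branch on `error.details.error_code` to tell this error apart from the general ones. The following is a minimal sketch: the helper names `error_code` and `explain_error` are hypothetical, the sample body is trimmed to the one documented field, and the `sed` match assumes `error_code` appears at most once in the body.

```bash
# Hypothetical helper: print the error_code value from a JSON body on stdin.
# Assumes the "error_code" key appears at most once in the body.
error_code() {
  tr -d '\n' | sed -n 's/.*"error_code"[[:space:]]*:[[:space:]]*"\([^"]*\)".*/\1/p'
}

# Hypothetical helper: map the error body on stdin to a suggested next step.
explain_error() {
  case "$(error_code)" in
    sandbox_egress_restricted) echo "retry outside the restricted sandbox" ;;
    *) echo "see the general HTTP errors" ;;
  esac
}

# Trimmed sample body, for illustration only.
printf '%s' '{"error":{"details":{"error_code":"sandbox_egress_restricted"}}}' | explain_error
# retry outside the restricted sandbox
```

Pattern matching keeps the sketch free of dependencies; a real JSON parser is the safer choice in production scripts.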

### Example

```bash
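# The bearer credential must be an OAuth access token with the org:admin scope;
# Admin API keys are not accepted.
curl "https://api.anthropic.com/v1/organizations/federation_issuers/$FEDERATION_ISSUER_ID/archive" \
    -X POST \
    -H 'Content-Length: 0' \
    -H 'anthropic-version: 2026-10-21' \
    -H "Authorization: Bearer $ANTHROPIC_API_KEY"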
```

#### Response (200)

```json
{
  "id": "fdis_01SDCCSbTxrXDpWc1phhtcfK",
  "archived_at": "2019-12-27T18:11:19.117Z",
  "archived_by_actor_id": "archived_by_actor_id",
  "check_jti": true,
  "created_at": "2024-10-30T23:58:27.427722Z",
  "created_by_actor_id": "created_by_actor_id",
  "issuer_url": "https://token.actions.githubusercontent.com",
  "jwks": {
    "type": "discovery",
    "ca_cert_pem": "ca_cert_pem",
    "discovery_base": "discovery_base"
  },
  "jwks_polling_disabled_at": "2019-12-27T18:11:19.117Z",
  "max_jwt_lifetime_seconds": 0,
  "name": "github-actions",
  "poll_status": {
    "consecutive_failures": 0,
    "last_fetched_at": "2019-12-27T18:11:19.117Z",
    "next_poll_at": "2019-12-27T18:11:19.117Z"
  },
  "type": "federation_issuer",
  "updated_at": "2024-10-30T23:58:27.427722Z",
  "updated_by_actor_id": "updated_by_actor_id"
}
```
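
Because the response is the updated issuer, a script can confirm the archive took effect by checking that `archived_at` is no longer null. One way to do this is sketched here; `archive_issuer` and `is_archived` are hypothetical helper names, and `ANTHROPIC_API_KEY` is assumed to hold an `org:admin` OAuth access token.

```bash
# Hypothetical helper: archive the issuer whose ID is the first argument.
# Assumes ANTHROPIC_API_KEY holds an org:admin OAuth access token.
archive_issuer() {
  curl -sS "https://api.anthropic.com/v1/organizations/federation_issuers/$1/archive" \
      -X POST \
      -H 'Content-Length: 0' \
      -H 'anthropic-version: 2026-10-21' \
      -H "Authorization: Bearer $ANTHROPIC_API_KEY"
}

# Hypothetical helper: succeed only if archived_at in the JSON on stdin is a
# string. A null value or an error body without the field makes it fail.
is_archived() {
  tr -d '\n' | grep -Eq '"archived_at"[[:space:]]*:[[:space:]]*"'
}
```

For example, `archive_issuer "$FEDERATION_ISSUER_ID" | is_archived && echo archived` prints `archived` only when the returned issuer carries an archive timestamp.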

## Domain types

### Federation Issuer

- `FederationIssuer object`

  Registered external OIDC identity provider.

  Records an external IdP the organization trusts for the RFC 7523
  jwt-bearer grant. The `issuer_url` must match the JWT `iss` claim exactly.

  - `type: "federation_issuer"`

    default: federation_issuer

  - `id: string`

    Tagged ID of the federation issuer.

  - `archived_at: string or null`

    When this issuer was archived. If set, all rules referencing this issuer reject token exchange.

    format: date-time

  - `archived_by_actor_id: string or null`

    Tagged ID (`user_`/`svac_`) of the actor that archived this issuer.

  - `check_jti: boolean`

    Whether the jwt-bearer exchange enforces JTI single-use (replay protection) for tokens from this issuer. Applies only to assertions carrying a `jti` claim; tokens without one are accepted without single-use enforcement.

  - `created_at: string`

    When this issuer was created.

    format: date-time

  - `created_by_actor_id: string or null`

    Tagged ID (`user_`/`svac_`) of the actor that created this issuer.

  - `issuer_url: string`

    The expected `iss` claim value. The `iss` claim of an incoming JWT must match it exactly.

  - `jwks: JWKSDiscovery or JWKSExplicitURL or JWKSInline`

    How signing keys are obtained for signature verification.

    - `JWKSDiscovery object`

      JWKS via the issuer's OIDC discovery document.

      - `type: "discovery"`

      - `ca_cert_pem: optional string or null`

        Optional custom CA (PEM) for TLS verification of the JWKS fetch.

        maxLength: 8192

      - `discovery_base: optional string or null`

        Base URL for OIDC discovery. Set it when the discovery URL differs from `issuer_url`.

    - `JWKSExplicitURL object`

      JWKS fetched from a fixed endpoint.

      - `type: "explicit_url"`

      - `url: string`

        JWKS endpoint.

        minLength: 1

      - `ca_cert_pem: optional string or null`

        Optional custom CA (PEM) for TLS verification of the JWKS fetch.

        maxLength: 8192

    - `JWKSInline object`

      JWKS supplied directly; no network fetch.

      - `type: "inline"`

      - `keys: array of map[unknown]`

        Inline JWK objects.

        minItems: 1

  - `jwks_polling_disabled_at: string or null`

    If set, Anthropic's JWKS poller has paused polling for this issuer after repeated fetch failures. Once the upstream JWKS endpoint is fixed, re-enable polling by sending `jwks_polling_disabled: false` to the issuer update endpoint (POST). You may need a Console session to do this if the issuer backs a rule with any scope other than `workspace:developer` or `workspace:inference`. See [Permissions and constraints](https://platform.claude.com/docs/en/manage-claude/wif-admin-api?sdk=http#permissions-and-constraints).

    format: date-time

  - `max_jwt_lifetime_seconds: number`

    Maximum allowed iat→exp spread for assertions from this issuer (1-176400 seconds, i.e. up to 49h). Assertions must carry both `iat` and `exp`; a missing `iat` is rejected.

  - `name: string`

    Admin-chosen slug identifier.

  - `poll_status: FederationIssuerPollStatus or null`

    Live state of Anthropic's JWKS polling for this issuer. Populated on both single-issuer retrieval and list responses, including archived issuers. Typically null for inline-key issuers (which are not polled), when poll status is temporarily unavailable, or when polling has not started yet.

    - `consecutive_failures: number`

      Consecutive fetch failures since the last success.

    - `last_fetched_at: string or null`

      When the last successful fetch completed.

      format: date-time

    - `next_poll_at: string or null`

      When the next fetch is scheduled. Null if paused.

      format: date-time

  - `updated_at: string`

    When this issuer was last updated.

    format: date-time

  - `updated_by_actor_id: string or null`

    Tagged ID (`user_`/`svac_`) of the actor that last updated this issuer.
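
The `issuer_url`, `max_jwt_lifetime_seconds`, and `check_jti` fields together constrain which assertions are accepted. The sketch below is a local model of those documented rules, not Anthropic's implementation. It skips signature verification and expiry, the `check_claims` helper and the 3600-second limit are hypothetical, and it assumes a lifetime equal to the maximum is allowed.

```bash
# Hypothetical issuer settings mirroring the fields of the same name.
ISSUER_URL='https://token.actions.githubusercontent.com'
MAX_JWT_LIFETIME_SECONDS=3600
CHECK_JTI=true
SEEN_JTI_FILE=$(mktemp)  # stands in for a replay cache

# Hypothetical helper: check_claims ISS IAT EXP [JTI] prints a verdict.
check_claims() {
  local iss="$1" iat="$2" exp="$3" jti="${4:-}"
  # iss is compared as an exact string, so a trailing slash matters.
  if [ "$iss" != "$ISSUER_URL" ]; then
    echo "reject: iss mismatch"; return
  fi
  if [ -z "$iat" ] || [ -z "$exp" ]; then
    echo "reject: iat and exp are required"; return
  fi
  # Assumption: a lifetime equal to the maximum is still accepted.
  if [ $((exp - iat)) -gt "$MAX_JWT_LIFETIME_SECONDS" ]; then
    echo "reject: lifetime too long"; return
  fi
  # Single use applies only when the assertion carries a jti claim.
  if [ "$CHECK_JTI" = true ] && [ -n "$jti" ]; then
    if grep -Fxq -- "$jti" "$SEEN_JTI_FILE"; then
      echo "reject: jti already used"; return
    fi
    printf '%s\n' "$jti" >> "$SEEN_JTI_FILE"
  fi
  echo "accept"
}

check_claims "$ISSUER_URL" 1700000000 1700000300 run-1   # accept
check_claims "$ISSUER_URL" 1700000000 1700000300 run-1   # reject: jti already used
check_claims "$ISSUER_URL/" 1700000000 1700000300        # reject: iss mismatch
```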

### Federation Issuer Poll Status

- `FederationIssuerPollStatus object`

  Status of automatic JWKS polling for a federation issuer.

  Anthropic periodically fetches the issuer's signing keys in the
  background. These fields summarize the most recent fetches so you can
  monitor the health of the JWKS endpoint.

  - `consecutive_failures: number`

    Consecutive fetch failures since the last success.

  - `last_fetched_at: string or null`

    When the last successful fetch completed.

    format: date-time

  - `next_poll_at: string or null`

    When the next fetch is scheduled. Null if paused.

    format: date-time
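
A monitoring script might reduce these fields to a single state and resume polling once the upstream endpoint is fixed. In this sketch the helper names and state labels are hypothetical, the update path `/v1/organizations/federation_issuers/{id}` is an assumption to confirm against the issuer update endpoint, and `ANTHROPIC_API_KEY` is assumed to hold an `org:admin` OAuth access token.

```bash
# Hypothetical helper: poll_health CONSECUTIVE_FAILURES NEXT_POLL_AT
# Pass the literal string "null" when next_poll_at is JSON null.
poll_health() {
  if [ "$2" = null ]; then
    echo "paused"   # no fetch is scheduled
  elif [ "$1" -gt 0 ]; then
    echo "failing"  # still polling, but fetches have failed since the last success
  else
    echo "healthy"
  fi
}

# Hypothetical helper: re-enable polling for the issuer ID in the first argument.
# Assumption: this URL is the issuer update endpoint.
resume_polling() {
  curl -sS "https://api.anthropic.com/v1/organizations/federation_issuers/$1" \
      -X POST \
      -H 'Content-Type: application/json' \
      -H 'anthropic-version: 2026-10-21' \
      -H "Authorization: Bearer $ANTHROPIC_API_KEY" \
      -d '{"jwks_polling_disabled": false}'
}

poll_health 0 2019-12-27T18:11:19.117Z   # healthy
poll_health 5 null                       # paused
```

Call `resume_polling "$FEDERATION_ISSUER_ID"` only after the JWKS endpoint is fixed, since repeated failures are what pause polling in the first place.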

### JWKS Discovery

- `JWKSDiscovery object`

  JWKS via the issuer's OIDC discovery document.

  - `type: "discovery"`

  - `ca_cert_pem: optional string or null`

    Optional custom CA (PEM) for TLS verification of the JWKS fetch.

    maxLength: 8192

  - `discovery_base: optional string or null`

    Base URL for OIDC discovery. Set it when the discovery URL differs from `issuer_url`.
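
Before registering a discovery-mode issuer, it can help to work out which document should be reachable. This sketch follows the standard OIDC Discovery convention of appending `/.well-known/openid-configuration`; that the same suffix is appended to `discovery_base` is an assumption, and `discovery_url` and the `example.com` hosts are hypothetical.

```bash
# Hypothetical helper: discovery_url ISSUER_URL [DISCOVERY_BASE]
# Assumption: discovery_base, when set, replaces issuer_url as the prefix.
discovery_url() {
  local base="${2:-$1}"
  # Drop one trailing slash before appending the well-known path.
  printf '%s/.well-known/openid-configuration\n' "${base%/}"
}

discovery_url https://token.actions.githubusercontent.com
# https://token.actions.githubusercontent.com/.well-known/openid-configuration

discovery_url https://issuer.example.com https://discovery.example.com/
# https://discovery.example.com/.well-known/openid-configuration
```

Fetching the printed URL with `curl -fsS` from a public network is a quick reachability check; the document's `jwks_uri` field names the key set.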

### JWKS Explicit URL

- `JWKSExplicitURL object`

  JWKS fetched from a fixed endpoint.

  - `type: "explicit_url"`

  - `url: string`

    JWKS endpoint.

    minLength: 1

  - `ca_cert_pem: optional string or null`

    Optional custom CA (PEM) for TLS verification of the JWKS fetch.

    maxLength: 8192
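
A PEM certificate spans several lines, so its newlines must be escaped before it can go into `ca_cert_pem`. The sketch below builds an `explicit_url` object and applies the documented length limits locally. The `explicit_jwks` helper and the example URL are hypothetical, and it assumes the URL and PEM file contain no quotes or backslashes that need further JSON escaping.

```bash
# Hypothetical helper: explicit_jwks URL [CA_PEM_FILE] prints a jwks object.
# Assumption: the URL and PEM contain no quotes or backslashes.
explicit_jwks() {
  local url="$1" ca_file="${2:-}" pem
  if [ -z "$url" ]; then
    echo "url must not be empty" >&2; return 1
  fi
  if [ -z "$ca_file" ]; then
    printf '{"type":"explicit_url","url":"%s"}\n' "$url"
    return
  fi
  if [ $(( $(wc -c < "$ca_file") )) -gt 8192 ]; then
    echo "ca_cert_pem exceeds 8192 characters" >&2; return 1
  fi
  # Replace each line ending with the two-character JSON escape \n.
  pem=$(tr -d '\r' < "$ca_file" | awk '{ printf "%s\\n", $0 }')
  printf '{"type":"explicit_url","url":"%s","ca_cert_pem":"%s"}\n' "$url" "$pem"
}

explicit_jwks https://idp.example.com/jwks.json
# {"type":"explicit_url","url":"https://idp.example.com/jwks.json"}
```

Pass a PEM file as the second argument when the JWKS endpoint uses a private CA, then use the output as the `jwks` value.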

### JWKS Inline

- `JWKSInline object`

  JWKS supplied directly; no network fetch.

  - `type: "inline"`

  - `keys: array of map[unknown]`

    Inline JWK objects.

    minItems: 1
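
An inline key set is a JSON array of JWK objects with at least one entry. As a minimal sketch, the hypothetical `inline_jwks` helper joins JWKs passed as arguments into a `jwks` object. It assumes each argument is already a valid JSON object, and the sample key uses a placeholder modulus rather than real key material.

```bash
# Hypothetical helper: inline_jwks JWK [JWK...] prints a jwks object.
# Assumption: each argument is already a valid JSON object.
inline_jwks() {
  local key
  if [ "$#" -lt 1 ]; then
    echo "at least one key is required" >&2; return 1
  fi
  # Print the first key, then prefix each remaining key with a comma.
  printf '{"type":"inline","keys":[%s' "$1"
  shift
  for key in "$@"; do
    printf ',%s' "$key"
  done
  printf ']}\n'
}

# Placeholder RSA public key; replace it with the issuer's real public JWK.
inline_jwks '{"kty":"RSA","kid":"key-1","n":"MODULUS","e":"AQAB"}'
# {"type":"inline","keys":[{"kty":"RSA","kid":"key-1","n":"MODULUS","e":"AQAB"}]}
```

Supply public keys only. Since nothing is fetched in this mode, a key rotation at the issuer likely means updating `keys` yourself.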