---
title: List Academy Enrollments
url: https://platform.claude.com/docs/en/api/organization/academy/enrollments/list
---

# List Academy Enrollments

**GET** `/v1/organizations/academy/enrollments`

List the Academy Enrollments of the organization's members. Each one shows a member's progress in one Claude Academy course.

The list includes only current members' enrollments that count toward the organization. An enrollment usually counts toward the organization that the member was signed in to when they enrolled. An enrollment can leave the list without notice, such as when a member leaves the organization or deletes their Claude Academy data.

**Accepted credentials:** an Admin API key with the `read:academy` scope.

This endpoint is available to Claude Enterprise organizations only. It is not available to Claude Platform (Claude Console) organizations, or to organizations with HIPAA readiness enabled.
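
Because an enrollment can leave the list without notice, a client that keeps its own copy may want to compare two full listings to find removals. A minimal sketch follows, assuming each listing is saved as a text file with one enrollment `id` per line. The helper name `removed_enrollments` and the file layout are hypothetical and not part of the API.

```bash
# Hypothetical helper: print IDs that are in the previous listing but not in the current one.
# Assumption: both files contain one enrollment ID per line, taken from full listings.
removed_enrollments() {
  local previous=$1 current=$2
  # -F fixed strings, -x whole-line match, -v keep non-matching lines.
  # grep exits with 1 when it prints nothing, which here means no removals.
  grep -v -x -F -f "$current" "$previous" || [ $? -eq 1 ]
}
```

For example, `removed_enrollments ids_yesterday.txt ids_today.txt` prints the IDs to drop from the local copy.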

## Query parameters

- `limit: optional number`

  Number of items to return per page.

  Defaults to `20`. Ranges from `1` to `1000`.

  default: 20, minimum: 1, maximum: 1000

- `order: optional "asc" or "desc"`

  Sort direction. Defaults to `desc`, newest first.

  default: desc

  - `"asc"`

  - `"desc"`

- `order_by: optional "created_at" or "updated_at"`

  Timestamp field to sort by. Defaults to `created_at`. Enrollments with the same timestamp are sorted by `id`.

  default: created_at

  - `"created_at"`

  - `"updated_at"`

- `page: optional string`

  Set to the `next_page` token from the previous response to retrieve the next page.

  minLength: 1, maxLength: 1024

- `"updated_at[gt]": optional string`

  Return enrollments whose `updated_at` is after this RFC 3339 timestamp. Also set `order_by=updated_at`. You can combine `[gte]`, `[gt]`, `[lte]` and `[lt]`. `[gte]` and `[gt]` also return enrollments updated slightly before the timestamp.

  format: date-time

- `"updated_at[gte]": optional string`

  Return enrollments whose `updated_at` is at or after this RFC 3339 timestamp. Also set `order_by=updated_at`. You can combine `[gte]`, `[gt]`, `[lte]` and `[lt]`. `[gte]` and `[gt]` also return enrollments updated slightly before the timestamp.

  format: date-time

- `"updated_at[lt]": optional string`

  Return enrollments whose `updated_at` is before this RFC 3339 timestamp. Also set `order_by=updated_at`. You can combine `[gte]`, `[gt]`, `[lte]` and `[lt]`. `[gte]` and `[gt]` also return enrollments updated slightly before the timestamp.

  format: date-time

- `"updated_at[lte]": optional string`

  Return enrollments whose `updated_at` is at or before this RFC 3339 timestamp. Also set `order_by=updated_at`. You can combine `[gte]`, `[gt]`, `[lte]` and `[lt]`. `[gte]` and `[gt]` also return enrollments updated slightly before the timestamp.

  format: date-time
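
The `updated_at` filters can be combined to request one time window. A minimal sketch follows, assuming `ANTHROPIC_API_KEY` holds an Admin API key with the `read:academy` scope. The helper name `list_updated_between` is hypothetical.

```bash
# Hypothetical helper: fetch the first page of enrollments updated from $1 up to (not including) $2.
# Assumption: ANTHROPIC_API_KEY holds an Admin API key with the read:academy scope.
list_updated_between() {
  local start=$1 end=$2
  curl --silent --show-error --fail --get \
    https://api.anthropic.com/v1/organizations/academy/enrollments \
    -H 'anthropic-version: 2026-10-21' \
    -H "Authorization: Bearer $ANTHROPIC_API_KEY" \
    --data-urlencode 'order_by=updated_at' \
    --data-urlencode 'order=asc' \
    --data-urlencode 'limit=100' \
    --data-urlencode "updated_at[gte]=$start" \
    --data-urlencode "updated_at[lt]=$end"
}
```

For example, `list_updated_between 2026-12-01T00:00:00Z 2027-01-01T00:00:00Z` requests December 2026. Because `[gte]` also returns enrollments updated slightly before the timestamp, consecutive windows can overlap, so it is safer to store results keyed by `id`.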

## Headers

- `"anthropic-version": optional string`

  The version of the Claude API you want to use.

  Read more about [versioning and our version history](https://platform.claude.com/docs/en/api/versioning?sdk=http).

## Returns

- `data: array of AcademyEnrollment`

  - `type: "academy_enrollment"`

    default: academy_enrollment

  - `id: string`

    Tagged ID of the enrollment (`acen_` prefix).

  - `actor: AcademyEnrollmentActor`

    The member whose enrollment this is. Check `type` before reading the other fields, because other actor types may be added.

    - `AcademyEnrollmentUserActor object`

      The member whose enrollment this is.

      - `type: "user_actor"`

        default: user_actor

      - `email_address: string or null`

        The member's email address; null if they have no verified one.

      - `user_id: string`

        Tagged ID of the user (`user_` prefix).

  - `badge_issued_at: string or null`

    RFC 3339 timestamp of when the member's badge for the course was issued; null while the member has no badge.

    format: date-time

  - `course_id: string`

    ID of the course (`acco_` prefix).

  - `course_title: string or null`

    The course's current title, in English; null when the course is no longer offered to the organization.

  - `created_at: string`

    RFC 3339 timestamp of when the member first enrolled.

    format: date-time

  - `status: AcademyEnrollmentStatus`

    How far the member got. Treat a `type` that you do not recognize as not completed.

    - `AcademyEnrollmentEnrolledStatus object`

      The member has enrolled.

      - `type: "enrolled"`

        default: enrolled

    - `AcademyEnrollmentInProgressStatus object`

      The member has started a lesson.

      - `type: "in_progress"`

        default: in_progress

    - `AcademyEnrollmentCompletedStatus object`

      The member has completed the course.

      - `type: "completed"`

        default: completed

      - `completed_at: string or null`

        RFC 3339 timestamp of when the member completed the course; null when the date is not known.

        format: date-time

    - `AcademyEnrollmentWithdrawnStatus object`

      The member has withdrawn from the course.

      - `type: "withdrawn"`

        default: withdrawn

  - `updated_at: string`

    RFC 3339 timestamp of the most recent of these events: Claude Academy recorded the enrollment, `status` or `badge_issued_at` last changed, or the member moved the enrollment to this organization.

    format: date-time

- `next_page: string or null`

  Token to pass as `page` in the subsequent request to retrieve the next page of data.
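
The rules for `actor` and `status` above (check `type` first, and treat an unrecognized status `type` as not completed) can be sketched as a filter over one response body. This assumes `jq` is installed; the helper name `summarize_enrollments` and the `unknown-actor` and `-` placeholders are hypothetical.

```bash
# Hypothetical helper: read one response body on stdin and print one
# tab-separated row per enrollment: id, user, completion, completion date.
# Assumption: jq is installed.
summarize_enrollments() {
  jq -r '
    .data[]
    | (.status.type == "completed") as $done
    | [
        .id,
        # Read user_id only for the documented actor type.
        (if .actor.type == "user_actor" then .actor.user_id else "unknown-actor" end),
        # Any other status type, including unrecognized ones, counts as not completed.
        (if $done then "completed" else "not completed" end),
        # completed_at can be null even for a completed enrollment.
        (if $done then (.status.completed_at // "-") else "-" end)
      ]
    | @tsv
  '
}
```

Matching on `completed` alone, rather than listing the other statuses, keeps the filter correct if new status types appear.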

## Example

```bash
# ANTHROPIC_API_KEY must hold an Admin API key with the read:academy scope.
curl https://api.anthropic.com/v1/organizations/academy/enrollments \
    -H 'anthropic-version: 2026-10-21' \
    -H "Authorization: Bearer $ANTHROPIC_API_KEY"
```

### Response (200)

```json
{
  "data": [
    {
      "id": "acen_01HXYZABCDEFGH",
      "actor": {
        "email_address": "user@example.com",
        "type": "user_actor",
        "user_id": "user_01WxYzAbCdEfGhJkMnPqRsTu"
      },
      "badge_issued_at": "2026-12-08T18:04:10Z",
      "course_id": "acco_tk9do23ky8ac",
      "course_title": "Claude Code 101",
      "created_at": "2026-12-03T16:20:00Z",
      "status": {
        "type": "enrolled"
      },
      "type": "academy_enrollment",
      "updated_at": "2026-12-08T18:04:10Z"
    }
  ],
  "next_page": "next_page"
}
```
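
A response holds at most `limit` enrollments, so a full listing follows `next_page` from one request to the next. A minimal sketch follows, assuming `jq` is installed, `ANTHROPIC_API_KEY` holds an Admin API key with the `read:academy` scope, and a null `next_page` marks the last page. The helper name `list_all_enrollments` is hypothetical.

```bash
# Hypothetical helper: print every enrollment as one compact JSON object per line.
# Assumptions: jq is installed, ANTHROPIC_API_KEY holds an Admin API key,
# and a null next_page means there are no more pages.
list_all_enrollments() {
  local page='' body
  while :; do
    # The page parameter is sent only once a token has been received.
    body=$(curl --silent --show-error --fail --get \
      https://api.anthropic.com/v1/organizations/academy/enrollments \
      -H 'anthropic-version: 2026-10-21' \
      -H "Authorization: Bearer $ANTHROPIC_API_KEY" \
      --data-urlencode 'limit=1000' \
      ${page:+--data-urlencode "page=$page"}) || return 1
    printf '%s\n' "$body" | jq -c '.data[]'
    # "// empty" turns a null token into an empty string, which ends the loop.
    page=$(printf '%s\n' "$body" | jq -r '.next_page // empty')
    [ -n "$page" ] || break
  done
}
```

For example, `list_all_enrollments > enrollments.jsonl` writes the listing to a file. Using the maximum `limit` of `1000` keeps the number of requests low.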