---
title: List API Keys
url: https://platform.claude.com/docs/en/api/organization/api_keys/list
---

# List API Keys

**GET** `/v1/organizations/api_keys`

Lists the organization's API keys, one page at a time, with optional filters.

## Query parameters

- `after_id: optional string`

  ID of the object to use as a cursor for pagination. When provided, returns the page of results immediately after this object.

- `before_id: optional string`

  ID of the object to use as a cursor for pagination. When provided, returns the page of results immediately before this object.

- `created_by_user_id: optional string`

  Filter by the ID of the User who created the API key.

- `"key_types[]": optional array of APIKeyType`

  Filter by type of API key. Admin API keys are listed only when this filter includes `"legacy_admin"`.

  - `"legacy_admin"`

  - `"legacy_workspace"`

  - `"service_account"`

  - `"user"`

- `limit: optional number`

  Number of items to return per page.

  Defaults to `20`. Ranges from `1` to `1000`.

  default: 20, minimum: 1, maximum: 1000

- `"principal_ids[]": optional array of string`

  Filter by the ID of the User or Service Account that the API key acts as.
  An empty value matches API keys that are not bound to either kind of principal.

- `status: optional "active" or "archived" or "expired" or "inactive"`

  Filter by API key status.

  - `"active"`

  - `"archived"`

  - `"expired"`

  - `"inactive"`

- `workspace_id: optional string`

  Filter by Workspace ID.
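
A minimal sketch of combining these parameters into a query string. It assumes that array parameters such as `key_types[]` are sent by repeating the name once per value, and that the values need no escaping. `build_query` is a hypothetical helper, not part of the API.

```bash
# Hypothetical helper: joins name=value pairs with "&" and percent-encodes
# the square brackets. Other characters are passed through unchanged.
build_query() {
  local query="" pair
  for pair in "$@"; do
    query="${query:+$query&}$pair"
  done
  printf '%s\n' "$query" | sed 's/\[/%5B/g; s/]/%5D/g'
}

# Assumption: an array parameter is repeated once per value.
build_query 'key_types[]=user' 'key_types[]=legacy_admin' 'status=active' 'limit=100'
# key_types%5B%5D=user&key_types%5B%5D=legacy_admin&status=active&limit=100

# An empty principal ID selects keys that act as no User or Service Account.
build_query 'principal_ids[]='
# principal_ids%5B%5D=
```

Encoding the brackets also keeps `curl` from treating `[]` in the URL as a globbing pattern.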

## Headers

- `"anthropic-version": optional string`

  The version of the Claude API you want to use.

  Read more in the [versioning and version history](https://platform.claude.com/docs/en/api/versioning?sdk=http) documentation.

## Returns

- `data: array of APIKey`

  - `type: "api_key"`

    Object type.

    For API keys, this is always `"api_key"`.

    default: api_key

  - `id: string`

    ID of the API key.

  - `created_at: string`

    RFC 3339 datetime string indicating when the API key was created.

    format: date-time

  - `created_by: APIKeyCreatedBy or null`

    The ID and type of the actor that created the API key, or `null` when the
    creator is not recorded (legacy, workload-identity-federated, or
    system-created keys).

    - `type: "service_account" or "user"`

      Type of the actor that created the API key.

      - `"service_account"`

      - `"user"`

    - `id: string`

      ID of the actor that created the API key.

  - `expires_at: string or null`

    RFC 3339 datetime string indicating when the API key expires, or `null` if it never expires.

    format: date-time

  - `key_type: APIKeyType`

    Type of the API key.

    - `"user"` or `"service_account"`: acts as the user or service account in `principal`.
    - `"legacy_workspace"`: has a Workspace and no `principal`.
    - `"legacy_admin"`: an Admin API key, which has no Workspace and no `principal`.

    No type will ever need more data, because `principal` and `scope` hold it.

    - `"legacy_admin"`

    - `"legacy_workspace"`

    - `"service_account"`

    - `"user"`

  - `name: string`

    Name of the API key.

  - `partial_key_hint: string or null`

    Partially redacted hint for the API key.

  - `principal: APIKeyUserActor or APIKeyServiceAccountActor or null`

    The principal the API key acts as (a User or a Service Account), or `null` if the API key is not bound to a principal.

    - `APIKeyUserActor object`

      - `type: "user_actor"`

        Principal type. Always `"user_actor"` for a User.

        default: user_actor

      - `user_id: string`

        ID of the User the API key acts as.

    - `APIKeyServiceAccountActor object`

      - `type: "service_account_actor"`

        Principal type. Always `"service_account_actor"` for a Service Account.

        default: service_account_actor

      - `service_account_id: string`

        ID of the Service Account the API key acts as.

  - `scope: APIKeyOrganizationScope or APIKeyWorkspaceScope`

    Where the API key belongs: its Workspace (`{"type": "workspace", "workspace_id": "wrkspc_..."}`, with the Workspace's real ID even when it is the organization's default Workspace), or the organization (`{"type": "organization"}`) for an Admin API key or a principal-bound API key that has no Workspace.

    - `APIKeyOrganizationScope object`

      - `type: "organization"`

        Scope type. Always `"organization"`: the API key has no Workspace. Only a principal-bound API key or an Admin API key can have this scope.

        default: organization

    - `APIKeyWorkspaceScope object`

      - `type: "workspace"`

        Scope type. Always `"workspace"`: the API key belongs to one Workspace.

        default: workspace

      - `workspace_id: string`

        ID of the Workspace the API key belongs to, including when it is the organization's default Workspace.

  - `status: "active" or "archived" or "expired" or "inactive"`

    Status of the API key.

    - `"active"`

    - `"archived"`

    - `"expired"`

    - `"inactive"`

- `first_id: string or null`

  First ID in the `data` list. Can be used as the `before_id` for the previous page.

- `has_more: boolean`

  Indicates whether there are more results in the requested page direction.

- `last_id: string or null`

  Last ID in the `data` list. Can be used as the `after_id` for the next page.
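
A minimal sketch of forward pagination with `has_more`, `last_id`, and `after_id`, assuming `curl` and `jq` are installed. The URL and headers come from the Example section. `fetch_page` and `list_all_key_ids` are hypothetical helper names.

```bash
# Hypothetical helper: fetches one page. $1 is an optional after_id cursor.
fetch_page() {
  curl --silent --show-error --fail --get \
    https://api.anthropic.com/v1/organizations/api_keys \
    -H 'anthropic-version: 2026-10-21' \
    -H "Authorization: Bearer $ANTHROPIC_API_KEY" \
    --data-urlencode 'limit=1000' \
    ${1:+--data-urlencode "after_id=$1"}
}

# Hypothetical helper: prints the ID of every listed key, one per line.
# Assumption: jq is available to parse the JSON responses.
list_all_key_ids() {
  local cursor="" page
  while :; do
    page=$(fetch_page "$cursor") || return 1
    printf '%s' "$page" | jq -r '.data[].id'
    # Stop once the API reports no further results in this direction.
    [ "$(printf '%s' "$page" | jq -r '.has_more')" = "true" ] || break
    # last_id can be null, so also stop if there is no cursor to follow.
    cursor=$(printf '%s' "$page" | jq -r '.last_id // empty')
    [ -n "$cursor" ] || break
  done
}
```

With `ANTHROPIC_API_KEY` set, run `list_all_key_ids`. Using the maximum `limit` of `1000` keeps the number of requests low. Because no `key_types[]` filter is sent, Admin API keys are not included.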

## Example

```bash
# Request the first page of API keys, with no filters and the default limit of 20.
curl https://api.anthropic.com/v1/organizations/api_keys \
    -H 'anthropic-version: 2026-10-21' \
    -H "Authorization: Bearer $ANTHROPIC_API_KEY"
```
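
The same request can carry filters and a cursor. This sketch fetches the previous page of active keys in one Workspace by passing a page's `first_id` as `before_id`. `previous_page` is a hypothetical helper name.

```bash
# Hypothetical helper. $1 is a Workspace ID, $2 is the first_id of the current page.
# --get sends the --data-urlencode pairs as URL query parameters.
previous_page() {
  curl --get https://api.anthropic.com/v1/organizations/api_keys \
    -H 'anthropic-version: 2026-10-21' \
    -H "Authorization: Bearer $ANTHROPIC_API_KEY" \
    --data-urlencode "workspace_id=$1" \
    --data-urlencode 'status=active' \
    --data-urlencode "before_id=$2"
}
```

For example: `previous_page wrkspc_01AbCdEfGhJkLmNpQrStUvWx apikey_01BcDeFgHjKmNpQrStUvWxYz`.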

### Response (200)

```json
{
  "data": [
    {
      "id": "apikey_01BcDeFgHjKmNpQrStUvWxYz",
      "created_at": "2024-10-30T23:58:27.427722Z",
      "created_by": {
        "id": "user_01WxYzAbCdEfGhJkMnPqRsTu",
        "type": "user"
      },
      "expires_at": "2024-10-30T23:58:27.427722Z",
      "key_type": "user",
      "name": "Developer Key",
      "partial_key_hint": "sk-ant-api03-R2D...igAA",
      "principal": {
        "type": "user_actor",
        "user_id": "user_01WxYzAbCdEfGhJkMnPqRsTu"
      },
      "scope": {
        "type": "workspace",
        "workspace_id": "wrkspc_01AbCdEfGhJkLmNpQrStUvWx"
      },
      "status": "active",
      "type": "api_key"
    }
  ],
  "first_id": "first_id",
  "has_more": true,
  "last_id": "last_id"
}
```
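
`principal` and `scope` change shape depending on their `type`, and `principal` and `expires_at` can be `null`. A minimal sketch of handling each case, assuming `jq` is installed. `summarize_keys` is a hypothetical helper, and the `none` and `never` labels are illustrative rather than API values.

```bash
# Hypothetical helper: reads a response on stdin and prints one tab-separated
# row per key: name, key type, principal, scope, expiry.
# Assumption: jq is available. "none" and "never" are illustrative labels.
summarize_keys() {
  jq -r '
    .data[]
    | [ .name,
        .key_type,
        # Choose the ID field that matches the principal type.
        (if .principal == null then "none"
         elif .principal.type == "user_actor" then .principal.user_id
         else .principal.service_account_id end),
        # Only workspace-scoped keys carry a workspace_id.
        (if .scope.type == "workspace" then .scope.workspace_id
         else "organization" end),
        (.expires_at // "never")
      ]
    | @tsv'
}
```

Pipe a response into it, for example `summarize_keys < response.json`, where `response.json` is a hypothetical file holding the response body.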