---
title: List Effective Spend Limits
url: https://platform.claude.com/docs/en/api/organization/spend_limits/effective/list
---

# List Effective Spend Limits

**GET** `/v1/organizations/spend_limits/effective`

List each member's effective spend limit and period-to-date spend.

Returns one row for each (member, period) pair that resolves to a spend
limit, along with the `source` scope the limit was inherited from.
Pagination is by member, so a member's rows never split across pages.
Supported for Claude Enterprise organizations only, not for Claude Console
organizations.

## Query parameters

- `limit: optional number`

  Maximum number of members per page. A member's period rows never split across pages, so a page may carry more than `limit` rows. Defaults to `20`.

  default: 20, minimum: 1, maximum: 1000

- `page: optional string`

  Opaque cursor from a previous response's `next_page` field.

- `"period[]": optional array of SpendLimitPeriod`

  Restrict the report to these limit periods. Omit to return, for each member, one row per period that resolves to a spend limit.

  maxItems: 3

  - `"daily"`

  - `"monthly"`

  - `"weekly"`

- `"user_ids[]": optional array of string`

  Restrict the report to these members, by tagged user ID (`user_...`). At most 100 entries.

  maxItems: 100
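The filters above can be combined in one request. This is a minimal sketch, assuming array parameters are sent as repeated `name[]=value` pairs and that `ANTHROPIC_API_KEY` holds a key allowed to call this endpoint. The helper name `list_member_limits` is hypothetical.

```bash
# Hypothetical helper: daily and weekly limits for the user IDs passed as arguments.
# Assumption: array parameters are sent as repeated name[]=value pairs.
list_member_limits() {
  # user_ids[] accepts at most 100 entries.
  if [ "$#" -lt 1 ] || [ "$#" -gt 100 ]; then
    echo "expected 1 to 100 user IDs" >&2
    return 2
  fi

  # Replace each positional user ID with a pair of curl arguments.
  for user_id in "$@"; do
    set -- "$@" --data-urlencode "user_ids[]=$user_id"
    shift
  done

  # -G sends the --data-urlencode pairs as the query string of a GET request.
  curl -sS -G https://api.anthropic.com/v1/organizations/spend_limits/effective \
    -H 'anthropic-version: 2026-10-21' \
    -H "Authorization: Bearer $ANTHROPIC_API_KEY" \
    --data-urlencode 'limit=100' \
    --data-urlencode 'period[]=daily' \
    --data-urlencode 'period[]=weekly' \
    "$@"
}
```

Call it as `list_member_limits user_01WxYzAbCdEfGhJkMnPqRsTu`. Because `limit` counts members rather than rows, 100 members with two periods each can produce up to 200 rows on one page.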

## Headers

- `"anthropic-version": optional string`

  The version of the Claude API you want to use.

  Read more about [versioning and the version history](https://platform.claude.com/docs/en/api/versioning?sdk=http).

## Returns

- `data: array of SpendSummary`

  - `actor: SpendLimitUserActor or SpendLimitScopedAPIKeyActor`

    - `SpendLimitUserActor object`

      A user within the organization. `name` and `email_address` are
      null when the underlying account is unavailable or has been deleted;
      `deleted` is true only for deleted accounts.

      - `type: "user_actor"`

        Actor type. Always `user_actor`.

        default: user_actor

      - `deleted: boolean`

        True only when the underlying account has been deleted.

        default: false

      - `email_address: string or null`

        The user's email address. Null when the account is unavailable or has been deleted.

      - `name: string or null`

        The user's current display name. Null when the account is unavailable, has been deleted, or has no name set.

      - `user_id: string`

        Tagged ID of the user.

    - `SpendLimitScopedAPIKeyActor object`

      A scoped Admin API key acting on behalf of the organization.

      - `type: "scoped_api_key_actor"`

        default: scoped_api_key_actor

      - `scoped_api_key_id: string`

  - `amount: string or null`

    Effective limit amount as a non-negative integer decimal string in the minor unit of `currency` (cents for USD). `null` means no limit applies for this row's `period`. Each period resolves independently, so another period may still cap this member.

  - `auto_raise: SpendLimitAutoRaise or null`

    The `auto_raise` of the limit that `spend_limit_id` identifies: `null` unless `source` is the member's own per-user limit (type `user`) and that limit has an automatic raise.

    - `expires_at: string`

      RFC 3339 datetime at which the raise expires: the start of the limit's next period. The revert is not immediate. The limit keeps the raised amount until Anthropic reverts it, so this timestamp can be in the past.

      format: date-time

    - `reverts_to: SpendLimitAutoRaiseRevertsTo`

      What the revert does: restore the member's earlier per-user amount, or remove this limit so an inherited one applies again.

      - `SpendLimitAutoRaiseRevertsToAmount object`

        The member had a per-user limit before the raise. The revert restores
        this amount.

        - `type: "amount"`

          Always `amount` for this variant.

          default: amount

        - `amount: string`

          The per-user limit the member had before the raise, as a non-negative integer decimal string in the minor unit of the limit's `currency`.

      - `SpendLimitAutoRaiseRevertsToInherited object`

        The member had no per-user limit for this period before the raise. The
        revert removes this limit, and any inherited limit applies again.

        - `type: "inherited"`

          Always `inherited` for this variant.

          default: inherited

    - `spend_limit_increase_request_id: string`

      Tagged ID (`slir_...`) of the spend-limit increase request whose automatic approval set this limit.

  - `currency: string`

    ISO 4217 code of the organization's billing currency; the unit for `amount` and `period_to_date_spend`.

  - `period: SpendLimitPeriod`

    Period this row's effective limit and spend are reported for.

    - `"daily"`

    - `"monthly"`

    - `"weekly"`

  - `period_to_date_spend: string`

    The member's spend so far in the current period, as a non-negative decimal string in the minor unit of `currency` (cents for USD). Metered usage is not rounded to whole cents, so the value may carry fractional minor units up to three decimal places (e.g. `"12050.5"`). Reads as `"0"` when the spend reading is temporarily unavailable.

  - `scope: SpendLimitUserScope or SpendLimitSeatTierScope or SpendLimitRBACGroupScope or 4 more`

    - `SpendLimitUserScope object`

      Scope selecting a single member of the organization.

      - `type: "user"`

        Scope type. Always `user` for this scope.

        default: user

      - `user_id: string`

        Tagged ID of the member the spend limit applies to.

    - `SpendLimitSeatTierScope object`

      - `type: "seat_tier"`

        default: seat_tier

      - `seat_tier: string`

    - `SpendLimitRBACGroupScope object`

      - `type: "rbac_group"`

        default: rbac_group

      - `rbac_group_id: string`

    - `SpendLimitOrganizationServiceScope object`

      - `type: "organization_service"`

        default: organization_service

      - `service: string`

    - `SpendLimitOrganizationScope object`

      - `type: "organization"`

        default: organization

    - `SpendLimitWorkspaceScope object`

      Scope selecting one workspace of a Claude Console organization.

      - `type: "workspace"`

        Scope type. Always `workspace` for this scope.

        default: workspace

      - `workspace_id: string`

        Tagged ID of the workspace the spend limit applies to.

    - `SpendLimitUsageTierScope object`

      Scope of the monthly spend cap Anthropic sets for a Claude Console
      organization, based on its usage tier or on a higher cap Anthropic granted
      it. Read-only. The limit's `created_at` and `updated_at` are the
      organization's creation time, so `amount` can change while `updated_at`
      stays the same.

      - `type: "usage_tier"`

        Scope type. Always `usage_tier` for this scope.

        default: usage_tier

  - `source: SpendLimitUserScope or SpendLimitSeatTierScope or SpendLimitRBACGroupScope or 4 more`

    The scope the spend limit was inherited from.

    - `SpendLimitUserScope object`

      Scope selecting a single member of the organization.

    - `SpendLimitSeatTierScope object`

    - `SpendLimitRBACGroupScope object`

    - `SpendLimitOrganizationServiceScope object`

    - `SpendLimitOrganizationScope object`

    - `SpendLimitWorkspaceScope object`

      Scope selecting one workspace of a Claude Console organization.

    - `SpendLimitUsageTierScope object`

      Scope of the monthly spend cap Anthropic sets for a Claude Console
      organization, based on its usage tier or on a higher cap Anthropic granted
      it. Read-only. The limit's `created_at` and `updated_at` are the
      organization's creation time, so `amount` can change while `updated_at`
      stays the same.

  - `spend_limit_id: string`

    Identifies the spend limit this row resolves to.

- `next_page: string or null`

  Opaque cursor to pass as the `page` query parameter to fetch the next page.
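Because each period resolves independently, the period that constrains a member most is the one with the least room between `amount` and `period_to_date_spend`. A minimal sketch of that comparison, assuming the rows were first flattened to tab-separated `user_id`, `period`, `amount`, and `period_to_date_spend` columns. The helper name `tightest_headroom`, the flattened layout, and the sample rows are hypothetical.

```bash
# Hypothetical helper. Reads tab-separated rows on stdin (assumed layout):
#   user_id  period  amount  period_to_date_spend
# Prints the period with the least headroom per member, in minor units.
tightest_headroom() {
  LC_ALL=C awk -F '\t' '
    $3 == "null" { next }          # no limit applies for this period
    {
      left = $3 - $4               # both values are in minor units
      if (left < 0) left = 0       # spend at or over the limit
      if (!($1 in best) || left < best[$1]) {
        best[$1] = left
        period[$1] = $2
      }
    }
    END {
      for (id in best) printf "%s\t%s\t%.3f\n", id, period[id], best[id]
    }
  ' | sort
}

# Illustrative rows: daily leaves 37949.5, weekly leaves 20000, monthly is uncapped.
printf '%s\t%s\t%s\t%s\n' \
  user_a daily   50000  12050.5 \
  user_a monthly null   90000 \
  user_a weekly  100000 80000 | tightest_headroom
# Prints (tab-separated): user_a  weekly  20000.000
```

Members with no limit in any period produce no output. Treat a spend of `"0"` with care, since it can also mean the reading is temporarily unavailable, which would overstate the headroom. `awk` uses floating-point arithmetic, so prefer a decimal type for billing calculations.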

## Errors

Any method can also return the general [HTTP errors](https://platform.claude.com/docs/en/api/errors?sdk=http).

Each code below is the value of `error.details.error_code` in the response body.

- `organization_type_not_supported` (HTTP status 400)

  The endpoint does not support the organization's type. This endpoint supports Claude Enterprise organizations only.
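A client can check `error.details.error_code` to separate this error from other failures. A minimal sketch, assuming `error_code` appears only once in the error body so a `sed` match is enough (a JSON parser is more robust). The helper name `fetch_effective_limits` and its exit codes are hypothetical.

```bash
# Hypothetical helper. Exit codes (assumed): 0 success, 3 unsupported organization type, 1 other failure.
fetch_effective_limits() {
  # -w appends the HTTP status on its own line after the body.
  response=$(curl -sS -w '\n%{http_code}' \
    https://api.anthropic.com/v1/organizations/spend_limits/effective \
    -H 'anthropic-version: 2026-10-21' \
    -H "Authorization: Bearer $ANTHROPIC_API_KEY") || return 1
  http_status=$(printf '%s\n' "$response" | tail -n 1)
  body=$(printf '%s\n' "$response" | sed '$d')

  if [ "$http_status" = 200 ]; then
    printf '%s\n' "$body"
    return 0
  fi

  # Assumption: "error_code" occurs once, under error.details.
  error_code=$(printf '%s\n' "$body" |
    sed -n 's/.*"error_code": *"\([^"]*\)".*/\1/p')

  case "$http_status:$error_code" in
    400:organization_type_not_supported)
      echo "This endpoint requires a Claude Enterprise organization." >&2
      return 3
      ;;
    *)
      echo "Request failed with HTTP $http_status." >&2
      return 1
      ;;
  esac
}
```

The distinct exit code lets a caller skip retries here, since the organization's type does not change between attempts.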

## Example

```bash
curl https://api.anthropic.com/v1/organizations/spend_limits/effective \
    -H 'anthropic-version: 2026-10-21' \
    -H "Authorization: Bearer $ANTHROPIC_API_KEY"
```
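The request above returns only the first page. One way to fetch every member is to pass each `next_page` value back as `page`. This is a minimal sketch, assuming `next_page` is `null` on the last page and that cursors contain no quote characters. The helper name `list_all_effective_limits` is hypothetical.

```bash
# Hypothetical helper: prints the JSON body of every page, in order.
list_all_effective_limits() {
  cursor=""
  while :; do
    # The first request sends no page parameter.
    if [ -n "$cursor" ]; then
      set -- --data-urlencode "page=$cursor"
    else
      set --
    fi

    # -f makes curl exit non-zero on HTTP errors, which stops the loop.
    page=$(curl -sSf -G https://api.anthropic.com/v1/organizations/spend_limits/effective \
      -H 'anthropic-version: 2026-10-21' \
      -H "Authorization: Bearer $ANTHROPIC_API_KEY" \
      --data-urlencode 'limit=1000' \
      "$@") || return 1
    printf '%s\n' "$page"

    # Assumption: next_page is null on the last page, so this match comes back empty.
    cursor=$(printf '%s\n' "$page" |
      sed -n 's/.*"next_page": *"\([^"]*\)".*/\1/p')
    [ -n "$cursor" ] || break
  done
}
```

Since a member's rows never split across pages, each page can be processed on its own without merging rows from the next one.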

### Response (200)

```json
{
  "data": [
    {
      "actor": {
        "deleted": true,
        "email_address": "email_address",
        "name": "name",
        "type": "user_actor",
        "user_id": "user_01WxYzAbCdEfGhJkMnPqRsTu"
      },
      "amount": "50000",
      "auto_raise": {
        "expires_at": "2019-12-27T18:11:19.117Z",
        "reverts_to": {
          "amount": "50000",
          "type": "amount"
        },
        "spend_limit_increase_request_id": "spend_limit_increase_request_id"
      },
      "currency": "USD",
      "period": "daily",
      "period_to_date_spend": "12050.5",
      "scope": {
        "type": "user",
        "user_id": "user_01WxYzAbCdEfGhJkMnPqRsTu"
      },
      "source": {
        "type": "user",
        "user_id": "user_01WxYzAbCdEfGhJkMnPqRsTu"
      },
      "spend_limit_id": "spend_limit_id"
    }
  ],
  "next_page": "next_page"
}
```
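The `auto_raise` object in this response has an `expires_at` in the past, which means the raise has expired but has not been reverted yet. A minimal sketch of interpreting those fields, assuming `expires_at` is in UTC (`Z` suffix) so a string comparison of the first 19 characters orders timestamps correctly. The helper name `describe_auto_raise` and its wording are hypothetical.

```bash
# Hypothetical helper. Arguments: expires_at, reverts_to.type, reverts_to.amount (optional).
describe_auto_raise() {
  expires_at=$1
  revert_type=$2
  revert_amount=${3:-}
  now=$(date -u +%Y-%m-%dT%H:%M:%S)

  # Assumption: expires_at is UTC; compare to the second as strings.
  if LC_ALL=C awk -v e="$expires_at" -v n="$now" \
      'BEGIN { exit !(substr(e, 1, 19) <= n) }'; then
    state="expired, revert pending"
  else
    state="active until $expires_at"
  fi

  # Branch on the reverts_to variant.
  case "$revert_type" in
    amount)    echo "$state; reverts to $revert_amount minor units" ;;
    inherited) echo "$state; reverts to any inherited limit" ;;
    *)         echo "unknown reverts_to type: $revert_type" >&2; return 1 ;;
  esac
}

describe_auto_raise 2019-12-27T18:11:19.117Z amount 50000
# Prints: expired, revert pending; reverts to 50000 minor units
```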