---
title: List External Keys
url: https://platform.claude.com/docs/en/api/organization/external_keys/list
---

# List External Keys

**GET** `/v1/organizations/external_keys`

List external key configs in the caller's organization.

Results are ordered by creation time (newest first). Use the
`next_page` cursor from the response to fetch subsequent pages.
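
A minimal sketch of that cursor loop, assuming `curl` and `jq` are installed and `ANTHROPIC_API_KEY` is set. The function name `list_all_external_keys` is hypothetical; the URL and headers are the ones this page uses for the direct API.

```bash
# Hypothetical helper: prints every external key config, one JSON object per line.
# Assumes curl and jq are installed and ANTHROPIC_API_KEY is set.
list_all_external_keys() {
  local url="https://api.anthropic.com/v1/organizations/external_keys"
  local page="" body
  while :; do
    # The first request sends no cursor; later requests send the previous next_page.
    set --
    if [ -n "$page" ]; then
      set -- --data-urlencode "page=$page"
    fi

    # -G puts the data in the query string; -f makes HTTP errors a non-zero exit.
    body=$(curl -sSf -G "$url" "$@" \
      -H 'anthropic-version: 2026-10-21' \
      -H "Authorization: Bearer $ANTHROPIC_API_KEY") || return 1

    printf '%s\n' "$body" | jq -c '.data[]'

    # A null next_page becomes an empty string, which ends the loop.
    page=$(printf '%s\n' "$body" | jq -r '.next_page // empty')
    [ -n "$page" ] || break
  done
}
```

Because the cursor is opaque, the sketch passes it back unchanged and lets `--data-urlencode` handle any escaping.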

## Query parameters

- `limit: optional number`

  Number of results per page.

  default: 20, minimum: 1, maximum: 100

- `page: optional string`

  Opaque cursor from a previous response's `next_page`.
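
One way to send both parameters is sketched here, with a client-side check of the documented `limit` bounds. The function name `fetch_external_keys_page` is hypothetical, and treating `limit` as a whole number is an assumption (the schema lists it as `number`).

```bash
# Hypothetical helper. Usage: fetch_external_keys_page [limit] [page]
# Assumes curl is installed and ANTHROPIC_API_KEY is set.
fetch_external_keys_page() {
  local limit="${1:-20}" page="${2:-}"

  # Assumption: limit is a whole number. Reject anything containing a non-digit.
  case "$limit" in
    *[!0-9]*) echo "limit must be a whole number" >&2; return 2 ;;
  esac

  # Enforce the documented range of 1 to 100 before making a request.
  if [ "$limit" -lt 1 ] || [ "$limit" -gt 100 ]; then
    echo "limit must be between 1 and 100" >&2
    return 2
  fi

  # Build the query string, adding page only when a cursor was supplied.
  set -- --data-urlencode "limit=$limit"
  if [ -n "$page" ]; then
    set -- "$@" --data-urlencode "page=$page"
  fi

  curl -sSf -G "https://api.anthropic.com/v1/organizations/external_keys" "$@" \
    -H 'anthropic-version: 2026-10-21' \
    -H "Authorization: Bearer $ANTHROPIC_API_KEY"
}
```

For example, `fetch_external_keys_page 50` requests the first 50 results, and `fetch_external_keys_page 50 "$cursor"` requests the page that `$cursor` points to.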

## Headers

- `"anthropic-version": optional string`

  The version of the Claude API you want to use.

  For details, see [versioning and version history](https://platform.claude.com/docs/en/api/versioning?sdk=http).

## Returns

- `data: array of ExternalKey`

  - `type: "external_key"`

    default: external_key

  - `id: string`

    Identifier of the external key config: a tagged ID prefixed `ekey_`, or, on Claude Platform on AWS, an AWS KMS key's ARN.

  - `attachment: ExternalKeyAttachedAttachment or ExternalKeyUnattachedAttachment`

    Whether any workspace uses this config to encrypt its data. Live and archived workspaces count (an archived workspace's data remains encrypted under the config); deleted workspaces do not. The encryption path uses only an `attached` config; an `unattached` config is inert and can be deleted.

    - `ExternalKeyAttachedAttachment object`

      - `type: "attached"`

        default: attached

    - `ExternalKeyUnattachedAttachment object`

      - `type: "unattached"`

        default: unattached

  - `created_at: string`

    format: date-time

  - `display_name: string or null`

    Human-friendly display name. Null if none was set.

  - `geo: string`

    Data residency geo. Selects the region this key is used in.

  - `provider_config: AWSExternalKeyConfig or GCPExternalKeyConfig or AzureExternalKeyConfig`

    The KMS provider, plus the identifiers used to locate the key and authenticate to it.

    - `AWSExternalKeyConfig object`

      - `type: "aws"`

      - `kms_arn: string`

        Full ARN of the AWS KMS key. On Claude Platform on AWS, alias ARNs are rejected, and your organization's own key must be a single-Region key.

        maxLength: 2048

      - `region: optional string or null`

        AWS region. Derived from `kms_arn` if omitted.

      - `role_arn: optional string or null`

        **Deprecated**: Leave this field out.

        IAM role ARN. This field is ignored.

    - `GCPExternalKeyConfig object`

      - `type: "gcp"`

      - `key_name: string`

        Full resource name of the Cloud KMS key.

    - `AzureExternalKeyConfig object`

      - `type: "azure"`

      - `key_name: string`

        Name of the key within the vault.

      - `tenant_id: string`

        Azure AD tenant ID.

      - `vault_uri: string`

        Key Vault data-plane URI: `https://{vault-name}.vault.azure.net` or `https://{hsm-name}.managedhsm.azure.net`.

      - `client_id: optional string or null`

        Azure AD application (client) ID. Omit it to use Anthropic's multitenant app. Provide it only when using a single-tenant app registration in the customer's directory.

  - `updated_at: string`

    format: date-time

  - `user_profile_id: string or null`

    ID of the user profile the key is bound to, or null if the key is not bound to one. A bound key can be attached only to a workspace that has the same user profile. An unbound key can be attached only to a workspace that has no user profile.

- `next_page: string or null`

  Opaque cursor for the next page, or null if there are no more results. Pass it as `?page=` to fetch the next page.
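
The `attachment` and `user_profile_id` rules above can be expressed as filters over a response body. This is a sketch, assuming `jq` is installed; both function names are hypothetical, and using an empty string to mean "no user profile" is a convention of this example only.

```bash
# Hypothetical helper: reads a response body on stdin and prints the IDs of
# unattached configs, which are inert and can be deleted. Assumes jq is installed.
unattached_key_ids() {
  jq -r '.data[] | select(.attachment.type == "unattached") | .id'
}

# Hypothetical helper: reads a response body on stdin and prints the IDs of keys
# whose user profile matches a workspace's user profile.
# Example convention: omit the argument for a workspace with no user profile,
# which then matches keys whose user_profile_id is null.
key_ids_for_profile() {
  jq -r --arg profile "${1:-}" \
    '.data[] | select((.user_profile_id // "") == $profile) | .id'
}
```

A matching user profile is a requirement for attaching a key; the sketch does not check any other conditions the API may enforce.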

## Example

```bash
curl https://api.anthropic.com/v1/organizations/external_keys \
    -H 'anthropic-version: 2026-10-21' \
    -H "Authorization: Bearer $ANTHROPIC_API_KEY"
```

### Response (200)

```json
{
  "data": [
    {
      "id": "ekey_01SDCCSbTxrXDpWc1phhtcfK",
      "attachment": {
        "type": "attached"
      },
      "created_at": "2024-10-30T23:58:27.427722Z",
      "display_name": "prod-us-key",
      "geo": "us",
      "provider_config": {
        "kms_arn": "arn:aws:kms:us-east-1:111122223333:key/abcd1234-5678-90ab-cdef-000011112222",
        "type": "aws",
        "region": "us-east-1",
        "role_arn": "arn:aws:iam::111122223333:role/anthropic-cmek"
      },
      "type": "external_key",
      "updated_at": "2024-10-30T23:58:27.427722Z",
      "user_profile_id": "uprof_01SDCCSbTxrXDpWc1phhtcfK"
    }
  ],
  "next_page": "next_page"
}
```
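
The fields inside `provider_config` depend on its `type`, so a client needs to branch on that value. A minimal sketch, assuming `jq` is installed; the function name `summarize_external_keys` and the column layout are hypothetical. When an AWS `region` is null, the sketch falls back to the fourth colon-separated field of `kms_arn`, where ARNs carry the region; this may not match how the API derives it.

```bash
# Hypothetical helper: reads a response body on stdin and prints one
# tab-separated row per key: id, provider, key reference, AWS region (or "-").
# Assumes jq is installed.
summarize_external_keys() {
  jq -r '
    .data[]
    | .provider_config as $p
    | [ .id,
        $p.type,
        # Each provider identifies its key with different fields.
        (if $p.type == "aws" then $p.kms_arn
         elif $p.type == "gcp" then $p.key_name
         elif $p.type == "azure" then "\($p.vault_uri) \($p.key_name)"
         else "unknown" end),
        # Assumption: fall back to the region field of the ARN when region is null.
        (if $p.type == "aws"
         then ($p.region // ($p.kms_arn | split(":") | .[3]))
         else "-" end)
      ]
    | @tsv'
}
```

To use it, pipe the output of the `curl` request into `summarize_external_keys`. The `unknown` branch keeps the filter from failing on a provider type it does not recognize.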

## Example (Claude Platform on AWS)

```bash
curl "https://aws-external-anthropic.$AWS_REGION.api.aws/v1/organizations/external_keys" \
    -H 'anthropic-version: 2026-10-21' \
    --aws-sigv4 "aws:amz:$AWS_REGION:aws-external-anthropic" \
    --user "$AWS_ACCESS_KEY_ID:$AWS_SECRET_ACCESS_KEY" \
    -H "x-amz-security-token: $AWS_SESSION_TOKEN" \
    -H "anthropic-workspace-id: $ANTHROPIC_AWS_WORKSPACE_ID"
```

## Example (Google Cloud, Anthropic managed)

```bash
curl "https://claude.googleapis.com/v1/projects/$ANTHROPIC_GOOGLE_CLOUD_PROJECT/locations/global/claudeOrganization/invoke/v1/organizations/external_keys" \
    -H 'anthropic-version: 2026-10-21' \
    -H "Authorization: Bearer $(gcloud auth application-default print-access-token)"
```