---
title: List Federation Issuers
url: https://platform.claude.com/docs/en/api/organization/federation/issuers/list
---

# List Federation Issuers

**GET** `/v1/organizations/federation_issuers`

**Requires an OAuth access token with the `org:admin` scope**, from `ant auth login --scope org:admin` or a workload identity federation rule; Admin API keys are not accepted. See [Manage WIF with the Admin API](https://platform.claude.com/docs/en/manage-claude/wif-admin-api?sdk=http).

List federation issuers in your organization.

Archived issuers are excluded unless `include_archived=true`.

## Query parameters

- `include_archived: optional boolean`

  Include archived issuers in the results.

  default: false

- `limit: optional number`

  Number of results per page.

  default: 20, minimum: 1, maximum: 100

- `page: optional string`

  Opaque cursor from a previous response's `next_page`.
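The three parameters above can be combined into one request. This is a minimal sketch, assuming a hypothetical helper `list_issuers_page` and a hypothetical `ANTHROPIC_OAUTH_TOKEN` variable that holds an `org:admin` OAuth access token.

```bash
# Hypothetical helper: fetch one page of federation issuers.
# Usage: list_issuers_page LIMIT INCLUDE_ARCHIVED [PAGE]
# Assumption: ANTHROPIC_OAUTH_TOKEN (hypothetical name) holds an org:admin OAuth access token.
list_issuers_page() {
  local limit="$1" include_archived="$2" page="${3:-}"

  # Reject anything that is not a whole number in the documented 1 to 100 range.
  case "$limit" in
    '' | *[!0-9]*)
      echo "limit must be a whole number" >&2
      return 2
      ;;
  esac
  if [ "$limit" -lt 1 ] || [ "$limit" -gt 100 ]; then
    echo "limit must be between 1 and 100" >&2
    return 2
  fi

  # Collect the query parameters; send `page` only when a cursor was given.
  set -- --data-urlencode "limit=$limit" \
    --data-urlencode "include_archived=$include_archived"
  if [ -n "$page" ]; then
    set -- "$@" --data-urlencode "page=$page"
  fi

  # --get moves the URL-encoded pairs into the query string.
  curl --silent --show-error --fail --get \
    https://api.anthropic.com/v1/organizations/federation_issuers \
    "$@" \
    -H "Authorization: Bearer $ANTHROPIC_OAUTH_TOKEN"
}
```

For example, `list_issuers_page 50 true` requests up to 50 issuers, including archived ones. Because the cursor is opaque, the sketch URL-encodes it and otherwise passes it back unchanged.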

## Headers

- `"anthropic-version": optional string`

  The version of the Claude API you want to use.

  See [versioning and version history](https://platform.claude.com/docs/en/api/versioning?sdk=http) for details.

## Returns

- `data: array of FederationIssuer`

  - `type: "federation_issuer"`

    default: federation_issuer

  - `id: string`

    Tagged ID of the federation issuer.

  - `archived_at: string or null`

    When this issuer was archived. If set, all rules referencing this issuer reject token exchange.

    format: date-time

  - `archived_by_actor_id: string or null`

    Tagged ID (`user_`/`svac_`) of the actor that archived this issuer.

  - `check_jti: boolean`

    Whether the `jwt-bearer` exchange allows each `jti` value to be used only once (replay protection) for tokens from this issuer. Applies only to assertions carrying a `jti` claim; tokens without one are accepted without single-use enforcement.

  - `created_at: string`

    When this issuer was created.

    format: date-time

  - `created_by_actor_id: string or null`

    Tagged ID (`user_`/`svac_`) of the actor that created this issuer.

  - `issuer_url: string`

    The expected `iss` claim value. The `iss` claim of an incoming JWT must match it exactly.

  - `jwks: JWKSDiscovery or JWKSExplicitURL or JWKSInline`

    How signing keys are obtained for signature verification.

    - `JWKSDiscovery object`

      JWKS via the issuer's OIDC discovery document.

      - `type: "discovery"`

      - `ca_cert_pem: optional string or null`

        Optional custom CA (PEM) for TLS verification of the JWKS fetch.

        maxLength: 8192

      - `discovery_base: optional string or null`

        Set when the discovery URL differs from `issuer_url`.

    - `JWKSExplicitURL object`

      JWKS fetched from a fixed endpoint.

      - `type: "explicit_url"`

      - `url: string`

        JWKS endpoint.

        minLength: 1

      - `ca_cert_pem: optional string or null`

        Optional custom CA (PEM) for TLS verification of the JWKS fetch.

        maxLength: 8192

    - `JWKSInline object`

      JWKS supplied directly; no network fetch.

      - `type: "inline"`

      - `keys: array of map[unknown]`

        Inline JWK objects.

        minItems: 1

  - `jwks_polling_disabled_at: string or null`

    If set, Anthropic's JWKS poller has paused polling for this issuer after repeated fetch failures. Re-enable by sending `jwks_polling_disabled: false` via the issuer update endpoint (POST) once the upstream JWKS endpoint is fixed. You may need a Console session for this if the issuer backs a rule with any scope other than `workspace:developer` or `workspace:inference`. See [Permissions and constraints](https://platform.claude.com/docs/en/manage-claude/wif-admin-api?sdk=http#permissions-and-constraints).

    format: date-time

  - `max_jwt_lifetime_seconds: number`

    Maximum allowed iat→exp spread for assertions from this issuer (1-176400 seconds, i.e. up to 49h). Assertions must carry both `iat` and `exp`; a missing `iat` is rejected.

  - `name: string`

    Admin-chosen slug identifier.

  - `poll_status: FederationIssuerPollStatus or null`

    Live state of Anthropic's JWKS polling for this issuer. Populated on both single-issuer retrieval and list responses, including archived issuers. Typically null for inline-key issuers (no polling), or when poll status is temporarily unavailable or polling has not started yet.

    - `consecutive_failures: number`

      Consecutive fetch failures since the last success.

    - `last_fetched_at: string or null`

      When the last successful fetch completed.

      format: date-time

    - `next_poll_at: string or null`

      When the next fetch is scheduled. Null if paused.

      format: date-time

  - `updated_at: string`

    When this issuer was last updated.

    format: date-time

  - `updated_by_actor_id: string or null`

    Tagged ID (`user_`/`svac_`) of the actor that last updated this issuer.

- `next_page: string or null`

  Opaque cursor for the next page, or null if no more results.
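The `issuer_url`, `max_jwt_lifetime_seconds`, and `check_jti` fields describe how an incoming assertion is screened. The sketch below restates those rules locally; it is not Anthropic's implementation and does not verify signatures. The helper names, the file used to remember `jti` values, and treating a lifetime exactly equal to the maximum as allowed are all assumptions.

```bash
# Hypothetical helper: succeed if the claims fit the issuer's documented limits.
# Usage: claims_fit_issuer ISSUER_URL MAX_LIFETIME ISS IAT EXP
# IAT and EXP are integer seconds since the epoch; pass "" for a missing claim.
claims_fit_issuer() {
  local issuer_url="$1" max_lifetime="$2" iss="$3" iat="$4" exp="$5"

  # Exact string comparison: a trailing slash is enough to fail.
  [ "$iss" = "$issuer_url" ] || return 1

  # Both time claims must be present.
  if [ -z "$iat" ] || [ -z "$exp" ]; then
    return 1
  fi

  # Assumption: a lifetime equal to the maximum is still allowed.
  [ $((exp - iat)) -le "$max_lifetime" ]
}

# Hypothetical helper: succeed unless this jti has already been recorded.
# Usage: jti_is_fresh CHECK_JTI JTI SEEN_FILE
# Assumption: a plain file stands in for the replay store (not safe for concurrent use).
jti_is_fresh() {
  local check_jti="$1" jti="$2" seen_file="$3"

  # No enforcement when check_jti is off or the token carries no jti.
  if [ "$check_jti" != "true" ] || [ -z "$jti" ]; then
    return 0
  fi

  # Whole-line, fixed-string match against previously seen values.
  if grep -qxF -- "$jti" "$seen_file" 2>/dev/null; then
    return 1
  fi
  printf '%s\n' "$jti" >> "$seen_file"
}
```

With a maximum of 3600 seconds, an assertion with `iat` 1700000000 and `exp` 1700003600 passes the lifetime check in this sketch, while `exp` 1700003601 fails it.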

## Example

```bash
curl https://api.anthropic.com/v1/organizations/federation_issuers \
    -H 'anthropic-version: 2026-10-21' \
    -H "Authorization: Bearer $ANTHROPIC_API_KEY"
```
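A single request returns one page. To collect every non-archived issuer, feed each `next_page` value back as `page` until it is null. This is a minimal sketch, assuming `jq` is installed, a hypothetical helper `list_all_issuers`, and a hypothetical `ANTHROPIC_OAUTH_TOKEN` variable that holds an `org:admin` OAuth access token.

```bash
# Hypothetical helper: print every issuer as one compact JSON object per line.
# Assumptions: jq is available; ANTHROPIC_OAUTH_TOKEN (hypothetical name) is set.
list_all_issuers() {
  local page="" body
  while :; do
    # Request the largest allowed page; add the cursor after the first request.
    set -- --data-urlencode "limit=100"
    if [ -n "$page" ]; then
      set -- "$@" --data-urlencode "page=$page"
    fi

    # Stop with an error on a transport failure or an HTTP error status.
    body=$(curl --silent --show-error --fail --get \
      https://api.anthropic.com/v1/organizations/federation_issuers \
      "$@" \
      -H 'anthropic-version: 2026-10-21' \
      -H "Authorization: Bearer $ANTHROPIC_OAUTH_TOKEN") || return 1

    printf '%s' "$body" | jq -c '.data[]'

    # A null next_page yields an empty string, which ends the loop.
    page=$(printf '%s' "$body" | jq -r '.next_page // empty')
    [ -n "$page" ] || break
  done
}
```

For example, `list_all_issuers | jq -r '.name'` prints one issuer name per line.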

### Response (200)

```json
{
  "data": [
    {
      "id": "fdis_01SDCCSbTxrXDpWc1phhtcfK",
      "archived_at": "2019-12-27T18:11:19.117Z",
      "archived_by_actor_id": "archived_by_actor_id",
      "check_jti": true,
      "created_at": "2024-10-30T23:58:27.427722Z",
      "created_by_actor_id": "created_by_actor_id",
      "issuer_url": "https://token.actions.githubusercontent.com",
      "jwks": {
        "type": "discovery",
        "ca_cert_pem": "ca_cert_pem",
        "discovery_base": "discovery_base"
      },
      "jwks_polling_disabled_at": "2019-12-27T18:11:19.117Z",
      "max_jwt_lifetime_seconds": 0,
      "name": "github-actions",
      "poll_status": {
        "consecutive_failures": 0,
        "last_fetched_at": "2019-12-27T18:11:19.117Z",
        "next_poll_at": "2019-12-27T18:11:19.117Z"
      },
      "type": "federation_issuer",
      "updated_at": "2024-10-30T23:58:27.427722Z",
      "updated_by_actor_id": "updated_by_actor_id"
    }
  ],
  "next_page": "next_page"
}
```
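A response of this shape can be reduced to a short health report by branching on `jwks.type` and reading the archive and polling fields. This is a minimal sketch, assuming `jq` is installed; the helper name `summarize_issuers`, the status labels, and their order of precedence are illustrative choices, not part of the API.

```bash
# Hypothetical helper: read one list response on stdin and print
# tab-separated rows of name, key source, and status.
# Assumption: jq is available. The status labels are illustrative only.
summarize_issuers() {
  jq -r '
    .data[]
    | [ .name,
        # Key source depends on the jwks variant.
        (if .jwks.type == "discovery" then (.jwks.discovery_base // .issuer_url)
         elif .jwks.type == "explicit_url" then .jwks.url
         else "inline (\(.jwks.keys | length) keys)"
         end),
        # First matching condition wins.
        (if .archived_at != null then "archived"
         elif .jwks_polling_disabled_at != null then "polling paused"
         elif .poll_status == null then "no poll status"
         elif .poll_status.consecutive_failures > 0 then "failing"
         else "ok"
         end)
      ]
    | @tsv'
}
```

Run it as `summarize_issuers < response.json`, where `response.json` is a hypothetical file holding a saved response. A null `poll_status` gets its own label because it is expected for inline-key issuers and does not by itself indicate a failure.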