---
title: List Federation Rule Workspaces
url: https://platform.claude.com/docs/en/api/organization/federation/rules/workspaces/list
---

# List Federation Rule Workspaces

**GET** `/v1/organizations/federation_rules/{federation_rule_id}/workspaces`

**Requires an OAuth access token with the `org:admin` scope**, obtained from `ant auth login --scope org:admin` or through a workload identity federation (WIF) rule. Admin API keys are not accepted. See [Manage WIF with the Admin API](https://platform.claude.com/docs/en/manage-claude/wif-admin-api?sdk=http).

List workspaces where this federation rule is enabled.

Returns all workspace enablements in a single response: the `limit` and
`page` parameters are accepted but have no effect, and `next_page` is
always `null`. The response contains explicit per-workspace enablements
only. For rules that use `applies_to_all_workspaces` or a legacy single
`workspace_id`, check those fields on the rule itself.
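
Because this endpoint omits two of the three ways a rule can reach a workspace, a coverage check has to look at all three. The following is a minimal sketch, assuming the three sources combine as a simple union and that you have already read `applies_to_all_workspaces` and `workspace_id` from the rule. The helper `rule_covers_workspace` and the `ws_*` IDs are hypothetical.

```bash
# Hypothetical helper; not part of the API or the ant CLI.
# Assumption: a rule covers a workspace if ANY of the three sources matches.
# Arguments:
#   $1    workspace ID to check
#   $2    the rule's applies_to_all_workspaces value ("true" or "false")
#   $3    the rule's legacy workspace_id (empty string if unset)
#   $4... workspace_id values from this endpoint's data array
rule_covers_workspace() {
  local target="$1"
  local applies_to_all="$2"
  local legacy_id="$3"
  local id
  shift 3

  # Source 1: the rule applies to every workspace.
  if [ "$applies_to_all" = "true" ]; then
    return 0
  fi

  # Source 2: the legacy single-workspace field on the rule.
  if [ -n "$legacy_id" ] && [ "$legacy_id" = "$target" ]; then
    return 0
  fi

  # Source 3: the explicit enablements this endpoint returns.
  for id in "$@"; do
    if [ "$id" = "$target" ]; then
      return 0
    fi
  done
  return 1
}

# Placeholder IDs: ws_b appears among the explicit enablements.
if rule_covers_workspace ws_b false "" ws_a ws_b; then
  echo "covered"  # prints "covered"
fi
```

Under this reading, an empty `data` array does not by itself mean the rule is unused.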

## Path parameters

- `federation_rule_id: string`

  ID of the federation rule.

## Query parameters

- `limit: optional number`

  Number of results per page. Accepted but has no effect on this endpoint.

  default: 20, minimum: 1, maximum: 100

- `page: optional string`

  Opaque cursor from a previous response's `next_page`. Accepted but has no effect on this endpoint.

## Headers

- `"anthropic-version": optional string`

  The version of the Claude API you want to use.

  Read more about [versioning and our version history](https://platform.claude.com/docs/en/api/versioning?sdk=http).

## Returns

- `data: array of FederationRuleWorkspace`

  - `type: "federation_rule_workspace"`

    default: federation_rule_workspace

  - `created_at: string`

    When this workspace was enabled for the rule.

    format: date-time

  - `created_by_actor_id: string or null`

    Tagged ID (`user_...` or `svac_...`) of the actor that enabled this workspace for the rule, if known.

  - `federation_rule_id: string`

    Tagged ID of the federation rule.

  - `workspace_id: string`

    Tagged ID of the workspace this rule is enabled for.

  - `workspace_name: string or null`

    Workspace display name. Populated in list responses such as this one; `null` in the response returned when a workspace is enabled for a rule.

- `next_page: string or null`

  Opaque cursor for the next page. Always `null` for this endpoint, because all results are returned in a single response.
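
The prefix of `created_by_actor_id` indicates what kind of actor enabled the workspace, and the field can be `null`. The sketch below shows one way to branch on it. The helper `actor_kind` and the sample IDs are hypothetical, and reading `svac_` as "service account" is an assumption.

```bash
# Hypothetical helper: map a created_by_actor_id value to a readable label.
actor_kind() {
  case "$1" in
    user_*) echo "user" ;;
    svac_*) echo "service account" ;;  # assumption: svac_ marks a service account
    ""|null) echo "unknown" ;;         # the field is nullable
    *) echo "unrecognized" ;;          # tolerate prefixes not listed on this page
  esac
}

# Placeholder IDs for illustration only.
actor_kind "user_example"  # prints "user"
actor_kind "null"          # prints "unknown"
```

Keeping `unknown` separate from `unrecognized` distinguishes a missing actor from an unexpected prefix.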

## Example

```bash
curl https://api.anthropic.com/v1/organizations/federation_rules/$FEDERATION_RULE_ID/workspaces \
    -H 'anthropic-version: 2026-10-21' \
    -H "Authorization: Bearer $ANTHROPIC_API_KEY"
```

### Response (200)

```json
{
  "data": [
    {
      "created_at": "2024-10-30T23:58:27.427722Z",
      "created_by_actor_id": "created_by_actor_id",
      "federation_rule_id": "federation_rule_id",
      "type": "federation_rule_workspace",
      "workspace_id": "workspace_id",
      "workspace_name": "workspace_name"
    }
  ],
  "next_page": "next_page"
}
```
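
To use the response in a script, the request can be wrapped in a function and the `data` array flattened into one line per workspace. This is a minimal sketch, assuming `jq` is installed and that `ANTHROPIC_AUTH_TOKEN` (an assumed variable name) holds an OAuth access token with the `org:admin` scope. Both function names are hypothetical.

```bash
# Hypothetical helper: fetch the enablements for the rule ID given as $1.
# Assumption: ANTHROPIC_AUTH_TOKEN holds an org:admin OAuth access token.
# --fail makes curl exit non-zero on HTTP status 400 and above.
list_rule_workspaces() {
  curl --fail --silent --show-error \
    "https://api.anthropic.com/v1/organizations/federation_rules/$1/workspaces" \
    -H 'anthropic-version: 2026-10-21' \
    -H "Authorization: Bearer $ANTHROPIC_AUTH_TOKEN"
}

# Hypothetical helper: read the response on stdin and print one
# tab-separated row per workspace. The // operator replaces null with "-".
format_workspaces() {
  jq -r '.data[]
    | [.workspace_id, (.workspace_name // "-"), (.created_by_actor_id // "-"), .created_at]
    | @tsv'
}

# Usage:
#   list_rule_workspaces "$FEDERATION_RULE_ID" | format_workspaces
```

No pagination loop is needed, since one request returns every explicit enablement.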