---
title: List Federation Rules
url: https://platform.claude.com/docs/en/api/organization/federation/rules/list
---

# List Federation Rules

**GET** `/v1/organizations/federation_rules`

**Requires an OAuth access token with the `org:admin` scope**, obtained from `ant auth login --scope org:admin` or through a workload identity federation (WIF) rule; Admin API keys are not accepted. See [Manage WIF with the Admin API](https://platform.claude.com/docs/en/manage-claude/wif-admin-api?sdk=http).

List federation rules in your organization.

Optionally filter by issuer with `issuer_id`. Archived rules are excluded
unless `include_archived=true`.

## Query parameters

- `include_archived: optional boolean`

  Include archived rules in the results.

  default: false

- `issuer_id: optional string`

  Filter to rules referencing this federation issuer.

- `limit: optional number`

  Number of results per page.

  default: 20, minimum: 1, maximum: 100

- `page: optional string`

  Opaque cursor from a previous response's `next_page`.
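
A minimal sketch of combining these query parameters in one request. The function name `list_rules_for_issuer` and the variable `ANTHROPIC_OAUTH_TOKEN` are hypothetical; the variable is assumed to hold an OAuth access token with the `org:admin` scope. The `anthropic-version` value is the one used in this page's example request.

```bash
# Hypothetical helper: fetch one page of rules for an issuer, archived rules included.
# Assumption: ANTHROPIC_OAUTH_TOKEN holds an OAuth access token with the org:admin scope.
list_rules_for_issuer() {
  local issuer_id="$1"
  # -G appends the --data-urlencode pairs to the URL as a GET query string.
  curl -sS --fail -G https://api.anthropic.com/v1/organizations/federation_rules \
    --data-urlencode "issuer_id=${issuer_id}" \
    --data-urlencode "include_archived=true" \
    --data-urlencode "limit=100" \
    -H 'anthropic-version: 2026-10-21' \
    -H "Authorization: Bearer ${ANTHROPIC_OAUTH_TOKEN}"
}
```

Call it as `list_rules_for_issuer "$ISSUER_ID"`, where `ISSUER_ID` is a placeholder for the issuer's tagged ID. `limit=100` requests the largest page size the endpoint allows.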

## Headers

- `"anthropic-version": optional string`

  The version of the Claude API to use.

  See [versioning and version history](https://platform.claude.com/docs/en/api/versioning?sdk=http) for details.

## Returns

- `data: array of FederationRule`

  - `type: "federation_rule"`

    default: federation_rule

  - `id: string`

    Tagged ID of the federation rule.

  - `applies_to_all_workspaces: boolean`

    When true, this rule is enabled for every workspace in the organization (including workspaces created after the rule), and `workspace_ids` is ignored at exchange time.

  - `archived_at: string or null`

    If set, this rule is archived and rejects token exchange.

    format: date-time

  - `archived_by_actor_id: string or null`

    Tagged ID (`user_`/`svac_`) of the actor that archived this rule.

  - `attributes: map[string] or null`

    CEL expressions extracting named values from claims. Not yet supported; always null.

  - `created_at: string`

    When this rule was created.

    format: date-time

  - `created_by_actor_id: string or null`

    Tagged ID (`user_`/`svac_`) of the actor that created this rule.

  - `description: string or null`

    Optional free-text description.

  - `issuer_id: string`

    Tagged ID of the issuer whose tokens this rule accepts.

  - `issuer_name: string or null`

    Issuer's display name at read time.

  - `match: FederationRuleMatch`

    Conditions the verified JWT must satisfy for this rule to apply. All populated matcher fields must pass.

    - `audience: optional string or null`

      Exact match against the `aud` claim (or against any of its elements if `aud` is an array). When omitted, the JWT's `aud` must still equal Anthropic's expected audience for the issuer; setting this field overrides that default.

      maxLength: 1024

    - `claims: optional map[string] or null`

      Exact-match `{claim: value}` pairs against top-level claims. Only string-valued claims can be matched; use `condition` for non-string claims.

    - `condition: optional string or null`

      CEL expression over claims for logic the structural fields can't express. Must evaluate to a boolean and may reference only the `claims` variable; a constant-true expression (such as `true`) is rejected with 400.

      maxLength: 4096

    - `subject_prefix: optional string or null`

      Matched against the verified JWT's `sub` claim. Exact match unless the value ends with `*`, in which case it is a prefix match. Example: `repo:my-org/my-repo:ref:refs/heads/main`.

      maxLength: 1024

  - `name: string`

    Admin-chosen slug identifier.

  - `oauth_scope: string`

    Space-separated OAuth scopes granted on the minted token.

  - `target: ServiceAccountTarget`

    What this rule targets. Check `type` before reading the other fields. Tokens minted via a rule whose target `type` is `service_account` act as that service account.

    - `type: "service_account"`

    - `service_account_id: string`

      Tagged ID of the service account to mint tokens for.

    - `service_account_name: optional string or null`

      Service account's display name at read time. Ignored on writes.

  - `token_lifetime_seconds: number`

    Lifetime in seconds of access tokens minted via this rule. Minted tokens are capped at `max(60, min(this value, 2 × remaining assertion validity))` seconds.

  - `updated_at: string`

    When this rule was last updated.

    format: date-time

  - `updated_by_actor_id: string or null`

    Tagged ID (`user_`/`svac_`) of the actor that last updated this rule.

  - `workspace_id: string or null`

    Legacy single-workspace binding. Prefer `workspace_ids` and the `/federation_rules/{federation_rule_id}/workspaces` sub-resource for managing workspace enablement.

  - `workspace_ids: array of string`

    Tagged IDs of the workspaces this rule is enabled for. May be empty for older rules that only carry the legacy `workspace_id` binding. Ignored at exchange time when `applies_to_all_workspaces` is true (the list may still be non-empty).

- `next_page: string or null`

  Opaque cursor for the next page, or null if no more results.
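
The `subject_prefix` semantics can be checked locally with a small sketch. The function `subject_matches` and the sample subjects are hypothetical; this mirrors the documented behavior and is not the server's implementation.

```bash
# Hypothetical helper: succeed when a JWT `sub` satisfies a `subject_prefix` value.
subject_matches() {
  local pattern="$1" sub="$2"
  case "$pattern" in
    *'*')
      # Trailing `*`: drop it and compare the rest as a literal prefix.
      case "$sub" in
        "${pattern%?}"*) return 0 ;;
        *) return 1 ;;
      esac
      ;;
    *)
      # No trailing `*`: require an exact match.
      [ "$sub" = "$pattern" ]
      ;;
  esac
}

# Prefix match on a hypothetical subject; prints "match".
subject_matches 'repo:my-org/my-repo:*' 'repo:my-org/my-repo:ref:refs/heads/main' && echo match
# Without `*`, a shared prefix is not enough; prints "no match".
subject_matches 'repo:my-org/my-repo' 'repo:my-org/my-repo:ref:refs/heads/main' || echo 'no match'
```

Ending the prefix at a delimiter matters: `repo:my-org/my-repo*` would also match a subject that begins with `repo:my-org/my-repo-fork`, while `repo:my-org/my-repo:*` would not.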
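
The cap described under `token_lifetime_seconds` can be worked through with a short sketch. The function `token_lifetime_cap` and the input values are hypothetical, and both inputs are assumed to be whole seconds.

```bash
# Hypothetical helper: max(60, min(configured, 2 * remaining)).
# Assumption: both arguments are non-negative integers in seconds.
token_lifetime_cap() {
  local configured="$1" remaining="$2"
  local cap=$(( 2 * remaining ))
  # Take the smaller of the configured lifetime and twice the remaining validity.
  if [ "$configured" -lt "$cap" ]; then cap="$configured"; fi
  # Apply the 60-second floor.
  if [ "$cap" -lt 60 ]; then cap=60; fi
  echo "$cap"
}

token_lifetime_cap 3600 7200   # prints 3600 (configured value applies)
token_lifetime_cap 3600 300    # prints 600 (limited by the assertion)
token_lifetime_cap 3600 10     # prints 60 (floor applies)
```

An assertion that is close to expiry therefore yields a shorter-lived token than `token_lifetime_seconds` alone suggests.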

## Example

```bash
curl https://api.anthropic.com/v1/organizations/federation_rules \
    -H 'anthropic-version: 2026-10-21' \
    -H "Authorization: Bearer $ANTHROPIC_API_KEY"
```

### Response (200)

```json
{
  "data": [
    {
      "id": "fdrl_01SDCCSbTxrXDpWc1phhtcfK",
      "applies_to_all_workspaces": true,
      "archived_at": "2019-12-27T18:11:19.117Z",
      "archived_by_actor_id": "archived_by_actor_id",
      "attributes": {
        "foo": "string"
      },
      "created_at": "2024-10-30T23:58:27.427722Z",
      "created_by_actor_id": "created_by_actor_id",
      "description": "description",
      "issuer_id": "issuer_id",
      "issuer_name": "issuer_name",
      "match": {
        "audience": "audience",
        "claims": {
          "foo": "string"
        },
        "condition": "condition",
        "subject_prefix": "subject_prefix"
      },
      "name": "prod-deploy-pipeline",
      "oauth_scope": "oauth_scope",
      "target": {
        "service_account_id": "svac_01SDCCSbTxrXDpWc1phhtcfK",
        "type": "service_account",
        "service_account_name": "service_account_name"
      },
      "token_lifetime_seconds": 0,
      "type": "federation_rule",
      "updated_at": "2024-10-30T23:58:27.427722Z",
      "updated_by_actor_id": "updated_by_actor_id",
      "workspace_id": "workspace_id",
      "workspace_ids": [
        "string"
      ]
    }
  ],
  "next_page": "next_page"
}
```
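
To retrieve every non-archived rule, a client can pass each response's `next_page` value as the `page` parameter until it is null. This is a minimal sketch: `list_all_rule_pages` and `ANTHROPIC_OAUTH_TOKEN` are hypothetical names, and the variable is assumed to hold an `org:admin` OAuth access token.

```bash
# Hypothetical helper: print the JSON body of every page of federation rules.
# Assumption: ANTHROPIC_OAUTH_TOKEN holds an OAuth access token with the org:admin scope.
list_all_rule_pages() {
  local page="" body
  while :; do
    # Rebuild the query arguments; the first request carries no cursor.
    set -- --data-urlencode "limit=100"
    if [ -n "$page" ]; then
      set -- "$@" --data-urlencode "page=${page}"
    fi
    body="$(curl -sS --fail -G https://api.anthropic.com/v1/organizations/federation_rules \
      "$@" \
      -H 'anthropic-version: 2026-10-21' \
      -H "Authorization: Bearer ${ANTHROPIC_OAUTH_TOKEN}")" || return 1
    printf '%s\n' "$body"
    # A null next_page yields an empty string.
    page="$(printf '%s\n' "$body" | jq -r '.next_page // empty')"
    [ -n "$page" ] || break
  done
}
```

The cursor is opaque, so the loop forwards it URL-encoded and otherwise unchanged.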