---
title: List Invites
url: https://platform.claude.com/docs/en/api/organization/invites/list
---

# List Invites

**GET** `/v1/organizations/invites`

Lists the organization's Invites, one page at a time, optionally filtered by email, role, or status.

## Query parameters

- `after_id: optional string`

  ID of the object to use as a cursor for pagination. When provided, returns the page of results immediately after this object.

- `before_id: optional string`

  ID of the object to use as a cursor for pagination. When provided, returns the page of results immediately before this object.

- `email: optional string`

  Filter by the email address the Invite was sent to. Matches the same way as the Users list's `email` filter (normalized, case-insensitive).

  format: email

- `limit: optional number`

  Number of items to return per page.

  Defaults to `20`. Ranges from `1` to `1000`.

  default: 20, minimum: 1, maximum: 1000

- `"roles[]": optional array of string`

  Filter to Invites whose `role` equals one of the supplied values. Repeatable; values are OR'ed together.

  Accepted values depend on the organization type: Console and API organizations accept `user`, `developer`, `billing`, `admin`, and `claude_code_user`; Claude Enterprise organizations accept `user`, `owner`, `primary_owner`, `membership_admin`, and `managed`.

- `"statuses[]": optional array of "accepted" or "expired" or "pending"`

  Filter by Invite status. Repeatable; values are OR'ed together. Omit to return `pending`, `accepted`, and `expired` Invites alike.

  - `"accepted"`

  - `"expired"`

  - `"pending"`
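
The sketch below shows one way to pass these filters with `curl`. It assumes array parameters are sent by repeating the `roles[]` and `statuses[]` keys, and it reuses the host and headers from the Example section. The function names `list_open_invites` and `find_invites_by_email` are hypothetical.

```bash
# Hypothetical helper: Invites that are pending OR expired, for role developer OR user.
# Assumption: repeating the key is how multiple values are supplied.
list_open_invites() {
  # -G moves the data arguments into the query string of a GET request.
  # --globoff stops curl from reading [] as its own URL range syntax.
  curl --silent --show-error --fail --globoff -G \
      https://api.anthropic.com/v1/organizations/invites \
      -H 'anthropic-version: 2026-10-21' \
      -H "Authorization: Bearer $ANTHROPIC_API_KEY" \
      --data-urlencode 'statuses[]=pending' \
      --data-urlencode 'statuses[]=expired' \
      --data-urlencode 'roles[]=developer' \
      --data-urlencode 'roles[]=user' \
      --data-urlencode 'limit=100'
}

# Hypothetical helper: Invites sent to the address given as the first argument.
find_invites_by_email() {
  # --data-urlencode escapes the value, so characters such as + survive intact.
  curl --silent --show-error --fail -G \
      https://api.anthropic.com/v1/organizations/invites \
      -H 'anthropic-version: 2026-10-21' \
      -H "Authorization: Bearer $ANTHROPIC_API_KEY" \
      --data-urlencode "email=$1"
}
```

For example, `find_invites_by_email user@example.com` prints the JSON page of matching Invites. The `developer` role applies to Console and API organizations, so a Claude Enterprise organization would substitute one of its own roles.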

## Headers

- `"anthropic-version": optional string`

  The version of the Claude API you want to use.

  Read more in the [versioning guide and version history](https://platform.claude.com/docs/en/api/versioning?sdk=http).

## Returns

- `data: array of OrganizationInvite`

  - `type: "invite"`

    Object type.

    For Invites, this is always `"invite"`.

    default: invite

  - `id: string`

    ID of the Invite.

  - `accepted_at: string or null`

    RFC 3339 datetime string indicating when the Invite was accepted, or null if it has not been accepted.

    format: date-time

  - `created_by: OrganizationInviteActor or null`

    Who sent the Invite: a User, a service account, an Admin API key, an API key, or Anthropic staff. Null if the sender isn't recorded.

    - `OrganizationInviteUserActor object`

      - `type: "user_actor"`

        Actor type. Always `"user_actor"` for a User.

        default: user_actor

      - `user_id: string`

        ID of the User who sent the Invite.

    - `OrganizationInviteServiceAccountActor object`

      - `type: "service_account_actor"`

        Actor type. Always `"service_account_actor"` for a service account.

        default: service_account_actor

      - `service_account_id: string`

        ID of the service account that sent the Invite.

    - `OrganizationInviteAdminAPIKeyActor object`

      - `type: "admin_api_key_actor"`

        Actor type. Always `"admin_api_key_actor"` for an Admin API key.

        default: admin_api_key_actor

      - `admin_api_key_id: string`

        ID of the Admin API key that sent the Invite.

    - `OrganizationInviteAPIActor object`

      - `type: "api_actor"`

        Actor type. Always `"api_actor"` for an API key.

        default: api_actor

      - `api_key_id: string`

        ID of the API key that sent the Invite.

    - `OrganizationInviteAnthropicActor object`

      - `type: "anthropic_actor"`

        Actor type. Always `"anthropic_actor"` for Anthropic staff.

        default: anthropic_actor

      - `email_address: unknown or null`

        Always null. Anthropic staff aren't named.

  - `email: string`

    Email of the User being invited.

  - `expires_at: string`

    RFC 3339 datetime string indicating when the Invite expires.

    format: date-time

  - `invited_at: string`

    RFC 3339 datetime string indicating when the Invite was created.

    format: date-time

  - `rbac_group_ids: array of string`

    RBAC group IDs recorded on the Invite (Claude Enterprise organizations), to be assigned to the User when the Invite is accepted. Empty (`[]`) when the Invite has no groups.

  - `role: OrganizationRole`

    Organization role of the User being invited.

    - `"admin"`

    - `"billing"`

    - `"claude_code_user"`

    - `"developer"`

    - `"managed"`

    - `"membership_admin"`

    - `"owner"`

    - `"primary_owner"`

    - `"user"`

  - `status: "accepted" or "deleted" or "expired" or "pending"`

    Status of the Invite.

    - `"accepted"`

    - `"deleted"`

    - `"expired"`

    - `"pending"`

- `first_id: string or null`

  First ID in the `data` list. Can be used as the `before_id` for the previous page.

- `has_more: boolean`

  Indicates whether there are more results in the requested page direction.

- `last_id: string or null`

  Last ID in the `data` list. Can be used as the `after_id` for the next page.
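
A minimal sketch of forward pagination using these fields: request a page, then pass its `last_id` as `after_id` until `has_more` is false. It assumes `jq` is installed and reuses the host and headers from the Example section. The function name `list_all_invites` is hypothetical.

```bash
# Hypothetical helper: print every Invite as one JSON object per line.
# Assumption: jq is available for parsing the response.
list_all_invites() {
  local after_id="" page
  local -a query
  while true; do
    query=(--data-urlencode 'limit=1000')  # largest page size allowed
    if [ -n "$after_id" ]; then
      query+=(--data-urlencode "after_id=$after_id")
    fi

    # --fail makes curl exit non-zero on HTTP errors, which aborts the loop.
    page=$(curl --silent --show-error --fail -G \
        https://api.anthropic.com/v1/organizations/invites \
        -H 'anthropic-version: 2026-10-21' \
        -H "Authorization: Bearer $ANTHROPIC_API_KEY" \
        "${query[@]}") || return 1

    jq -c '.data[]' <<<"$page"

    # Stop on the final page, or if there is no cursor to continue from.
    [ "$(jq -r '.has_more' <<<"$page")" = "true" ] || break
    after_id=$(jq -r '.last_id // empty' <<<"$page")
    [ -n "$after_id" ] || break
  done
}
```

For example, `list_all_invites | wc -l` counts the returned Invites. The extra check on `last_id` guards against an endless loop, since the field can be null.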

## Example

```bash
curl https://api.anthropic.com/v1/organizations/invites \
    -H 'anthropic-version: 2026-10-21' \
    -H "Authorization: Bearer $ANTHROPIC_API_KEY"
```
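
To step backward, the same request can carry a page's `first_id` as `before_id`. This is a sketch; the function name `previous_invites_page` is hypothetical.

```bash
# Hypothetical helper: fetch the page immediately before a given Invite ID.
# The first argument is the first_id of the page currently in hand.
previous_invites_page() {
  local first_id="${1:?usage: previous_invites_page FIRST_ID}"
  curl --silent --show-error --fail -G \
      https://api.anthropic.com/v1/organizations/invites \
      -H 'anthropic-version: 2026-10-21' \
      -H "Authorization: Bearer $ANTHROPIC_API_KEY" \
      --data-urlencode "before_id=$first_id"
}
```

Because `has_more` follows the requested direction, in this response it indicates whether still earlier pages exist.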

### Response (200)

```json
{
  "data": [
    {
      "id": "invite_015gWxCN9Hfg2QhZwTK7Mdeu",
      "accepted_at": "2019-12-27T18:11:19.117Z",
      "created_by": {
        "type": "user_actor",
        "user_id": "user_01WxYzAbCdEfGhJkMnPqRsTu"
      },
      "email": "user@example.com",
      "expires_at": "2024-11-20T23:58:27.427722Z",
      "invited_at": "2024-10-30T23:58:27.427722Z",
      "rbac_group_ids": [
        "string"
      ],
      "role": "admin",
      "status": "pending",
      "type": "invite"
    }
  ],
  "first_id": "first_id",
  "has_more": true,
  "last_id": "last_id"
}
```
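
The ID field inside `created_by` depends on its `type`, so a client needs to branch on it. The sketch below shows one way to do that, assuming `jq` is installed. The function name `describe_senders` and the output labels are hypothetical.

```bash
# Hypothetical helper: read a response on stdin and print
# email, status, and sender as tab-separated columns.
# Assumption: jq is available; the sender labels are illustrative.
describe_senders() {
  jq -r '.data[]
    | (.created_by as $a
       | if $a == null then "unrecorded"
         elif $a.type == "user_actor" then "user:" + $a.user_id
         elif $a.type == "service_account_actor" then "service_account:" + $a.service_account_id
         elif $a.type == "admin_api_key_actor" then "admin_api_key:" + $a.admin_api_key_id
         elif $a.type == "api_actor" then "api_key:" + $a.api_key_id
         elif $a.type == "anthropic_actor" then "anthropic"
         else $a.type
         end) as $sender
    | [.email, .status, $sender]
    | @tsv'
}
```

Piping the response above through `describe_senders` prints `user@example.com`, `pending`, and `user:user_01WxYzAbCdEfGhJkMnPqRsTu` on one line. The final `else` falls back to the raw `type` for any actor type not handled here.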