---
title: List Organization Rate Limits
url: https://platform.claude.com/docs/en/api/organization/rate_limits/list
---

# List Organization Rate Limits

**GET** `/v1/organizations/rate_limits`

List Messages API rate limits for your organization.

Each entry corresponds to one rate-limit group (either a model family
or an API-surface category such as the Message Batches API or the web
search tool) and contains the set of limiter values that apply to it.

When `limit` is omitted, every matching entry is returned in a single
page. When `limit` truncates the result, pass the response's `next_page`
value as the `page` parameter to fetch the remaining entries.
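
A minimal sketch of that pagination loop, assuming `curl` and `jq` are installed and `ANTHROPIC_API_KEY` is set. The function name `list_all_rate_limits` and the default page size of `100` are hypothetical choices for illustration; the URL, headers, and parameter names come from this page.

```bash
# Hypothetical helper: print every rate-limit entry, one JSON object per line.
# Assumes curl and jq are available and ANTHROPIC_API_KEY is set.
list_all_rate_limits() {
  local page_size="${1:-100}" cursor="" body  # 100 is an arbitrary default
  while true; do
    # Build the query arguments; the first request carries no cursor.
    set -- --data-urlencode "limit=$page_size"
    if [ -n "$cursor" ]; then
      set -- "$@" --data-urlencode "page=$cursor"
    fi
    # -G sends the encoded arguments as a query string; -f fails on HTTP errors.
    body=$(curl -fsS -G https://api.anthropic.com/v1/organizations/rate_limits \
      -H 'anthropic-version: 2026-10-21' \
      -H "Authorization: Bearer $ANTHROPIC_API_KEY" \
      "$@") || return 1
    printf '%s\n' "$body" | jq -c '.data[]'
    # A null next_page becomes an empty string, which ends the loop.
    cursor=$(printf '%s\n' "$body" | jq -r '.next_page // empty')
    [ -n "$cursor" ] || break
  done
}
```

For example, `list_all_rate_limits 50` requests at most 50 entries per page. The cursor is opaque, so the sketch URL-encodes it and passes it back without parsing it.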

## Query parameters

- `group_type: optional "batch" or "files" or "model_group" or 3 more`

  Return only entries whose `group.type` matches this value.

  - `"batch"`

  - `"files"`

  - `"model_group"`

  - `"skills"`

  - `"token_count"`

  - `"web_search"`

- `limit: optional number`

  Maximum number of items to return per page. Ranges from `1` to `1000`.

  When omitted, every remaining entry is returned in a single page and `next_page` is `null`.

  minimum: 1, maximum: 1000

- `model: optional string`

  Return only the single entry whose group contains this model. Accepts full model names and aliases. Returns `404` if the model is not found or has no rate limits for this organization.

- `page: optional string`

  Opaque cursor taken from a previous response's `next_page`. Omit it to start from the first page.
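
One way to apply a single filter and treat the `404` documented for `model` separately from other failures is sketched here, assuming `curl` is installed and `ANTHROPIC_API_KEY` is set. The function name `rate_limits_where` and its exit codes are hypothetical.

```bash
# Hypothetical helper: rate_limits_where <parameter> <value>
# Prints the response body on 200; returns 2 on 404 and 1 on any other failure
# (these exit codes are an arbitrary convention for this sketch).
rate_limits_where() {
  local out code
  # -w appends the HTTP status code on its own final line.
  out=$(curl -sS -G https://api.anthropic.com/v1/organizations/rate_limits \
    --data-urlencode "$1=$2" \
    -H 'anthropic-version: 2026-10-21' \
    -H "Authorization: Bearer $ANTHROPIC_API_KEY" \
    -w '\n%{http_code}') || return 1
  code=$(printf '%s\n' "$out" | tail -n 1)
  case "$code" in
    200) printf '%s\n' "$out" | sed '$d' ;;  # drop the status line
    404) echo "no rate limits found for $1=$2" >&2; return 2 ;;
    *)   echo "unexpected HTTP status $code" >&2; return 1 ;;
  esac
}
```

For example, `rate_limits_where group_type batch` filters by group type, and `rate_limits_where model "$MODEL_NAME"` looks up one model, where `MODEL_NAME` is a placeholder for a full model name or alias.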

## Headers

- `"anthropic-version": optional string`

  The version of the Claude API you want to use.

  For details and the version history, see the [versioning documentation](https://platform.claude.com/docs/en/api/versioning?sdk=http).

## Returns

- `data: array of OrganizationRateLimit`

  Rate-limit entries for the organization, one per group.

  - `type: "rate_limit"`

    Object type. Always `rate_limit` for organization rate-limit entries.

    default: rate_limit

  - `id: string`

    Identifier of this rate-limit entry. It is stable within the organization and differs between organizations; the group's own identifier is `group.id`. To set a workspace's overrides for this group, pass the entry's `id` (not `group.id`) as `rate_limit_id`.

  - `group: OrganizationRateLimitModelGroup or OrganizationRateLimitBatchGroup or OrganizationRateLimitTokenCountGroup or 3 more`

    The rate-limit group this entry's limits apply to.

    - `OrganizationRateLimitModelGroup object`

      - `type: "model_group"`

        Always `model_group`: a family of models.

        default: model_group

      - `id: string`

        Opaque identifier of the rate-limit group (for example, `rlg_01VPTCmyiu5ZLsWkcxYG2pY8`). It is the same in every organization and never changes, unlike the entry's own identifier, which differs per organization.

      - `display_name: string`

        Human-readable name of the model group (for example, `Claude Sonnet 4.x`). For display only; it may change.

    - `OrganizationRateLimitBatchGroup object`

      - `type: "batch"`

        Always `batch`: the Message Batches API.

        default: batch

      - `id: string`

        Opaque identifier of the rate-limit group (for example, `rlg_01VPTCmyiu5ZLsWkcxYG2pY8`). It is the same in every organization and never changes, unlike the entry's own identifier, which differs per organization.

    - `OrganizationRateLimitTokenCountGroup object`

      - `type: "token_count"`

        Always `token_count`: the Token Count API.

        default: token_count

      - `id: string`

        Opaque identifier of the rate-limit group (for example, `rlg_01VPTCmyiu5ZLsWkcxYG2pY8`). It is the same in every organization and never changes, unlike the entry's own identifier, which differs per organization.

    - `OrganizationRateLimitFilesGroup object`

      - `type: "files"`

        Always `files`: the Files API.

        default: files

      - `id: string`

        Opaque identifier of the rate-limit group (for example, `rlg_01VPTCmyiu5ZLsWkcxYG2pY8`). It is the same in every organization and never changes, unlike the entry's own identifier, which differs per organization.

    - `OrganizationRateLimitSkillsGroup object`

      - `type: "skills"`

        Always `skills`: the Skills API.

        default: skills

      - `id: string`

        Opaque identifier of the rate-limit group (for example, `rlg_01VPTCmyiu5ZLsWkcxYG2pY8`). It is the same in every organization and never changes, unlike the entry's own identifier, which differs per organization.

    - `OrganizationRateLimitWebSearchGroup object`

      - `type: "web_search"`

        Always `web_search`: the Messages API web search tool.

        default: web_search

      - `id: string`

        Opaque identifier of the rate-limit group (for example, `rlg_01VPTCmyiu5ZLsWkcxYG2pY8`). It is the same in every organization and never changes, unlike the entry's own identifier, which differs per organization.

  - `limits: array of OrganizationRateLimitValue`

    The limiter values that apply to this group.

    - `type: string`

      The limiter type (for example, `requests_per_minute` or `input_tokens_per_minute_cache_aware`).

    - `value: number`

      The configured limit value for this limiter type.

  - `models: array of string or null`

    Model names this entry's limits apply to, including aliases. `null` when `group.type` is not `"model_group"`. The list covers the models your organization has access to, so it can differ between organizations.

- `next_page: string or null`

  Opaque cursor for the next page of results, or `null` when no entries remain beyond this response.
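
Only model groups carry `display_name`, and `models` is `null` for every other group type, so a consumer has to handle both shapes. A minimal sketch that flattens a response into one row per limiter, assuming `jq` is installed; the function name `summarize_rate_limits` and the column layout are hypothetical.

```bash
# Hypothetical helper: read a response body on stdin and print tab-separated
# rows of group, limiter type, value, and comma-joined model names.
# Assumes jq is available.
summarize_rate_limits() {
  jq -r '
    .data[]
    # Fall back to the group type when there is no display_name.
    | (.group.display_name // .group.type) as $group
    # Treat a null models field as an empty list.
    | ((.models // []) | join(",")) as $models
    | .limits[]
    | [$group, .type, .value, $models]
    | @tsv
  '
}
```

Pipe a response body into `summarize_rate_limits`. The sketch uses `display_name` only as a label, since it may change; code that needs a stable key should use `group.id` instead.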

## Example

```bash
curl https://api.anthropic.com/v1/organizations/rate_limits \
    -H 'anthropic-version: 2026-10-21' \
    -H "Authorization: Bearer $ANTHROPIC_API_KEY"
```

### Response (200)

```json
{
  "data": [
    {
      "id": "id",
      "group": {
        "id": "id",
        "display_name": "display_name",
        "type": "model_group"
      },
      "limits": [
        {
          "type": "type",
          "value": 0
        }
      ],
      "models": [
        "string"
      ],
      "type": "rate_limit"
    }
  ],
  "next_page": "next_page"
}
```
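
The response holds two identifiers per entry: `group.id`, which is the same in every organization, and the entry's `id`, which is the value to pass as `rate_limit_id`. A minimal sketch that resolves the first to the second, assuming `jq` is installed; the function name `entry_id_for_group` is hypothetical.

```bash
# Hypothetical helper: entry_id_for_group <group_id>
# Reads a response body on stdin and prints the matching entry's id.
# Assumes jq is available; -e makes jq exit non-zero when nothing matches.
entry_id_for_group() {
  jq -er --arg gid "$1" '.data[] | select(.group.id == $gid) | .id'
}
```

For example, pipe a response body into `entry_id_for_group rlg_01VPTCmyiu5ZLsWkcxYG2pY8`. Omit `limit` on the request so that all entries arrive in a single page and the lookup cannot miss a later one.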

## Example (Claude Platform on AWS)

```bash
curl "https://aws-external-anthropic.$AWS_REGION.api.aws/v1/organizations/rate_limits" \
    -H 'anthropic-version: 2026-10-21' \
    --aws-sigv4 "aws:amz:$AWS_REGION:aws-external-anthropic" \
    --user "$AWS_ACCESS_KEY_ID:$AWS_SECRET_ACCESS_KEY" \
    -H "x-amz-security-token: $AWS_SESSION_TOKEN" \
    -H "anthropic-workspace-id: $ANTHROPIC_AWS_WORKSPACE_ID"
```

## Example (Google Cloud, Anthropic managed)

```bash
curl "https://claude.googleapis.com/v1/projects/$ANTHROPIC_GOOGLE_CLOUD_PROJECT/locations/global/claudeOrganization/invoke/v1/organizations/rate_limits" \
    -H 'anthropic-version: 2026-10-21' \
    -H "Authorization: Bearer $(gcloud auth application-default print-access-token)"
```