---
title: List Plugin Installation Settings
url: https://platform.claude.com/docs/en/api/organization/plugins/installation_settings/list
---

# List Plugin Installation Settings

**GET** `/v1/organizations/plugins/{plugin_id}/installation_settings`

List an organization-owned Plugin's installation settings, most recently created
first. The settings determine which members the Plugin is for.

The list holds the Plugin's own organization-wide setting (absent while the Plugin
inherits its marketplace's default) and each RBAC Group's own setting. A
member-owned Plugin has shares instead of installation settings, so this path
returns a 404 for it.
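
A minimal sketch of telling these cases apart. It filters on `target_type=organization` and assumes an empty result means the Plugin inherits its marketplace's default. The function name `org_preference`, the `inherited` label, and the exit codes are hypothetical; the headers match the Example section.

```bash
# Hypothetical helper: print the Plugin's own organization-wide preference,
# or "inherited" when the filtered list is empty. Usage: org_preference PLUGIN_ID
org_preference() {
  url="https://api.anthropic.com/v1/organizations/plugins/$1/installation_settings"

  # -w appends the HTTP status code as the last line of the output.
  reply=$(curl -sS -w '\n%{http_code}' "$url?target_type=organization" \
    -H 'anthropic-version: 2026-10-21' \
    -H "Authorization: Bearer $ANTHROPIC_API_KEY") || return 1
  code=$(printf '%s\n' "$reply" | tail -n 1)

  case "$code" in
    200) ;;
    404) echo "not found (the Plugin may be member-owned)" >&2; return 2 ;;
    *)   echo "unexpected HTTP $code" >&2; return 1 ;;
  esac

  # Assumption: this filter returns at most one setting, so one match is enough.
  pref=$(printf '%s\n' "$reply" |
    sed -n 's/.*"installation_preference": *"\([^"]*\)".*/\1/p')
  echo "${pref:-inherited}"
}
```

A 404 does not prove the Plugin is member-owned, since this endpoint also returns 404 in other cases, so the message stays tentative.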

**Accepted credentials:** an Admin API key with the `read:plugins` or `read:org_audit` scope, or a Compliance Access Key with the `read:compliance_org_data` scope. That scope is accepted only while the Compliance API is enabled.

**Rate limit:** 300 requests per minute for the organization the key was created in (the parent organization, if the key has no organization of its own), shared by all Plugins API `GET` and validation requests.
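
At 300 requests per minute, evenly spaced requests can go out every 60 / 300 = 0.2 seconds. One possible way to pace a script that checks many Plugins is sketched here. The helper names and the budget of 150 requests per minute (half the limit, leaving room for other callers that share it) are assumptions, as is a `sleep` that accepts fractional seconds, as GNU and macOS `sleep` do.

```bash
# Hypothetical helper: seconds to pause for a budget of $1 requests per minute.
pause_for() {
  awk -v rpm="$1" 'BEGIN { printf "%.3f\n", 60 / rpm }'
}

# Hypothetical helper: fetch the first page of settings for each Plugin ID given.
list_for_plugins() {
  pause=$(pause_for 150) # assumed budget: half of the shared limit
  for id in "$@"; do
    curl -sS --fail \
      "https://api.anthropic.com/v1/organizations/plugins/$id/installation_settings" \
      -H 'anthropic-version: 2026-10-21' \
      -H "Authorization: Bearer $ANTHROPIC_API_KEY" || return 1
    echo # end each response with a newline
    sleep "$pause"
  done
}
```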

The `anthropic-beta: ce-plugins-2026-09-01` header is accepted but not required. A request without it must send `anthropic-version`. The Plugins API is available to Claude Enterprise organizations only. It is not available to Claude Platform (Claude Console) organizations, or to organizations with HIPAA readiness enabled.
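
A minimal sketch of the two header options: it always sends `anthropic-version` and adds the optional `anthropic-beta` header on request. The function name `list_settings` and its `beta` argument are hypothetical.

```bash
# Hypothetical helper. Usage: list_settings PLUGIN_ID [beta]
list_settings() {
  # Without the beta header, anthropic-version is required.
  headers=(-H 'anthropic-version: 2026-10-21')
  case "${2:-}" in
    # The beta header is accepted but not required.
    beta) headers+=(-H 'anthropic-beta: ce-plugins-2026-09-01') ;;
  esac

  curl -sS --fail \
    "https://api.anthropic.com/v1/organizations/plugins/$1/installation_settings" \
    "${headers[@]}" \
    -H "Authorization: Bearer $ANTHROPIC_API_KEY"
}
```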

## Path parameters

- `plugin_id: string`

  ID of the Plugin (prefixed `plugin_`).

## Query parameters

- `limit: optional number`

  Number of items to return per page.

  Defaults to `20`. Ranges from `1` to `100`.

  default: 20, minimum: 1, maximum: 100

- `organization_id: optional string`

  The organization to read, given as its UUID or its `org_`-prefixed ID. A value in neither form returns a 400.

  A `read:org_audit` or `read:compliance_org_data` key created for all of a parent organization's linked organizations can pass a child organization of that parent, to read it instead of the organization the key was created in. An organization that is not a child of the key's parent, or where the Plugins API is not available, returns a 404.

  Any other key may pass only its own organization's ID; any other organization returns a 404. A key with no organization of its own must always pass `organization_id`.

- `page: optional string`

  Optionally set to the `next_page` token from the previous response.

  maxLength: 2048

- `target_type: optional "organization" or "rbac_group"`

  Return only settings for this kind of target: `organization` (the organization-wide setting) or `rbac_group` (an RBAC Group's own setting).

  - `"organization"`

  - `"rbac_group"`
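
These parameters can be combined. A minimal sketch that reads only RBAC Group settings from a child organization at the maximum page size, assuming a key created for all of a parent organization's linked organizations. The function name `list_group_settings` is hypothetical.

```bash
# Hypothetical helper. Usage: list_group_settings PLUGIN_ID ORGANIZATION_ID
list_group_settings() {
  # -G moves the --data-urlencode pairs into the query string of a GET request.
  # --fail makes curl exit non-zero on HTTP errors such as 400 or 404.
  curl -sS --fail -G \
    "https://api.anthropic.com/v1/organizations/plugins/$1/installation_settings" \
    --data-urlencode 'target_type=rbac_group' \
    --data-urlencode 'limit=100' \
    --data-urlencode "organization_id=$2" \
    -H 'anthropic-version: 2026-10-21' \
    -H "Authorization: Bearer $ANTHROPIC_API_KEY"
}
```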

## Headers

- `"anthropic-version": optional string`

  The version of the Claude API you want to use. Required when the request does not send the `anthropic-beta: ce-plugins-2026-09-01` header.

  Read more about versioning and our version history [here](https://platform.claude.com/docs/en/api/versioning?sdk=http).

## Returns

- `data: array of PluginInstallationSetting`

  - `type: "plugin_installation_setting"`

    Always `plugin_installation_setting`.

    default: plugin_installation_setting

  - `created_at: string`

    When the target was first given a setting for this Plugin.

    format: date-time

  - `installation_preference: PluginInstallationPreference`

    The setting the target holds for this Plugin. One of `required`, `auto_install`, `available`, `not_available`; a value this API does not yet name is returned as stored.

    - `"auto_install"`

    - `"available"`

    - `"not_available"`

    - `"required"`

  - `plugin_id: string`

    The Plugin's ID.

  - `target: PluginInstallationTarget`

    Whose setting this is: `organization` (the Plugin's own organization-wide setting) or `rbac_group` (one RBAC Group's own setting).

    - `PluginTargetOrganization object`

      - `type: "organization"`

        Every member of the organization.

        default: organization

    - `PluginTargetRBACGroup object`

      - `type: "rbac_group"`

        An RBAC Group.

        default: rbac_group

      - `rbac_group_id: string`

        The RBAC Group's ID.

  - `updated_at: string`

    When the target's setting last changed.

    format: date-time

- `next_page: string or null`

  Token to pass as `page` in the next request to retrieve the next page of data.
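
A minimal pagination sketch that feeds each `next_page` token back as `page`, assuming a `null` token marks the last page. The function name `list_all_settings` is hypothetical, and `sed` stands in for a real JSON parser to keep the sketch dependency-free.

```bash
# Hypothetical helper: print every page of settings. Usage: list_all_settings PLUGIN_ID
list_all_settings() {
  page=""
  while :; do
    # The page parameter is added only once a token is available.
    body=$(curl -sS --fail -G \
      "https://api.anthropic.com/v1/organizations/plugins/$1/installation_settings" \
      --data-urlencode 'limit=100' \
      ${page:+--data-urlencode "page=$page"} \
      -H 'anthropic-version: 2026-10-21' \
      -H "Authorization: Bearer $ANTHROPIC_API_KEY") || return 1
    printf '%s\n' "$body"

    # A null next_page has no quotes, so the pattern yields an empty string.
    page=$(printf '%s\n' "$body" | sed -n 's/.*"next_page": *"\([^"]*\)".*/\1/p')
    [ -n "$page" ] || break # assumption: null means there are no more pages
    sleep 0.2               # 60 s / 300 requests, the documented rate limit
  done
}
```

Using `limit=100` keeps the number of requests, and so the share of the rate limit, as small as possible.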

## Example

```bash
curl "https://api.anthropic.com/v1/organizations/plugins/$PLUGIN_ID/installation_settings" \
    -H 'anthropic-version: 2026-10-21' \
    -H "Authorization: Bearer $ANTHROPIC_API_KEY"
```

### Response (200)

```json
{
  "data": [
    {
      "created_at": "2026-03-14T09:26:53.589793Z",
      "installation_preference": "auto_install",
      "plugin_id": "plugin_01JyHfbRkZvD1gW7oTqXc3Ne",
      "target": {
        "type": "organization"
      },
      "type": "plugin_installation_setting",
      "updated_at": "2026-03-14T09:26:53.589793Z"
    }
  ],
  "next_page": "page_MjAyNi0wOS0xNlQxNDowNTowOVo"
}
```
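
Because `installation_preference` can hold a value this API does not yet name, a client probably should not reject unfamiliar values. A minimal sketch that reads a response like the one above from standard input and flags such values; the function name `print_preferences` and the `(unrecognized)` label are hypothetical, and `grep` stands in for a real JSON parser.

```bash
# Hypothetical helper: print one preference per setting in a response on stdin.
print_preferences() {
  # The value is the fourth field when each match is split on double quotes.
  grep -o '"installation_preference": *"[^"]*"' | cut -d '"' -f 4 |
    while read -r pref; do
      case "$pref" in
        required|auto_install|available|not_available) echo "$pref" ;;
        *) echo "$pref (unrecognized)" ;; # keep the stored value, but flag it
      esac
    done
}
```

Piping the sample response above into `print_preferences` prints `auto_install`.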