---
title: List Plugin Marketplaces
url: https://platform.claude.com/docs/en/api/organization/plugin_marketplaces/list
---

# List Plugin Marketplaces

**GET** `/v1/organizations/plugin_marketplaces`

List the plugin marketplaces that Plugins live in, newest first. The list includes
the organization's own marketplaces and its members' personal ones.

Plugin marketplaces are created, connected to a repository, and deleted in
claude.ai, not through this API. The organization's library marketplace is the
organization-owned `manual` marketplace that receives uploads when no marketplace is
named. It is created the first time something is put in it and is listed from then on.
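One way to look for the library marketplace is to filter the list down to organization-owned `manual` marketplaces. This is a minimal sketch: the function name is hypothetical, the headers are copied from this page's example request, and it assumes `ANTHROPIC_API_KEY` holds an accepted key.

```bash
# Hypothetical helper: prints the JSON for one page of organization-owned
# `manual` marketplaces. Assumes ANTHROPIC_API_KEY is set.
list_org_manual_marketplaces() {
  # -G moves the --data-urlencode pairs into the query string of a GET request.
  curl -fsS -G https://api.anthropic.com/v1/organizations/plugin_marketplaces \
    -H 'anthropic-version: 2026-10-21' \
    -H "Authorization: Bearer $ANTHROPIC_API_KEY" \
    --data-urlencode 'owner_type=organization' \
    --data-urlencode 'source=manual'
}
```

An empty `data` array suggests that nothing has been put in the library marketplace yet. None of the fields documented on this page marks a marketplace as the library, so if several results come back, this filter alone does not tell you which one it is.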

**Accepted credentials:** an Admin API key with the `read:plugins` or `read:org_audit` scope, or a Compliance Access Key with the `read:compliance_org_data` scope. The `read:compliance_org_data` scope is accepted only while the Compliance API is enabled.

**Rate limit:** 300 requests per minute for the organization the key was created in (the parent organization, if the key has no organization of its own), shared by all Plugins API `GET` and validation requests.
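Because the limit is shared, each client's pace depends on how many others draw on the same budget. This rough sketch works out a pause between requests, assuming the budget is split evenly among a known number of clients and that nothing else is using it. The function name is hypothetical.

```bash
# Documented budget, shared by all Plugins API GET and validation requests.
LIMIT_PER_MINUTE=300

# Hypothetical helper: prints the pause in seconds that each of N clients
# should leave between requests. Assumes an even split of the budget.
pause_seconds() {
  local clients=$1
  local ms=$(( 60000 * clients / LIMIT_PER_MINUTE ))
  printf '%d.%03d\n' $(( ms / 1000 )) $(( ms % 1000 ))
}

pause_seconds 1   # prints 0.200
pause_seconds 8   # prints 1.600
```

A client could run `sleep "$(pause_seconds 8)"` after each request. Fractional arguments to `sleep` are a common extension rather than a POSIX guarantee.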

The `anthropic-beta: ce-plugins-2026-09-01` header is accepted but not required. A request without it must send `anthropic-version`. The Plugins API is available to Claude Enterprise organizations only. It is not available to Claude Platform (Claude Console) organizations, or to organizations with HIPAA readiness enabled.
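The header rule can be sketched as a helper that always sends `anthropic-version` and can add the optional beta header. The function name and its `beta` argument are hypothetical, and the version value comes from this page's example request.

```bash
# Hypothetical helper: pass "beta" to also send the optional beta header;
# it always sends anthropic-version, which is required without the beta header.
list_marketplaces() {
  local headers=(-H 'anthropic-version: 2026-10-21')
  if [ "${1:-}" = beta ]; then
    headers+=(-H 'anthropic-beta: ce-plugins-2026-09-01')
  fi
  curl -fsS https://api.anthropic.com/v1/organizations/plugin_marketplaces \
    "${headers[@]}" \
    -H "Authorization: Bearer $ANTHROPIC_API_KEY"
}
```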

## Query parameters

- `limit: optional number`

  Number of items to return per page.

  Defaults to `20`. Ranges from `1` to `1000`.

  default: 20, minimum: 1, maximum: 1000

- `organization_id: optional string`

  The child organization to read instead of the organization the key was created in, given as the organization's UUID or its `org_`-prefixed ID. Reading a child organization requires a `read:org_audit` or `read:compliance_org_data` key created for all of a parent organization's linked organizations. A value in neither format returns a 400. An organization that is not a child of the key's parent, or where the Plugins API is not available, returns a 404.

  Any other key may pass only its own organization's ID here; another organization returns a 404. A key with no organization of its own must always pass `organization_id`.

- `owner_type: optional PluginOwnerType`

  Filter by owner: `organization` for the organization's plugin marketplaces, `user` for members' personal plugin marketplaces.

  - `"organization"`

  - `"user"`

- `page: optional string`

  Optionally set to the `next_page` token from the previous response.

  maxLength: 2048

- `source: optional PluginMarketplaceSource`

  Return only plugin marketplaces with this `source`: `manual` for those whose Plugins are uploaded; `github`, `gitlab`, or `public_git` for those synchronized from a Git repository. `directory` (Anthropic's catalog) is never listed here.

  - `"directory"`

  - `"github"`

  - `"gitlab"`

  - `"manual"`

  - `"public_git"`
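The `organization_id` rules map onto two documented error statuses. This minimal sketch reads one organization and reports each status separately. The function name and messages are hypothetical, and it assumes a 400 or 404 is caused by `organization_id`, since that is the only query parameter it sends.

```bash
# Hypothetical helper: prints one page of marketplaces for the organization
# given as $1 (a UUID or an org_-prefixed ID). Returns 1 on any non-200 status.
list_for_organization() {
  local org=$1 body code rc=1
  body=$(mktemp)
  # -o saves the response body to a file; -w prints only the HTTP status code.
  code=$(curl -sS -G -o "$body" -w '%{http_code}' \
    https://api.anthropic.com/v1/organizations/plugin_marketplaces \
    -H 'anthropic-version: 2026-10-21' \
    -H "Authorization: Bearer $ANTHROPIC_API_KEY" \
    --data-urlencode "organization_id=$org")
  # Assumption: organization_id is the cause of any 400 or 404 here.
  case $code in
    200) cat "$body"; rc=0 ;;
    400) echo "$org is neither a UUID nor an org_-prefixed ID" >&2 ;;
    404) echo "$org is not readable with this key, or has no Plugins API" >&2 ;;
    *)   echo "unexpected HTTP status $code" >&2 ;;
  esac
  rm -f "$body"
  return "$rc"
}
```

The 404 branch shares one message because this page gives the same status for several causes.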

## Headers

- `"anthropic-version": optional string`

  The version of the Claude API you want to use. Required when the request does not send the `anthropic-beta: ce-plugins-2026-09-01` header.

  Read more about [versioning and our version history](https://platform.claude.com/docs/en/api/versioning?sdk=http).

## Returns

- `data: array of PluginMarketplace`

  - `type: "plugin_marketplace"`

    Always `plugin_marketplace`.

    default: plugin_marketplace

  - `id: string`

    The plugin marketplace's ID, prefixed `marketplace_`.

  - `created_at: string`

    When the plugin marketplace was created, as an RFC 3339 timestamp.

    format: date-time

  - `default_installation_preference: PluginInstallationPreference or null`

    For an organization plugin marketplace, the organization-wide setting applied to every Plugin in it that has no setting of its own. Null for a member's personal plugin marketplace. One of `required`, `auto_install`, `available`, or `not_available`; a value this API does not yet name is returned as stored.

    - `"auto_install"`

    - `"available"`

    - `"not_available"`

    - `"required"`

  - `last_sync_ended_at: string or null`

    When the most recently finished synchronization attempt ended, whatever its outcome, as an RFC 3339 timestamp. For a repository plugin marketplace on which no synchronization has run yet, this is its creation time. Null for a plugin marketplace that is not synchronized from a repository.

    format: date-time

  - `last_sync_read_sha: string or null`

    The commit read by the last synchronization attempt that reached the repository, whether or not its content was then accepted (see `sync_status`). An attempt that ends in `failed_auth` or `failed_transient` leaves this value unchanged. Null until an attempt first reads the repository, and for a plugin marketplace that is not synchronized from a repository.

  - `name: string`

    The plugin marketplace's name, fixed for its lifetime.

  - `owner: PluginOwner`

    The organization, or the member whose personal plugin marketplace it is.

    - `PluginOwnerOrganization object`

      - `type: "organization"`

        The Plugin lives in a plugin marketplace the organization owns.

        default: organization

    - `PluginOwnerUser object`

      - `type: "user"`

        The Plugin lives in one member's personal plugin marketplace.

        default: user

      - `user_id: string`

        The member's User ID.

  - `source: PluginMarketplaceSource`

    Where the plugin marketplace's Plugins come from: `manual` when they are uploaded; `github`, `gitlab`, or `public_git` when they are synchronized from the Git repository the owner connected, in which case nothing can be uploaded to the marketplace. `directory` is Anthropic's own catalog, which this API does not list. A value this API does not yet name is returned as stored.

    - `"directory"`

    - `"github"`

    - `"gitlab"`

    - `"manual"`

    - `"public_git"`

  - `sync_status: "failed_auth" or "failed_content" or "failed_limits" or 3 more or null`

    Outcome of the plugin marketplace's most recent synchronization: one of `success`, `in_progress`, `failed_content`, `failed_transient`, `failed_auth`, or `failed_limits`; a value this API does not yet name is returned as stored. Null until a synchronization is first attempted, so always null for a `manual` plugin marketplace.

    - `"failed_auth"`

    - `"failed_content"`

    - `"failed_limits"`

    - `"failed_transient"`

    - `"in_progress"`

    - `"success"`

- `next_page: string or null`

  Token to pass as `page` in the subsequent request to retrieve the next page of data.
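To collect every marketplace, a client can feed each `next_page` token back in as `page`. This minimal sketch assumes `jq` is installed and that a null `next_page` marks the last page; the function name is hypothetical.

```bash
# Hypothetical helper: prints every marketplace as one compact JSON object
# per line. Requires curl and jq; returns 1 if any request fails.
list_all_marketplaces() {
  local page='' body
  while :; do
    # The ${page:+...} expansion adds the page parameter only when a token is set.
    body=$(curl -fsS -G https://api.anthropic.com/v1/organizations/plugin_marketplaces \
      -H 'anthropic-version: 2026-10-21' \
      -H "Authorization: Bearer $ANTHROPIC_API_KEY" \
      --data-urlencode 'limit=1000' \
      ${page:+--data-urlencode "page=$page"}) || return 1
    printf '%s\n' "$body" | jq -c '.data[]'
    # Assumption: null means there are no more pages; "// empty" maps it to "".
    page=$(printf '%s\n' "$body" | jq -r '.next_page // empty')
    [ -n "$page" ] || break
  done
}
```

Requesting the maximum `limit` of `1000` keeps the number of requests counted against the shared rate limit low.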

## Example

```bash
curl https://api.anthropic.com/v1/organizations/plugin_marketplaces \
    -H 'anthropic-version: 2026-10-21' \
    -H "Authorization: Bearer $ANTHROPIC_API_KEY"
```

### Response (200)

```json
{
  "data": [
    {
      "id": "marketplace_01HxQ3v9KpZ2mTn8RwLc4Ys7",
      "created_at": "2026-03-14T09:26:53.589793Z",
      "default_installation_preference": "auto_install",
      "last_sync_ended_at": "2026-03-14T09:26:53.589793Z",
      "last_sync_read_sha": "9fceb02d0ae598e95dc970b74767f19372d61af8",
      "name": "engineering-tools",
      "owner": {
        "type": "organization"
      },
      "source": "directory",
      "sync_status": "success",
      "type": "plugin_marketplace"
    }
  ],
  "next_page": "page_MjAyNi0wOS0xNlQxNDowNTowOVo"
}
```
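A response in this shape can be scanned for marketplaces whose last synchronization needs attention. This sketch assumes `jq` is installed, and it treats any status other than null, `success`, or `in_progress` as worth reporting. The function name and the `never read` label are hypothetical.

```bash
# Hypothetical helper: reads a list response on stdin and prints
# name, sync_status and last_sync_read_sha, separated by tabs.
# Assumption: every status except null, success and in_progress is reportable.
# A null last_sync_read_sha is shown with the made-up label "never read".
report_sync_problems() {
  jq -r '.data[]
    | select(.sync_status != null
        and .sync_status != "success"
        and .sync_status != "in_progress")
    | [.name, .sync_status, (.last_sync_read_sha // "never read")]
    | @tsv'
}
```

Excluding the healthy statuses, rather than matching the `failed_` ones, means a status this API does not yet name still shows up in the report. Pipe the `curl` output into `report_sync_problems` to use it.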