---
title: List Plugin Shares
url: https://platform.claude.com/docs/en/api/organization/plugins/shares/list
---

# List Plugin Shares

**GET** `/v1/organizations/plugins/{plugin_id}/shares`

List the shares the owner of a member-owned Plugin has given, most recently granted
first. Each share targets every member of the organization, one RBAC Group, or one member.

Shares are read-only in this API: members give and withdraw them in claude.ai. Every
listed share was given by the Plugin's `owner`. An organization-owned Plugin has
installation settings instead of shares, so this path returns a 404 for it.
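
A script that walks a mixed list of Plugins may want to treat that 404 as an expected outcome rather than a failure. A minimal sketch, assuming `ANTHROPIC_API_KEY` holds an accepted credential; the function name `describe_shares_status` and its messages are hypothetical:

```bash
# Hypothetical helper: report whether a Plugin has a share list.
# Assumes ANTHROPIC_API_KEY holds an accepted credential.
describe_shares_status() {
  local plugin_id=$1 code
  # Discard the body and keep only the HTTP status code.
  code=$(curl -sS -o /dev/null -w '%{http_code}' \
    "https://api.anthropic.com/v1/organizations/plugins/$plugin_id/shares" \
    -H 'anthropic-version: 2026-10-21' \
    -H "Authorization: Bearer $ANTHROPIC_API_KEY")
  case $code in
    200) echo "share list available" ;;
    # A 404 is consistent with an organization-owned Plugin, but has other causes too.
    404) echo "no share list (possibly organization-owned)" ;;
    *)   echo "unexpected status: $code" >&2; return 1 ;;
  esac
}

# Usage: describe_shares_status "$PLUGIN_ID"
```

A 404 alone does not prove the Plugin is organization-owned, since an invalid `organization_id` target can also produce one.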

**Accepted credentials:** an Admin API key with the `read:plugins` or `read:org_audit` scope, or a Compliance Access Key with the `read:compliance_org_data` scope. The `read:compliance_org_data` scope is accepted only while the Compliance API is enabled.

**Rate limit:** 300 requests per minute for the organization the key was created in (the parent organization, if the key has no organization of its own), shared by all Plugins API `GET` and validation requests.
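
At 300 requests per minute, evenly spaced calls can be sent at most once every 60 / 300 = 0.2 seconds. One simple way to stay under that ceiling is a fixed pause after each request. This is a sketch, assuming the script is the only client drawing on the shared limit and that your `sleep` accepts fractional seconds; `fetch_shares_paced` is a hypothetical name:

```bash
# Hypothetical helper: fetch the first page of shares for each Plugin ID given,
# pausing after every request (60 s / 300 requests = 0.2 s).
# Assumes no other client shares the limit and `sleep` accepts fractions.
fetch_shares_paced() {
  local plugin_id
  for plugin_id in "$@"; do
    curl -sS "https://api.anthropic.com/v1/organizations/plugins/$plugin_id/shares" \
      -H 'anthropic-version: 2026-10-21' \
      -H "Authorization: Bearer $ANTHROPIC_API_KEY"
    echo        # End each response body with a newline.
    sleep 0.2
  done
}

# Usage: fetch_shares_paced "$PLUGIN_ID_1" "$PLUGIN_ID_2"
```

If other jobs call the Plugins API for the same organization, a longer pause leaves them room within the shared limit.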

The `anthropic-beta: ce-plugins-2026-09-01` header is accepted but not required. A request without it must send `anthropic-version`. The Plugins API is available to Claude Enterprise organizations only. It is not available to Claude Platform (Claude Console) organizations, or to organizations with HIPAA readiness enabled.
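
To illustrate the header rule, here is a sketch of a request that sends the beta header in place of `anthropic-version`. It assumes, from the rule above, that `anthropic-version` may be left out when the beta header is present; `list_shares_beta` is a hypothetical name:

```bash
# Hypothetical helper: list shares using the beta header.
# Assumption: anthropic-version may be omitted when anthropic-beta is sent.
list_shares_beta() {
  local plugin_id=$1
  curl -sS "https://api.anthropic.com/v1/organizations/plugins/$plugin_id/shares" \
    -H 'anthropic-beta: ce-plugins-2026-09-01' \
    -H "Authorization: Bearer $ANTHROPIC_API_KEY"
}

# Usage: list_shares_beta "$PLUGIN_ID"
```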

## Path parameters

- `plugin_id: string`

  ID of the Plugin (prefixed `plugin_`).

## Query parameters

- `limit: optional number`

  Number of items to return per page.

  Defaults to `20`. Ranges from `1` to `100`.

  default: 20, minimum: 1, maximum: 100

- `organization_id: optional string`

  A child organization to read instead of the organization the key was created in, given as the organization's UUID or its `org_`-prefixed ID. Only a `read:org_audit` or `read:compliance_org_data` key created for all of a parent organization's linked organizations can name a child of that parent here.

  A value that is neither a UUID nor an `org_`-prefixed ID returns a 400. An organization that is not a child of the key's parent, or where the Plugins API is not available, returns a 404.

  Any other key may pass only its own organization's ID; any other organization's ID returns a 404. A key with no organization of its own must always pass `organization_id`.

- `page: optional string`

  Optionally set to the `next_page` token from the previous response.

  maxLength: 2048

- `target_type: optional "organization" or "organization_member" or "rbac_group"`

  Return only shares with this kind of target: `organization` (every member), `rbac_group` (one RBAC Group), or `organization_member` (one member).

  - `"organization"`

  - `"organization_member"`

  - `"rbac_group"`
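
These parameters can be combined in one request. A minimal sketch that reads a child organization, filters by target type, and asks for the largest page size, assuming the key is allowed to read that child; `list_child_org_shares` and the variables in the usage line are hypothetical:

```bash
# Hypothetical helper: list one kind of share in a child organization.
# Assumes ANTHROPIC_API_KEY is allowed to read that child organization.
list_child_org_shares() {
  local plugin_id=$1 org_id=$2 target_type=$3
  # -G appends the URL-encoded pairs to the query string of a GET request.
  curl -sS -G "https://api.anthropic.com/v1/organizations/plugins/$plugin_id/shares" \
    --data-urlencode "organization_id=$org_id" \
    --data-urlencode "target_type=$target_type" \
    --data-urlencode "limit=100" \
    -H 'anthropic-version: 2026-10-21' \
    -H "Authorization: Bearer $ANTHROPIC_API_KEY"
}

# Usage: list_child_org_shares "$PLUGIN_ID" "$CHILD_ORG_ID" rbac_group
```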

## Headers

- `"anthropic-version": optional string`

  The version of the Claude API you want to use. Required if the request does not send the `anthropic-beta: ce-plugins-2026-09-01` header.

  Read more about [versioning and our version history](https://platform.claude.com/docs/en/api/versioning?sdk=http).

## Returns

- `data: array of PluginShare`

  - `type: "plugin_share"`

    Always `plugin_share`.

    default: plugin_share

  - `granted_at: string`

    When the share was given. If a share's role is later changed in claude.ai, the share is re-granted and this field carries the time of that change.

    format: date-time

  - `plugin_id: string`

    The Plugin's ID.

  - `target: PluginShareTarget`

    Who the Plugin is shared with: `organization` (every member), `rbac_group` (one RBAC Group), or `organization_member` (one member).

    - `PluginTargetOrganization object`

      - `type: "organization"`

        Every member of the organization.

        default: organization

    - `PluginTargetRBACGroup object`

      - `type: "rbac_group"`

        An RBAC Group.

        default: rbac_group

      - `rbac_group_id: string`

        The RBAC Group's ID.

    - `PluginTargetOrganizationMember object`

      - `type: "organization_member"`

        One member of the organization.

        default: organization_member

      - `user_id: string`

        The member's User ID.

- `next_page: string or null`

  Token to pass as `page` in the next request to retrieve the next page of data.
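
Collecting every share means feeding each `next_page` token back in as `page`. A minimal sketch, assuming `jq` is installed and that a `null` `next_page` marks the last page; `list_all_shares` is a hypothetical name:

```bash
# Hypothetical helper: print every share of a Plugin, one JSON object per line.
# Assumes jq is installed and that next_page is null on the last page.
list_all_shares() {
  local plugin_id=$1 page='' body
  while :; do
    # Send `page` only once a token exists; stop on any HTTP error (--fail).
    body=$(curl -sS --fail -G \
      "https://api.anthropic.com/v1/organizations/plugins/$plugin_id/shares" \
      --data-urlencode "limit=100" \
      ${page:+--data-urlencode "page=$page"} \
      -H 'anthropic-version: 2026-10-21' \
      -H "Authorization: Bearer $ANTHROPIC_API_KEY") || return 1
    printf '%s\n' "$body" | jq -c '.data[]'
    # `// empty` turns a null token into an empty string.
    page=$(printf '%s\n' "$body" | jq -r '.next_page // empty')
    [ -n "$page" ] || break
  done
}

# Usage: list_all_shares "$PLUGIN_ID"
```

Using the maximum `limit` of `100` keeps the number of requests counted against the rate limit as low as possible.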

## Example

```bash
# PLUGIN_ID is the `plugin_`-prefixed ID; ANTHROPIC_API_KEY holds an accepted credential.
curl "https://api.anthropic.com/v1/organizations/plugins/$PLUGIN_ID/shares" \
    -H 'anthropic-version: 2026-10-21' \
    -H "Authorization: Bearer $ANTHROPIC_API_KEY"
```

### Response (200)

```json
{
  "data": [
    {
      "granted_at": "2026-03-14T09:26:53.589793Z",
      "plugin_id": "plugin_01JyHfbRkZvD1gW7oTqXc3Ne",
      "target": {
        "type": "organization"
      },
      "type": "plugin_share"
    }
  ],
  "next_page": "page_MjAyNi0wOS0xNlQxNDowNTowOVo"
}
```
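
Because `target` takes one of three shapes, a client typically branches on `target.type` before reading an ID. A minimal sketch that flattens a response like the one above into tab-separated rows, assuming `jq` is installed; `summarize_shares` and the `-` placeholder are hypothetical choices:

```bash
# Hypothetical helper: read a response body on stdin and print
# granted_at, target type, and target ID as tab-separated columns.
# Assumes jq is installed. Organization-wide shares have no ID, so print "-".
summarize_shares() {
  jq -r '.data[]
    | [ .granted_at,
        .target.type,
        (if .target.type == "rbac_group" then .target.rbac_group_id
         elif .target.type == "organization_member" then .target.user_id
         else "-" end) ]
    | @tsv'
}

# Usage: summarize_shares < response.json   (response.json is a hypothetical file)
```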