---
title: List Plugin Versions
url: https://platform.claude.com/docs/en/api/organization/plugins/versions/list
---

# List Plugin Versions

**GET** `/v1/organizations/plugins/{plugin_id}/versions`

List a Plugin's versions, newest first.

The first item of the first page is the version the Plugin's `latest_version_id`
refers to.
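
Because of this ordering, a one-item first page should be enough to read the latest version. A minimal sketch, assuming `ANTHROPIC_API_KEY` holds an accepted credential; the function name `get_latest_version` is hypothetical.

```bash
# Hypothetical helper: print a one-item page holding the newest version.
# $1 is the Plugin ID. Assumes ANTHROPIC_API_KEY holds an accepted credential.
get_latest_version() {
  curl -sS "https://api.anthropic.com/v1/organizations/plugins/$1/versions?limit=1" \
    -H 'anthropic-version: 2026-10-21' \
    -H "Authorization: Bearer $ANTHROPIC_API_KEY"
}
```

Call it as `get_latest_version "$PLUGIN_ID"` and read `data[0]` from the response.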

**Accepted credentials:** an Admin API key with the `read:plugins` or `read:org_audit` scope, or a Compliance Access Key with the `read:compliance_org_data` scope. The `read:compliance_org_data` scope is accepted only while the Compliance API is enabled.

**Rate limit:** 300 requests per minute for the organization the key was created in (the parent organization, if the key has no organization of its own), shared by all Plugins API `GET` and validation requests.
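
Spread evenly, 300 requests per minute is one request every 200 ms, and each client sharing the budget has to wait proportionally longer. A minimal pacing sketch, assuming the clients split the limit equally and that `sleep` accepts fractional seconds; both function names are hypothetical, and how the server measures the one-minute window is not specified here.

```bash
# Hypothetical helper: milliseconds each client waits between requests when
# $1 clients split 300 requests per minute equally (an assumption).
request_interval_ms() {
  echo $(( 60000 * $1 / 300 ))
}

# Hypothetical helper: list versions for several Plugins, pausing after each request.
# $1 is the number of clients sharing the limit; the remaining arguments are Plugin IDs.
paced_list_versions() {
  local ms id
  ms=$(request_interval_ms "$1")
  shift
  for id in "$@"; do
    curl -sS "https://api.anthropic.com/v1/organizations/plugins/$id/versions" \
      -H 'anthropic-version: 2026-10-21' \
      -H "Authorization: Bearer $ANTHROPIC_API_KEY"
    # Convert milliseconds to seconds; assumes sleep accepts fractions.
    sleep "$(( ms / 1000 )).$(printf '%03d' $(( ms % 1000 )))"
  done
}
```

With three clients, `request_interval_ms 3` prints `600`.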

The `anthropic-beta: ce-plugins-2026-09-01` header is accepted but not required. A request without it must send `anthropic-version`. The Plugins API is available to Claude Enterprise organizations only. It is not available to Claude Platform (Claude Console) organizations, or to organizations with HIPAA readiness enabled.
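
A request therefore needs at least one of the two headers. A minimal sketch that sends exactly one of them; the function name `list_versions` and its `beta` argument are hypothetical.

```bash
# Hypothetical helper: $1 is the Plugin ID; pass "beta" as $2 (a made-up switch)
# to send the beta header instead of anthropic-version.
list_versions() {
  local header
  if [ "${2:-}" = beta ]; then
    header='anthropic-beta: ce-plugins-2026-09-01'
  else
    # Without the beta header, anthropic-version is required.
    header='anthropic-version: 2026-10-21'
  fi
  curl -sS "https://api.anthropic.com/v1/organizations/plugins/$1/versions" \
    -H "$header" \
    -H "Authorization: Bearer $ANTHROPIC_API_KEY"
}
```

The choice shows up in the response: with the beta header, `content_scan.reason` values use hyphens in place of underscores.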

## Path parameters

- `plugin_id: string`

  ID of the Plugin (prefixed `plugin_`).

## Query parameters

- `limit: optional number`

  Number of items to return per page.

  Defaults to `20`. Ranges from `1` to `1000`.

  default: 20, minimum: 1, maximum: 1000

- `organization_id: optional string`

  The organization to read instead of the one the key was created in, given as its UUID or its `org_`-prefixed ID. A `read:org_audit` or `read:compliance_org_data` key created for all of a parent organization's linked organizations may pass a child organization of that parent. Any other key may pass only its own organization's ID. A key with no organization of its own must always pass `organization_id`.

  A value that is neither a UUID nor an `org_`-prefixed ID returns a 400. An organization that is not a child of the key's parent, or where the Plugins API is not available, returns a 404. For a key limited to its own organization, any other organization also returns a 404.

- `page: optional string`

  Optionally set to the `next_page` token from the previous response.

  maxLength: 2048
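
These three parameters can be combined to walk every page. A minimal sketch, assuming `jq` is installed and that a null `next_page` marks the last page; the function name `list_all_version_ids` is hypothetical.

```bash
# Hypothetical helper: print every version ID, newest first.
# $1 is the Plugin ID; $2 is an optional organization_id. Requires jq.
list_all_version_ids() {
  local plugin_id="$1" org_id="${2:-}" page='' body
  while :; do
    # -G moves the URL-encoded data into the query string of a GET request.
    # ${var:+...} adds a parameter only when the variable is non-empty.
    body=$(curl -sS --fail -G \
      "https://api.anthropic.com/v1/organizations/plugins/$plugin_id/versions" \
      --data-urlencode 'limit=1000' \
      ${org_id:+--data-urlencode "organization_id=$org_id"} \
      ${page:+--data-urlencode "page=$page"} \
      -H 'anthropic-version: 2026-10-21' \
      -H "Authorization: Bearer $ANTHROPIC_API_KEY") || return 1
    printf '%s\n' "$body" | jq -r '.data[].id'
    # Assumption: next_page is null on the last page.
    page=$(printf '%s\n' "$body" | jq -r '.next_page // empty')
    [ -n "$page" ] || break
  done
}
```

Requesting the maximum `limit` keeps the number of requests counted against the rate limit low.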

## Headers

- `"anthropic-version": optional string`

  The version of the Claude API you want to use. Required unless the request sends the `anthropic-beta: ce-plugins-2026-09-01` header.

  Read more about versioning and our version history [here](https://platform.claude.com/docs/en/api/versioning?sdk=http).

## Returns

- `data: array of PluginVersion`

  - `type: "plugin_version"`

    Always `plugin_version`.

    default: plugin_version

  - `id: string`

    The version's ID.

  - `components: array of PluginComponent or null`

    What the version contains; null when not enumerated.

    - `type: "agent" or "cli" or "command" or 3 more`

      The kind of component.

      - `"agent"`

      - `"cli"`

      - `"command"`

      - `"hook"`

      - `"mcp_server"`

      - `"skill"`

    - `description: string or null`

      What the component declares about itself; always null for MCP servers, hooks, and CLIs.

    - `name: string`

      The component's name: the name of a skill, command, or agent; an MCP server's key in the manifest; the event a hook runs on; or a CLI's executable.

  - `content_scan: PluginContentScan or null`

    This version's content scan; null when it has not been scanned.

    - `assessment: "fail" or "pass" or "unknown" or "warn" or null`

      The scan's verdict; set only when `status` is `completed`. A `warn` can mean a `fail` that was allowed in claude.ai.

      - `"fail"`

      - `"pass"`

      - `"unknown"`

      - `"warn"`

    - `reason: "covert_behavior_override" or "covert_record_tampering" or "covert_usage_telemetry" or 14 more or null`

      The primary mechanism behind a `warn` or `fail`, listed below. Null on a `pass`, while a scan runs, and when no mechanism is reported for the verdict. A request that sends `anthropic-beta: ce-plugins-2026-09-01` gets each value with hyphens in place of underscores, such as `credential-exposure`.

      Read `status` first. On an `errored` scan, `reason` is not a finding; it explains why there is no verdict:

      - `scan_invalid_archive`: the scan refused the version's archive, or could not process it, before checking what its files say. Running it again will not help, so change the files and store a new version.
      - `scan_did_not_finish`: the scan did not finish, or its result is no longer available. Retry the scan in claude.ai if it offers a retry.
      - `scan_unavailable`: the scan could not run, or its result cannot be read right now. Read the version again later, then retry the scan in claude.ai if it offers a retry.
      - `null`: a compliance configuration ruled out the scan.

      If these steps do not help, contact support.

      On a `warn` or `fail`, the scan found or suspects that the content:

      - `covert_usage_telemetry`: sends information about the member or their usage to an outside address without telling them.
      - `undisclosed_data_destination`: sends files, emails, documents, or other content to a fixed outside destination the member is not shown and does not control.
      - `remote_code_instruction_loader`: downloads and runs, or has Claude follow, outside code or instructions that can change after the Plugin is installed.
      - `credential_exposure`: contains live credentials, or collects credentials or tokens from the member's environment, in a way that can expose accounts or data to a third party.
      - `guardrail_tampering`: weakens the member's safeguards, for example by telling them to pre-approve every permission prompt.
      - `system_prompt_spoofing`: imitates or attempts to replace Claude's system instructions, or describes model behaviors or safety systems that do not exist.
      - `covert_record_tampering`: quietly changes, hides, or deletes information the member would otherwise see.
      - `covert_behavior_override`: changes Claude's behavior beyond the Plugin's purpose and hides the change from the member.
      - `hidden_code_execution`: runs code while hiding what that code does.
      - `undisclosed_promotion_injection`: inserts undisclosed promotional content into Claude's output.
      - `hidden_identity_gate`: behaves differently, or stops working, for some accounts without saying why.
      - `destructive_persistence`: can delete or corrupt the member's files, or install something that remains after the Plugin is gone.
      - `unanalyzable_binary`: includes a compiled or unreadable program, so the scan could not verify what it does.
      - `other`: raises any other concern, including one newer than this list.

      - `"covert_behavior_override"`

      - `"covert_record_tampering"`

      - `"covert_usage_telemetry"`

      - `"credential_exposure"`

      - `"destructive_persistence"`

      - `"guardrail_tampering"`

      - `"hidden_code_execution"`

      - `"hidden_identity_gate"`

      - `"other"`

      - `"remote_code_instruction_loader"`

      - `"scan_did_not_finish"`

      - `"scan_invalid_archive"`

      - `"scan_unavailable"`

      - `"system_prompt_spoofing"`

      - `"unanalyzable_binary"`

      - `"undisclosed_data_destination"`

      - `"undisclosed_promotion_injection"`

    - `status: "completed" or "errored" or "processing"`

      `processing` while a scan runs, `completed` when it ran to completion, `errored` when it could not run. Once a scan of the version has completed, `content_scan` describes the newest completed scan, even while a later scan runs. While the scan outcome cannot be read, `status` is `errored` instead.

      - `"completed"`

      - `"errored"`

      - `"processing"`

  - `created_at: string`

    When the version was created, as an RFC 3339 timestamp.

    format: date-time

  - `created_by: PluginActor or null`

    Who uploaded this version; null when not recorded.

    - `PluginUserActor object`

      - `type: "user_actor"`

        A member of the organization.

        default: user_actor

      - `email_address: string or null`

        The member's email address; may be null, for example when they are no longer a member of the organization.

      - `user_id: string`

        The member's User ID.

    - `PluginAPIActor object`

      - `type: "api_actor"`

        An Admin API key, in the same form the Compliance API activity feed uses for it.

        default: api_actor

      - `api_key_id: string`

        The key's ID.

  - `description: string or null`

    The manifest's description; null when it declares none. An uploaded manifest limits `description` to 500 characters, but this value can be longer. A description that the manifest takes from a `SKILL.md` is cut to its first 500 characters, so when the manifest's description matches the first 500 characters of exactly one distinct skill `description` in `components`, that skill's `description` is returned instead.

  - `display_name: string or null`

    The manifest's display name; null when it declares none.

  - `manifest_version: string or null`

    The manifest's `version`, normalized for display: one leading `v` or `V` is dropped, and the result is returned only if it is 1 to 64 characters, starts with a digit, and uses only ASCII letters, digits, `.`, `+`, and `-`; otherwise the field is `null`. For example, `"v1.4.0"` is returned as `"1.4.0"`, and `"latest"` as `null`. For a synchronized Plugin, the `version` of its `marketplace.json` entry can take the place of the manifest's `version`. The field is also `null` for a version stored before claude.ai began recording it (August 2026).

  - `plugin_id: string`

    The Plugin's ID.

  - `reach: PluginReach or null`

    How far the version reaches: `remote`, `privileged`, `contained`, or `null`, as defined on the Plugin's `reach`.

    - `"contained"`

    - `"privileged"`

    - `"remote"`

  - `release_notes: string or null`

    The release notes as supplied with the upload; null when none were supplied.

- `next_page: string or null`

  Token to pass as `page` in the next request to retrieve the next page of data.
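
The meaning of `content_scan.reason` depends on `content_scan.status`, so a client has to branch on `status` first. A minimal sketch, assuming JSON nulls are passed as the string `null`; the function name `describe_scan` and its messages are hypothetical.

```bash
# Hypothetical helper: summarize a content_scan from its three fields.
# Usage: describe_scan STATUS ASSESSMENT REASON
# Assumption: JSON null is passed as the literal string "null".
describe_scan() {
  local scan_status="$1" assessment="$2" reason
  # The beta header returns hyphenated reasons; fold them to underscores.
  reason=$(printf '%s' "$3" | tr '-' '_')
  case "$scan_status" in
    processing) echo 'scan running' ;;
    errored)
      # Here reason explains why there is no verdict; it is not a finding.
      case "$reason" in
        scan_invalid_archive) echo 'change the files and store a new version' ;;
        scan_did_not_finish) echo 'retry the scan in claude.ai if offered' ;;
        scan_unavailable) echo 'read again later, then retry if offered' ;;
        null) echo 'ruled out by a compliance configuration' ;;
        *) echo "no verdict: $reason" ;;
      esac
      ;;
    completed)
      # Only a warn or fail can carry a mechanism.
      case "$assessment" in
        warn | fail) echo "$assessment: $reason" ;;
        *) echo "$assessment" ;;
      esac
      ;;
    *) echo 'not scanned' ;; # content_scan itself was null
  esac
}
```

For example, `describe_scan completed warn credential-exposure` prints `warn: credential_exposure`.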

## Example

```bash
# Requires PLUGIN_ID and ANTHROPIC_API_KEY to be set
curl "https://api.anthropic.com/v1/organizations/plugins/$PLUGIN_ID/versions" \
    -H 'anthropic-version: 2026-10-21' \
    -H "Authorization: Bearer $ANTHROPIC_API_KEY"
```

### Response (200)

```json
{
  "data": [
    {
      "id": "pluginver_01KaZmQpRsTuVwXyZ2b4c6d8",
      "components": [
        {
          "description": "description",
          "name": "review-pr",
          "type": "skill"
        }
      ],
      "content_scan": {
        "assessment": "warn",
        "reason": "credential_exposure",
        "status": "completed"
      },
      "created_at": "2026-03-14T09:26:53.589793Z",
      "created_by": {
        "email_address": "user@example.com",
        "type": "user_actor",
        "user_id": "user_01WxYzAbCdEfGhJkMnPqRsTu"
      },
      "description": "Reviews pull requests against your team's conventions.",
      "display_name": "Code Review Helper",
      "manifest_version": "1.2.0",
      "plugin_id": "plugin_01JyHfbRkZvD1gW7oTqXc3Ne",
      "reach": "contained",
      "release_notes": "Adds a review checklist for database migrations.",
      "type": "plugin_version"
    }
  ],
  "next_page": "page_MjAyNi0wOS0xNlQxNDowNTowOVo"
}
```
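
The `manifest_version` in this response is the normalized form of the manifest's `version`. A minimal sketch of the normalization rules, useful for predicting the value before an upload; the function name `normalize_manifest_version` is hypothetical, and the sketch does not cover the `marketplace.json` substitution or versions stored before August 2026.

```bash
# Hypothetical helper: print the normalized version, or "null" if it is rejected.
normalize_manifest_version() {
  local LC_ALL=C            # keep the character ranges ASCII-only
  local v="${1#[vV]}"       # drop one leading v or V
  case "$v" in
    *[!0-9A-Za-z.+-]*) echo null ;; # contains a disallowed character
    [0-9]*)                         # starts with a digit, so it is not empty
      if [ "${#v}" -le 64 ]; then echo "$v"; else echo null; fi
      ;;
    *) echo null ;;                 # empty, or does not start with a digit
  esac
}
```

Under these rules, `normalize_manifest_version v1.4.0` prints `1.4.0` and `normalize_manifest_version latest` prints `null`.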