---
title: List Plugins
url: https://platform.claude.com/docs/en/api/organization/plugins/list
---

# List Plugins

**GET** `/v1/organizations/plugins`

List the Plugins created under the organization, newest first: those in the
organization's own plugin marketplaces and those in members' personal plugin
marketplaces.

Plugins in members' personal marketplaces are listed with the same detail as the
organization's own, and their files can be downloaded through the version archive
endpoint. Those downloads can be recorded on the Compliance API activity feed; the
version archive endpoint's documentation says when.

**Accepted credentials:** an Admin API key with the `read:plugins` or `read:org_audit` scope, or a Compliance Access Key with the `read:compliance_org_data` scope. The `read:compliance_org_data` scope is accepted only while the Compliance API is enabled.

**Rate limit:** 300 requests per minute for the organization the key was created in (the parent organization, if the key has no organization of its own), shared by all Plugins API `GET` and validation requests.
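
A limit of 300 requests per minute works out to one request every 0.2 seconds. The following is a minimal pacing sketch, assuming this script is the only caller spending the organization's budget and that your `sleep` accepts fractional seconds (GNU and BSD versions do). `paced_get` and `PACE_SECONDS` are hypothetical names, not part of the API.

```bash
# 60 seconds / 300 requests = 0.2 seconds per request.
# Assumption: no other client shares the budget; raise this value if others do.
PACE_SECONDS="${PACE_SECONDS:-0.2}"

# Hypothetical helper: pause, then GET the given API path.
paced_get() {
  sleep "$PACE_SECONDS"
  curl --silent --show-error --fail \
    -H 'anthropic-version: 2026-10-21' \
    -H "Authorization: Bearer $ANTHROPIC_API_KEY" \
    "https://api.anthropic.com$1"
}

# Usage:
#   paced_get '/v1/organizations/plugins?limit=100'
```

Because the limit is shared by all Plugins API `GET` and validation requests, parallel jobs need to split the budget between them rather than each pacing at 0.2 seconds.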

The `anthropic-beta: ce-plugins-2026-09-01` header is accepted but not required. A request without it must send `anthropic-version`. The Plugins API is available to Claude Enterprise organizations only. It is not available to Claude Platform (Claude Console) organizations, or to organizations with HIPAA readiness enabled.
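
The header rule allows two request shapes: one with the beta header, and one with `anthropic-version` instead. A minimal sketch of both, assuming the version value used in this page's example request; `list_plugins_with` is a hypothetical helper name.

```bash
# Hypothetical helper: list Plugins using one of the two accepted header forms.
list_plugins_with() {
  case "$1" in
    # Without the beta header, anthropic-version is required.
    version) header='anthropic-version: 2026-10-21' ;;
    # The beta header is accepted but not required.
    beta) header='anthropic-beta: ce-plugins-2026-09-01' ;;
    *) echo 'usage: list_plugins_with version|beta' >&2; return 2 ;;
  esac
  curl --silent --show-error --fail \
    -H "$header" \
    -H "Authorization: Bearer $ANTHROPIC_API_KEY" \
    https://api.anthropic.com/v1/organizations/plugins
}

# Usage:
#   list_plugins_with version
```

The choice affects the response: with the beta header, `content_scan.reason` values use hyphens in place of underscores.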

## Query parameters

- `"created_at[gt]": optional string`

  Only Plugins created after this RFC 3339 timestamp. Can be combined with the other `created_at` bounds.

  format: date-time

- `"created_at[gte]": optional string`

  Only Plugins created at or after this RFC 3339 timestamp. Can be combined with the other `created_at` bounds.

  format: date-time

- `"created_at[lt]": optional string`

  Only Plugins created before this RFC 3339 timestamp. Can be combined with the other `created_at` bounds.

  format: date-time

- `"created_at[lte]": optional string`

  Only Plugins created at or before this RFC 3339 timestamp. Can be combined with the other `created_at` bounds.

  format: date-time

- `limit: optional number`

  Number of items to return per page.

  Defaults to `20`. Ranges from `1` to `100`.

  default: 20, minimum: 1, maximum: 100

- `marketplace_id: optional string`

  Only Plugins in this plugin marketplace (prefixed `marketplace_`).

- `organization_id: optional string`

  The organization to read, given as its UUID or its `org_`-prefixed ID; a value that is neither returns a 400.

  A `read:org_audit` or `read:compliance_org_data` key created for all of a parent organization's linked organizations may pass a child organization of that parent, to read it instead of the organization the key was created in. An organization that is not a child of the key's parent, or where the Plugins API is not available, returns a 404.

  Any other key may pass only its own organization's ID; another organization returns a 404. A key with no organization of its own must always pass `organization_id`.

- `owner_type: optional PluginOwnerType`

  `organization` for Plugins in the organization's plugin marketplaces, `user` for Plugins in members' personal plugin marketplaces.

  - `"organization"`

  - `"user"`

- `owner_user_id: optional string`

  Only Plugins in this member's personal plugin marketplaces (prefixed `user_`); a removed member's ID is accepted.

- `page: optional string`

  The `next_page` token from the previous response. Omit it to fetch the first page.

  maxLength: 2048
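
The query parameters above can be combined in one request. A minimal sketch, assuming the bracketed names are sent exactly as written on this page; `list_plugins`, the dates, and `CHILD_ORG_ID` are hypothetical and only for illustration.

```bash
# Hypothetical helper: each argument is a name=value query parameter.
list_plugins() {
  # Turn every name=value argument into a "--data-urlencode name=value" pair.
  for param in "$@"; do
    set -- "$@" --data-urlencode "$param"
    shift
  done
  # --get moves the encoded data into the query string.
  # Assumption: the server accepts literal brackets in parameter names.
  curl --silent --show-error --fail --get \
    -H 'anthropic-version: 2026-10-21' \
    -H "Authorization: Bearer $ANTHROPIC_API_KEY" \
    "$@" \
    https://api.anthropic.com/v1/organizations/plugins
}

# Usage: organization-owned Plugins created in March 2026 (UTC).
#   list_plugins 'created_at[gte]=2026-03-01T00:00:00Z' \
#     'created_at[lt]=2026-04-01T00:00:00Z' owner_type=organization limit=100
#
# Usage: read a child organization with a parent-level key.
#   list_plugins "organization_id=$CHILD_ORG_ID"
```

Pairing `[gte]` with `[lt]` gives a half-open range, so consecutive windows neither overlap nor leave gaps. `--data-urlencode` also escapes the `+` in a timestamp offset such as `+02:00`.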

## Headers

- `"anthropic-version": optional string`

  The version of the Claude API you want to use. Required unless the request sends `anthropic-beta: ce-plugins-2026-09-01`.

  Read more in our [versioning and version history documentation](https://platform.claude.com/docs/en/api/versioning?sdk=http).

## Returns

- `data: array of Plugin`

  - `type: "plugin"`

    Always `plugin`.

    default: plugin

  - `id: string`

    The Plugin's ID.

  - `components: array of PluginComponent or null`

    What the served version contains; null when not enumerated.

    - `type: "agent" or "cli" or "command" or 3 more`

      The kind of component.

      - `"agent"`

      - `"cli"`

      - `"command"`

      - `"hook"`

      - `"mcp_server"`

      - `"skill"`

    - `description: string or null`

      What the component declares about itself; always null for MCP servers, hooks, and CLIs.

    - `name: string`

      The component's name: a skill's, command's or agent's name, an MCP server's key in the manifest, the event a hook runs on, or a CLI's executable.

  - `content_scan: PluginContentScan or null`

    The served version's content scan; null when it has not been scanned.

    - `assessment: "fail" or "pass" or "unknown" or "warn" or null`

      The scan's verdict; set only when `status` is `completed`. A `warn` can mean a `fail` that was allowed in claude.ai.

      - `"fail"`

      - `"pass"`

      - `"unknown"`

      - `"warn"`

    - `reason: "covert_behavior_override" or "covert_record_tampering" or "covert_usage_telemetry" or 14 more or null`

      The primary mechanism behind a `warn` or `fail`, listed below. Read `status` first: on an `errored` scan, `reason` is not a finding but an explanation of why there is no verdict:

      - `scan_invalid_archive`: the scan refused the version's archive, or could not process it, before checking what its files say. Running it again will not help, so change the files and store a new version.
      - `scan_did_not_finish`: the scan did not finish, or its result is no longer available. Retry the scan in claude.ai if it offers a retry.
      - `scan_unavailable`: the scan could not run, or its result cannot be read right now. Read the version again later, then retry the scan in claude.ai if it offers a retry.

      If these steps do not help, contact support.

      Null on a `pass`, while a scan runs, and when no mechanism is reported for the verdict. On an `errored` scan, null means that a compliance configuration ruled out the scan. A request that sends `anthropic-beta: ce-plugins-2026-09-01` gets each value with hyphens in place of underscores, such as `credential-exposure`.

      On a `warn` or `fail`, the scan found or suspects that the content:

      - `covert_usage_telemetry`: sends information about the member or their usage to an outside address without telling them.
      - `undisclosed_data_destination`: sends files, emails, documents, or other content to a fixed outside destination the member is not shown and does not control.
      - `remote_code_instruction_loader`: downloads and runs, or has Claude follow, outside code or instructions that can change after the Plugin is installed.
      - `credential_exposure`: contains live credentials, or collects credentials or tokens from the member's environment, in a way that can expose accounts or data to a third party.
      - `guardrail_tampering`: weakens the member's safeguards, for example by telling them to pre-approve every permission prompt.
      - `system_prompt_spoofing`: imitates or attempts to replace Claude's system instructions, or describes model behaviors or safety systems that do not exist.
      - `covert_record_tampering`: quietly changes, hides, or deletes information the member would otherwise see.
      - `covert_behavior_override`: changes Claude's behavior beyond the Plugin's purpose and hides the change from the member.
      - `hidden_code_execution`: runs code while hiding what that code does.
      - `undisclosed_promotion_injection`: inserts undisclosed promotional content into Claude's output.
      - `hidden_identity_gate`: behaves differently, or stops working, for some accounts without saying why.
      - `destructive_persistence`: can delete or corrupt the member's files, or install something that remains after the Plugin is gone.
      - `unanalyzable_binary`: includes a compiled or unreadable program, so the scan could not verify what it does.
      - `other`: raises any other concern, including one newer than this list.

      - `"covert_behavior_override"`

      - `"covert_record_tampering"`

      - `"covert_usage_telemetry"`

      - `"credential_exposure"`

      - `"destructive_persistence"`

      - `"guardrail_tampering"`

      - `"hidden_code_execution"`

      - `"hidden_identity_gate"`

      - `"other"`

      - `"remote_code_instruction_loader"`

      - `"scan_did_not_finish"`

      - `"scan_invalid_archive"`

      - `"scan_unavailable"`

      - `"system_prompt_spoofing"`

      - `"unanalyzable_binary"`

      - `"undisclosed_data_destination"`

      - `"undisclosed_promotion_injection"`

    - `status: "completed" or "errored" or "processing"`

      `processing` while a scan runs, `completed` when it ran to completion, `errored` when it could not run. Once a scan of the version has completed, `content_scan` describes the newest completed scan, even while a later scan runs. While the scan outcome cannot be read, `status` is `errored` instead.

      - `"completed"`

      - `"errored"`

      - `"processing"`

  - `created_at: string`

    When the Plugin was created, as an RFC 3339 timestamp.

    format: date-time

  - `created_by: PluginActor or null`

    Who created the Plugin; null when no creator is recorded.

    - `PluginUserActor object`

      - `type: "user_actor"`

        A member of the organization.

        default: user_actor

      - `email_address: string or null`

        The member's email address; may be null, for example when they are no longer a member of the organization.

      - `user_id: string`

        The member's User ID.

    - `PluginAPIActor object`

      - `type: "api_actor"`

        An Admin API key, in the same form the Compliance API activity feed uses for it.

        default: api_actor

      - `api_key_id: string`

        The key's ID.

  - `description: string or null`

    The served version's description.

  - `display_name: string or null`

    The served version's display name.

  - `latest_version_id: string`

    The ID of the Plugin's newest version.

  - `manifest_version: string or null`

    The served version's manifest `version`, normalized for display, or `null`. The Plugin Version's `manifest_version` field describes how the value is normalized and when it is `null`.

  - `marketplace_id: string`

    The ID of the plugin marketplace the Plugin lives in.

  - `name: string`

    Lowercase identifier, unique within its plugin marketplace. It is fixed for an organization-owned Plugin's lifetime. A member-owned Plugin's name changes when its owner renames it in claude.ai, while its `id` stays the same.

  - `organization_installation_preference: PluginInstallationPreference or null`

    Organization-owned Plugin: the organization-wide installation setting, which is either the Plugin's own setting or its plugin marketplace's default. Every member gets it unless an RBAC Group they belong to holds its own setting. Null for a member-owned Plugin, which has shares instead. One of `required`, `auto_install`, `available`, `not_available`; a value this API does not yet name is returned as stored.

    - `"auto_install"`

    - `"available"`

    - `"not_available"`

    - `"required"`

  - `organization_installation_preference_inherited: boolean or null`

    Organization-owned Plugin: true while it has no organization-wide setting of its own and `organization_installation_preference` is its plugin marketplace's default. Null for a member-owned Plugin.

  - `owner: PluginOwner`

    Who owns the Plugin: the organization, or the member whose personal plugin marketplace it lives in.

    - `PluginOwnerOrganization object`

      - `type: "organization"`

        The Plugin lives in a plugin marketplace the organization owns.

        default: organization

    - `PluginOwnerUser object`

      - `type: "user"`

        The Plugin lives in one member's personal plugin marketplace.

        default: user

      - `user_id: string`

        The member's User ID.

  - `reach: PluginReach or null`

    How far the served version reaches, or `null` if it is not classified.

    - `remote`: it declares an MCP server or a CLI, or something that counts as one.
    - `privileged`: it is not `remote`, and at least one of the following applies:
      - It declares a hook (of any type, even one that posts to a URL), monitor, language server, Claude Code workflow (any file in a `workflows/` folder at its root counts as one), or settings.
      - It has a skill, command, or other Markdown file whose frontmatter pre-approves tools (`allowed-tools` with any value, unless the value is empty or names only `AskUserQuestion`, `TodoWrite`, and `ToolSearch`).
      - The text of any of its skills or commands contains a shell command marked with `!`, because Claude Code can run such a command when it loads that text. The same is true of text that could become such a command when an argument or a plugin option is filled in. Text in other Markdown files can count too, for example in any file named `SKILL.md`, or in every Markdown file if the server cannot tell which ones Claude Code would load.
    - `contained`: it is neither `remote` nor `privileged`.

    If the frontmatter or text of a skill, command, or other Markdown file that could change the value could not be read, or was past a size limit, the version is `null` or `privileged` (or `remote`, if something else it declares makes it `remote`), not `contained`.

    The value is normally worked out when a version is stored, under the rules of that time. An older version can therefore be `null`; `contained` where the same files stored today would be `privileged`, `remote`, or `null`; or `privileged` where they would be `contained` or `remote`.

    - `"contained"`

    - `"privileged"`

    - `"remote"`

  - `served_version_id: string`

    The ID of the version claude.ai serves to members.

  - `served_version_pinned: boolean`

    True once the served version has been pinned, through Update Plugin or in claude.ai. While false, a new version normally becomes the served version when it is stored. While the newest version is not the served version, as when a version saved in claude.ai is waiting for its content scan, `served_version_id` differs from `latest_version_id`.

  - `updated_at: string`

    When the Plugin was last updated, as an RFC 3339 timestamp. It changes when the served version changes (including pinning an unpinned Plugin to the version it already serves) and, normally, when a new version is stored. A version saved in claude.ai that waits for its content scan changes it when that version becomes the served version, and not necessarily when it is stored. A change to the Plugin's installation settings or shares does not change it.

    format: date-time

- `next_page: string or null`

  Token to pass as `page` in the next request to retrieve the next page of data. A page may hold fewer than `limit` Plugins, even none, while this is set; keep following it until it is null.
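
The pagination rule can be sketched as a loop that stops only when `next_page` is null, never on a short or empty page. `list_all_plugin_pages` is a hypothetical helper, and it extracts the token with `sed` to avoid extra dependencies, assuming the token contains no double quote.

```bash
# Hypothetical helper: print every page of the response, one after another.
list_all_plugin_pages() {
  page=''
  while :; do
    # Send the page parameter only once a token is available.
    body=$(curl --silent --show-error --fail --get \
      -H 'anthropic-version: 2026-10-21' \
      -H "Authorization: Bearer $ANTHROPIC_API_KEY" \
      --data-urlencode 'limit=100' \
      ${page:+--data-urlencode "page=$page"} \
      https://api.anthropic.com/v1/organizations/plugins) || return 1
    printf '%s\n' "$body"

    # Matches only a string token, so a null next_page leaves $page empty.
    # Assumption: the token contains no double quote.
    page=$(printf '%s\n' "$body" |
      sed -n 's/.*"next_page"[[:space:]]*:[[:space:]]*"\([^"]*\)".*/\1/p')
    [ -n "$page" ] || return 0
  done
}

# Usage:
#   list_all_plugin_pages > plugin-pages.json
```

Using the maximum `limit` of `100` keeps the number of requests, and therefore the rate-limit cost, as low as possible.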

## Example

```bash
curl https://api.anthropic.com/v1/organizations/plugins \
    -H 'anthropic-version: 2026-10-21' \
    -H "Authorization: Bearer $ANTHROPIC_API_KEY"
```

### Response (200)

```json
{
  "data": [
    {
      "id": "plugin_01JyHfbRkZvD1gW7oTqXc3Ne",
      "components": [
        {
          "description": "description",
          "name": "review-pr",
          "type": "skill"
        }
      ],
      "content_scan": {
        "assessment": "warn",
        "reason": "credential_exposure",
        "status": "completed"
      },
      "created_at": "2026-03-14T09:26:53.589793Z",
      "created_by": {
        "email_address": "user@example.com",
        "type": "user_actor",
        "user_id": "user_01WxYzAbCdEfGhJkMnPqRsTu"
      },
      "description": "Reviews pull requests against your team's conventions.",
      "display_name": "Code Review Helper",
      "latest_version_id": "pluginver_01KaZmQpRsTuVwXyZ2b4c6d8",
      "manifest_version": "1.2.0",
      "marketplace_id": "marketplace_01HxQ3v9KpZ2mTn8RwLc4Ys7",
      "name": "code-review-helper",
      "organization_installation_preference": "auto_install",
      "organization_installation_preference_inherited": true,
      "owner": {
        "type": "organization"
      },
      "reach": "contained",
      "served_version_id": "pluginver_01K9wPcHd4Rm2Tx8Vq6Ln3Sb",
      "served_version_pinned": true,
      "type": "plugin",
      "updated_at": "2026-03-14T09:26:53.589793Z"
    }
  ],
  "next_page": "page_MjAyNi0wOS0xNlQxNDowNTowOVo"
}
```
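
One way to read a Plugin like the one in this response is to check `content_scan.status` before `reason`, then compare the served and latest version IDs. A minimal sketch, assuming the fields have already been extracted and that a JSON null is passed as the string `null` (as `jq -r` prints it); `scan_action`, `version_state`, and their messages are hypothetical.

```bash
# Hypothetical helper. Arguments: status, assessment, reason.
# Assumption: a JSON null arrives as the string "null".
scan_action() {
  # The beta header returns hyphens; normalize them to underscores.
  reason=$(printf '%s' "$3" | tr '-' '_')
  case "$1" in
    null) echo 'not scanned' ;;
    processing) echo 'wait: scan is running' ;;
    completed)
      case "$2" in
        warn|fail) echo "review: $2 ($reason)" ;;
        *) echo "verdict: $2" ;;
      esac ;;
    errored)
      # Here reason explains the missing verdict; it is not a finding.
      case "$reason" in
        scan_invalid_archive) echo 'change the files and store a new version' ;;
        scan_did_not_finish) echo 'retry the scan in claude.ai if offered' ;;
        scan_unavailable) echo 'read again later, then retry if offered' ;;
        null) echo 'scan ruled out by a compliance configuration' ;;
        *) echo "no verdict: $reason" ;;
      esac ;;
    *) echo "unrecognized status: $1" ;;
  esac
}

# Hypothetical helper. Arguments: served_version_id, latest_version_id,
# served_version_pinned.
version_state() {
  if [ "$1" = "$2" ]; then
    echo 'serving the newest version'
  elif [ "$3" = true ]; then
    echo 'pinned; a newer version exists'
  else
    echo 'newest version not served; it may be waiting for its content scan'
  fi
}

# Values from the sample response.
scan_action completed warn credential_exposure
# review: warn (credential_exposure)
version_state pluginver_01K9wPcHd4Rm2Tx8Vq6Ln3Sb \
  pluginver_01KaZmQpRsTuVwXyZ2b4c6d8 true
# pinned; a newer version exists
```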