---
title: List RBAC Group Members
url: https://platform.claude.com/docs/en/api/organization/rbac_groups/members/list
---

# List RBAC Group Members

**GET** `/v1/organizations/rbac_groups/{rbac_group_id}/members`

List members of an RBAC Group.

The RBAC Groups API is available to Claude Enterprise organizations only.

## Path parameters

- `rbac_group_id: string`

  ID of the RBAC Group.

## Query parameters

- `limit: optional number`

  Number of items to return per page.

  Defaults to `20`. Ranges from `1` to `1000`.

  default: 20, minimum: 1, maximum: 1000

- `page: optional string`

  Pagination token. To fetch the next page, set this to the `next_page` value from the previous response.
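
As a minimal sketch of how these two parameters can be sent, the function below fetches a single page. The name `list_members_page` and its argument order are hypothetical, and checking `limit` on the client is an optional convenience. The URL and header values are copied from this page's curl example.

```bash
# Hypothetical helper (name and arguments are assumptions): fetch one page.
# Usage: list_members_page GROUP_ID [LIMIT] [PAGE_TOKEN]
list_members_page() {
  local group_id="$1" limit="${2:-20}" page="${3:-}"

  # Reject non-numeric values, then values outside the documented 1 to 1000 range.
  case "$limit" in
    *[!0-9]*) echo "limit must be an integer" >&2; return 2 ;;
  esac
  if [ "$limit" -lt 1 ] || [ "$limit" -gt 1000 ]; then
    echo "limit must be between 1 and 1000" >&2
    return 2
  fi

  # Collect the query parameters; page is sent only when a token was given.
  set -- --data-urlencode "limit=$limit"
  if [ -n "$page" ]; then
    set -- "$@" --data-urlencode "page=$page"
  fi

  # -G appends the URL-encoded values to the query string of a GET request.
  curl -sS --fail -G "$@" \
    "https://api.anthropic.com/v1/organizations/rbac_groups/$group_id/members" \
    -H 'anthropic-version: 2026-10-21' \
    -H "Authorization: Bearer $ANTHROPIC_API_KEY"
}
```

For example, `list_members_page "$RBAC_GROUP_ID" 100` requests up to 100 members. The sketch treats the page token as opaque and URL-encodes it, so any reserved characters it might contain reach the server intact.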

## Headers

- `"anthropic-version": optional string`

  The version of the Claude API you want to use.

  Read more about [versioning and our version history](https://platform.claude.com/docs/en/api/versioning?sdk=http).

## Returns

- `data: array of RBACGroupMember`

  - `type: "rbac_group_member"`

    Object type.

    For RBAC Group Members, this is always `"rbac_group_member"`.

    default: rbac_group_member

  - `created_at: string`

    RFC 3339 timestamp of when the User was added to the RBAC Group.

    format: date-time

  - `email: string`

    Email of the User.

  - `rbac_group_id: string`

    ID of the RBAC Group.

  - `user_id: string`

    ID of the User.

- `has_more: boolean`

  Indicates whether more results are available in the requested page direction.

- `next_page: string or null`

  Token to pass as `page` in the subsequent request to retrieve the next page of data.
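
One way to combine `has_more` and `next_page` to walk every page is sketched below. The name `list_all_members` is hypothetical, `jq` is assumed to be installed, and treating `has_more` as the primary stop signal is an assumption of this sketch. The URL and header values are copied from this page's curl example.

```bash
# Hypothetical helper (name is an assumption): print every member as one JSON line.
# Usage: list_all_members GROUP_ID
list_all_members() {
  local group_id="$1" page="" body
  local url="https://api.anthropic.com/v1/organizations/rbac_groups/$group_id/members"

  while :; do
    # Request the largest documented page size; add the token after the first page.
    set -- --data-urlencode "limit=1000"
    if [ -n "$page" ]; then
      set -- "$@" --data-urlencode "page=$page"
    fi

    body=$(curl -sS --fail -G "$@" "$url" \
      -H 'anthropic-version: 2026-10-21' \
      -H "Authorization: Bearer $ANTHROPIC_API_KEY") || return 1

    # Emit each member object in this page on its own line.
    printf '%s\n' "$body" | jq -c '.data[]' || return 1

    # Assumption: continue only when has_more is true and next_page is not null.
    page=$(printf '%s\n' "$body" |
      jq -r 'if .has_more then (.next_page // empty) else empty end') || return 1
    [ -n "$page" ] || break
  done
}
```

The loop checks `has_more` before reading `next_page` because the sample response on this page pairs `"has_more": false` with a non-null token, so a token alone may not mean another page exists.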

## Example

```bash
# Requires RBAC_GROUP_ID and ANTHROPIC_API_KEY to be set in the environment.
curl "https://api.anthropic.com/v1/organizations/rbac_groups/$RBAC_GROUP_ID/members" \
    -H 'anthropic-version: 2026-10-21' \
    -H "Authorization: Bearer $ANTHROPIC_API_KEY"
```

### Response (200)

```json
{
  "data": [
    {
      "created_at": "2024-10-30T23:58:27.427722Z",
      "email": "user@example.com",
      "rbac_group_id": "rbac_group_012rppKaSVsmTo6NqRDXQXNF",
      "type": "rbac_group_member",
      "user_id": "user_01WxYzAbCdEfGhJkMnPqRsTu"
    }
  ],
  "has_more": false,
  "next_page": "eyJjdXJzb3IiOiAicmJhY19ncm91cF8wMSJ9"
}
```
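
A response of this shape can be flattened into rows for a membership report. The sketch below assumes `jq` is installed; the name `members_tsv` and the choice of columns are hypothetical.

```bash
# Hypothetical helper (name and column order are assumptions).
# Reads one response body on stdin and prints user_id, email, and created_at
# as one tab-separated row per member.
members_tsv() {
  jq -r '.data[] | [.user_id, .email, .created_at] | @tsv'
}
```

Piping the output of the curl command into `members_tsv` prints one row for each entry in `data`. It reads a single page and ignores `has_more` and `next_page`.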