---
title: List RBAC Groups
url: https://platform.claude.com/docs/en/api/organization/rbac_groups/list
---

# List RBAC Groups

**GET** `/v1/organizations/rbac_groups`

List RBAC Groups in the Claude Enterprise tenant.

The RBAC Groups API is available to Claude Enterprise organizations only.

## Query parameters

- `limit: optional number`

  Number of items to return per page.

  Defaults to `20`. Ranges from `1` to `1000`.

  default: 20, minimum: 1, maximum: 1000

- `page: optional string`

  Optionally set to the `next_page` token from the previous response.
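
As a minimal sketch of how these two parameters might be passed, the function below requests a single page. The name `list_rbac_groups_page` and the client-side range check are illustrative assumptions, not part of the API; the URL and headers match the example request on this page.

```bash
# Hypothetical helper (not part of any SDK): fetch one page of RBAC Groups.
# Usage: list_rbac_groups_page [limit] [page]
list_rbac_groups_page() {
  local limit="${1:-20}" page="${2:-}"

  # Assumption: checking the documented 1 to 1000 range locally, before sending.
  if ! [[ "$limit" =~ ^[0-9]{1,4}$ ]] || (( 10#$limit < 1 || 10#$limit > 1000 )); then
    echo "limit must be an integer from 1 to 1000" >&2
    return 1
  fi

  # Only send `page` when a token from a previous response was supplied.
  local args=(--data-urlencode "limit=$limit")
  if [[ -n "$page" ]]; then
    args+=(--data-urlencode "page=$page")
  fi

  # --get appends the URL-encoded values to the query string of a GET request.
  curl --silent --show-error --fail --get "${args[@]}" \
    https://api.anthropic.com/v1/organizations/rbac_groups \
    -H 'anthropic-version: 2026-10-21' \
    -H "Authorization: Bearer $ANTHROPIC_API_KEY"
}
```

For example, `list_rbac_groups_page 100` requests the first 100 groups, and `list_rbac_groups_page 100 "$token"` requests the page identified by `$token`. Passing the token through `--data-urlencode` keeps any reserved characters in it from corrupting the query string.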

## Headers

- `"anthropic-version": optional string`

  The version of the Claude API you want to use.

  Read more about [versioning and our version history](https://platform.claude.com/docs/en/api/versioning?sdk=http).

## Returns

- `data: array of RBACGroup`

  - `type: "rbac_group"`

    Object type.

    For RBAC Groups, this is always `"rbac_group"`.

    default: rbac_group

  - `id: string`

    ID of the RBAC Group.

  - `created_at: string`

    RFC 3339 timestamp of when the RBAC Group was created.

    format: date-time

  - `name: string`

    Name of the RBAC Group. Names are not required to be unique.

  - `role_ids: array of string or null`

    RBAC Role IDs attached to this RBAC Group. Role attachment is managed in the admin settings and is read-only on this API. `null` means role data was temporarily unavailable, not that the group has no roles; retry the request to get the actual list, which may be empty.

  - `source_type: "direct" or "scim"`

    How the RBAC Group was created: `"direct"` for groups created directly (for example, in the organization's admin settings), `"scim"` for groups provisioned by the identity provider.

    - `"direct"`

    - `"scim"`

  - `updated_at: string`

    RFC 3339 timestamp of when the RBAC Group was last updated.

    format: date-time

- `has_more: boolean`

  Indicates whether there are more results in the requested page direction.

- `next_page: string or null`

  Token to provide as `page` in the subsequent request to retrieve the next page of data.
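
The `has_more` and `next_page` fields can be combined to walk through every page. The loop below is a minimal sketch, assuming `jq` is installed; the name `list_all_rbac_groups` is hypothetical, and the page size of 1000 is simply the documented maximum.

```bash
# Hypothetical helper (not part of any SDK): print every RBAC Group,
# one compact JSON object per line. Assumes jq is installed.
list_all_rbac_groups() {
  local page="" response args

  while true; do
    args=(--data-urlencode "limit=1000")
    if [[ -n "$page" ]]; then
      args+=(--data-urlencode "page=$page")
    fi

    # --fail makes curl exit nonzero on HTTP errors, which ends the loop.
    response="$(curl --silent --show-error --fail --get "${args[@]}" \
      https://api.anthropic.com/v1/organizations/rbac_groups \
      -H 'anthropic-version: 2026-10-21' \
      -H "Authorization: Bearer $ANTHROPIC_API_KEY")" || return 1

    jq -c '.data[]' <<<"$response" || return 1

    # Stop when the API reports no further results.
    [[ "$(jq -r '.has_more' <<<"$response")" == "true" ]] || break

    # Also stop if no token came back, rather than refetching the first page.
    page="$(jq -r '.next_page // empty' <<<"$response")"
    [[ -n "$page" ]] || break
  done
}
```

The loop checks `has_more` before reading `next_page` because the sample response on this page pairs `"has_more": false` with a non-null token, so the presence of a token alone may not mean that another page exists.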

## Example

```bash
curl https://api.anthropic.com/v1/organizations/rbac_groups \
    -H 'anthropic-version: 2026-10-21' \
    -H "Authorization: Bearer $ANTHROPIC_API_KEY"
```

### Response (200)

```json
{
  "data": [
    {
      "id": "rbac_group_012rppKaSVsmTo6NqRDXQXNF",
      "created_at": "2024-10-30T23:58:27.427722Z",
      "name": "Engineering",
      "role_ids": [
        "rbac_role_016J8xVtKpDq3Wy9ZmN2hR4s"
      ],
      "source_type": "direct",
      "type": "rbac_group",
      "updated_at": "2024-10-30T23:58:27.427722Z"
    }
  ],
  "has_more": false,
  "next_page": "eyJjdXJzb3IiOiAicmJhY19ncm91cF8wMSJ9"
}
```
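
When processing a response like this one, it helps to keep a `null` value of `role_ids` separate from an empty list. The following is one possible approach, assuming `jq` is installed; both function names and the `unavailable` and `none` labels are hypothetical.

```bash
# Hypothetical helper: read a list response on stdin and print one
# tab-separated row per group: id, name, source_type, roles.
# The labels "unavailable" (role_ids is null) and "none" (role_ids is [])
# are assumptions chosen for this sketch, not values returned by the API.
summarize_rbac_groups() {
  jq -r '
    .data[]
    | [ .id, .name, .source_type,
        (if .role_ids == null then "unavailable"
         elif (.role_ids | length) == 0 then "none"
         else (.role_ids | join(","))
         end) ]
    | @tsv'
}

# Hypothetical helper: exit 0 if any group on the page has null role_ids,
# meaning the request should be retried to obtain its role data.
needs_role_retry() {
  jq -e 'any(.data[]; .role_ids == null)' >/dev/null
}
```

Each row starts with `id` rather than `name` because names are not unique. A caller might run `needs_role_retry <<<"$response"` first and repeat the request before treating any group as having no roles.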