---
title: List RBAC Role Permissions
url: https://platform.claude.com/docs/en/api/organization/rbac_roles/permissions/list
---

# List RBAC Role Permissions

**GET** `/v1/organizations/rbac_roles/{rbac_role_id}/permissions`

List the permissions an RBAC Role grants.

The RBAC Roles API is available to Claude Enterprise organizations only.

## Path parameters

- `rbac_role_id: string`

  ID of the RBAC Role.

## Query parameters

- `limit: optional number`

  Number of items to return per page.

  Defaults to `20`. Ranges from `1` to `1000`.

  default: 20, minimum: 1, maximum: 1000

- `page: optional string`

  Set to the `next_page` token from the previous response to fetch the following page.
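
A minimal sketch of how these query parameters could be sent with `curl`. The function name `fetch_permissions_page` is hypothetical, the headers are copied from the Example section, and treating `limit` as an integer is an assumption.

```bash
# Hypothetical helper: fetch one page of permissions for a role.
# Usage: fetch_permissions_page ROLE_ID [LIMIT] [PAGE]
fetch_permissions_page() {
  local role_id="$1" limit="${2:-20}" page="${3:-}"

  # Assumption: limit is an integer. The documented range is 1 to 1000.
  case "$limit" in
    *[!0-9]*) echo "limit must be an integer" >&2; return 1 ;;
  esac
  if [ "$limit" -lt 1 ] || [ "$limit" -gt 1000 ]; then
    echo "limit must be between 1 and 1000" >&2
    return 1
  fi

  # Collect the query arguments; send page only when a token was given.
  set -- --data-urlencode "limit=$limit"
  if [ -n "$page" ]; then
    set -- "$@" --data-urlencode "page=$page"
  fi

  # --get moves the URL-encoded data into the query string.
  curl --silent --show-error --get \
    "https://api.anthropic.com/v1/organizations/rbac_roles/$role_id/permissions" \
    -H 'anthropic-version: 2026-10-21' \
    -H "Authorization: Bearer $ANTHROPIC_API_KEY" \
    "$@"
}
```

For example, `fetch_permissions_page "$RBAC_ROLE_ID" 100` requests up to 100 items. Because the page token is opaque, `--data-urlencode` avoids any assumption about which characters it contains.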

## Headers

- `"anthropic-version": optional string`

  The version of the Claude API you want to use.

  Read more in the [versioning guide and version history](https://platform.claude.com/docs/en/api/versioning?sdk=http).

## Returns

- `data: array of RBACRolePermission`

  - `type: "rbac_role_permission"`

    Object type.

    For RBAC Role Permissions, this is always `"rbac_role_permission"`.

    default: rbac_role_permission

  - `action: string`

    Action the permission grants on the resource.

    The set of possible actions depends on the resource type.

    An `organization` grant carries a product-feature entitlement (for example
    `chat`), an admin-panel permission entitlement (`permission_*`), or a
    blanket capability-access mode. The `capability_access_all` mode grants
    every product-feature entitlement except `inference_hooks_inspection`,
    which a role holds only through its own row. The
    `capability_access_all_ga` mode grants the subset of those entitlements
    that cover stable features, as that subset stands at permission-check
    time. Neither mode grants model-access entitlements.

    A consumer enumerating a role's per-feature grants should treat a blanket
    row as granting every product-feature entitlement it covers; otherwise it
    will under-report the role's effective access.

    A `connector_tool` grant carries a tool-access action (`use` or
    `always_allow`). A `connector_scope` grant carries the scope action `grant`
    (the role may receive the named OAuth scope when tokens are minted for the
    connector). `connector` and `all_connectors` grants carry a tool-access
    action, the scope action, or an authentication-method action
    (`interactive` or `managed`).

  - `resource: RBACOrganizationPermissionResource or RBACConnectorToolPermissionResource or RBACConnectorScopePermissionResource or 2 more`

    What the permission applies to.

    A tagged union: `type` names the kind of resource and determines which
    identifier fields are present.

    - `RBACOrganizationPermissionResource object`

      - `type: "organization"`

        Kind of resource the permission applies to.

        default: organization

      - `organization_id: string`

        UUID of the organization the permission applies to.

    - `RBACConnectorToolPermissionResource object`

      - `type: "connector_tool"`

        Kind of resource the permission applies to.

        default: connector_tool

      - `connector_id: string`

        ID of the connector the permission applies to.

      - `tool_name: string`

        Published name of the connector tool the permission applies to.

        When the published name contains characters outside `[a-zA-Z0-9_-]` (or
        collides with a reserved form), the server encodes it into a stable
        `{prefix}_{32-hex}` form: a shortened, readable prefix of the name plus
        a hash. The published name cannot be recovered from the encoded form.

    - `RBACConnectorScopePermissionResource object`

      - `type: "connector_scope"`

        Kind of resource the permission applies to.

        default: connector_scope

      - `connector_id: string`

        ID of the connector the permission applies to.

      - `scope: string`

        OAuth scope the permission names. The role may receive this scope when
        tokens are minted for the connector.

        Subject to the same encoding rule as `tool_name`: a scope containing
        characters outside `[a-zA-Z0-9_-]` (or colliding with a reserved form)
        appears server-encoded in a stable `{prefix}_{32-hex}` form. OAuth
        scopes routinely contain `:` and `/`, so most appear encoded.

    - `RBACConnectorPermissionResource object`

      - `type: "connector"`

        Kind of resource the permission applies to.

        default: connector

      - `connector_id: string`

        ID of the connector the permission applies to.

    - `RBACAllConnectorsPermissionResource object`

      - `type: "all_connectors"`

        Kind of resource the permission applies to.

        default: all_connectors

- `has_more: boolean`

  Indicates whether there are more results beyond this page.

- `next_page: string or null`

  Opaque cursor for the next page. Pass as the `page` parameter on the next
  request.
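
The blanket-mode rules under `action` can be sketched as a check over the actions of a role's `organization` rows. The function names, the two feature lists, `example_stable_feature`, and `example_beta_feature` are hypothetical: this response does not enumerate product features or say which are stable, so a caller would need to supply those lists.

```bash
# Hypothetical, caller-maintained lists (space-separated placeholders).
PRODUCT_FEATURES="example_stable_feature example_beta_feature inference_hooks_inspection"
STABLE_FEATURES="example_stable_feature"

# Succeed when WORD appears in the space-separated LIST.
in_list() {
  case " $2 " in
    *" $1 "*) return 0 ;;
    *) return 1 ;;
  esac
}

# Usage: role_has_entitlement ENTITLEMENT ORG_ACTION...
role_has_entitlement() {
  local wanted="$1" action
  shift
  for action in "$@"; do
    # An explicit row always grants its own entitlement.
    if [ "$action" = "$wanted" ]; then return 0; fi

    # Blanket modes never cover inference_hooks_inspection.
    if [ "$wanted" = inference_hooks_inspection ]; then continue; fi

    # Blanket modes cover product features only.
    case "$action" in
      capability_access_all)
        if in_list "$wanted" "$PRODUCT_FEATURES"; then return 0; fi ;;
      capability_access_all_ga)
        if in_list "$wanted" "$STABLE_FEATURES"; then return 0; fi ;;
    esac
  done
  return 1
}
```

With these placeholder lists, `role_has_entitlement example_stable_feature capability_access_all_ga` succeeds and `role_has_entitlement inference_hooks_inspection capability_access_all` fails. A local stable-feature list can drift from the set used at permission-check time, so the result is an estimate.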
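
The encoding rule for `tool_name` and `scope` affects whether a returned value can be compared with a published name. A rough sketch of two checks follows; both function names are hypothetical, and reserved-form collisions are not detected because the reserved forms are not listed here.

```bash
# Hypothetical check: the published name has a character outside
# [a-zA-Z0-9_-], so the server would return it encoded.
has_encoded_chars() {
  printf '%s\n' "$1" | LC_ALL=C grep -q '[^a-zA-Z0-9_-]'
}

# Hypothetical heuristic: the value ends in an underscore and 32 hex digits.
looks_encoded() {
  printf '%s\n' "$1" | LC_ALL=C grep -Eq '_[0-9a-fA-F]{32}$'
}
```

A scope containing `:` or `/` passes `has_encoded_chars`, so a direct string comparison against the returned `scope` would not match it. `looks_encoded` is only a heuristic, since it inspects the shape of the value and nothing else.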

## Errors

Any method can also return the general [HTTP errors](https://platform.claude.com/docs/en/api/errors?sdk=http).

Each code below is the value of `error.details.error_code` in the response body.

- `organization_type_not_supported` (HTTP status 400)

  The endpoint does not support the organization's type. Each endpoint's description says which organization types it supports.

- `parent_organization_required` (HTTP status 400)

  The endpoint serves only organizations that belong to a parent organization, and this organization belongs to none.

- `rbac_role_not_found` (HTTP status 404)

  No RBAC Role with this ID was found.
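
One possible way to branch on these codes is sketched here, assuming `jq` is installed. The function names and message wording are hypothetical; only the codes and the `error.details.error_code` path come from this page.

```bash
# Hypothetical helper: map an error code to a short explanation.
explain_error_code() {
  case "$1" in
    organization_type_not_supported)
      echo "organization type not supported by this endpoint" ;;
    parent_organization_required)
      echo "organization has no parent organization" ;;
    rbac_role_not_found)
      echo "no RBAC Role with this ID" ;;
    *)
      # Any other or missing code: fall back to the general HTTP errors.
      echo "general HTTP error" ;;
  esac
}

# Hypothetical helper: read an error response body on stdin (requires jq).
explain_error_body() {
  explain_error_code "$(jq -r '.error.details.error_code // empty')"
}
```

Branching on the code rather than the HTTP status matters here because two of the codes share status 400.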

## Example

```bash
# Requires RBAC_ROLE_ID and ANTHROPIC_API_KEY to be set in the environment.
curl "https://api.anthropic.com/v1/organizations/rbac_roles/$RBAC_ROLE_ID/permissions" \
    -H 'anthropic-version: 2026-10-21' \
    -H "Authorization: Bearer $ANTHROPIC_API_KEY"
```

### Response (200)

```json
{
  "data": [
    {
      "action": "use",
      "resource": {
        "organization_id": "3c4f5e6d-7a8b-49c0-9d1e-2f3a4b5c6d7e",
        "type": "organization"
      },
      "type": "rbac_role_permission"
    }
  ],
  "has_more": true,
  "next_page": "eyJjdXJzb3IiOiAicmJhY19yb2xlXzAxIn0"
}
```
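
This response has `has_more` set to `true`, so a complete listing needs further requests. A minimal sketch, assuming `jq` is installed, that follows `next_page` and uses `resource.type` to pick the identifier fields. The name `list_all_permissions` and the tab-separated output format are hypothetical.

```bash
# Hypothetical helper: print one "type<TAB>target<TAB>action" line per
# permission, across all pages. Requires curl and jq.
list_all_permissions() {
  local role_id="$1" page="" body
  while :; do
    # Send the page parameter only after the first request.
    if [ -n "$page" ]; then
      set -- --data-urlencode "page=$page"
    else
      set --
    fi

    body=$(curl --silent --show-error --fail --get \
      "https://api.anthropic.com/v1/organizations/rbac_roles/$role_id/permissions" \
      -H 'anthropic-version: 2026-10-21' \
      -H "Authorization: Bearer $ANTHROPIC_API_KEY" \
      --data-urlencode 'limit=1000' "$@") || return 1

    # The type tag decides which identifier fields exist; "?" marks unknown types.
    printf '%s\n' "$body" | jq -r '
      .data[]
      | .resource as $r
      | (if $r.type == "organization" then $r.organization_id
         elif $r.type == "connector_tool" then "\($r.connector_id)/\($r.tool_name)"
         elif $r.type == "connector_scope" then "\($r.connector_id)/\($r.scope)"
         elif $r.type == "connector" then $r.connector_id
         elif $r.type == "all_connectors" then "*"
         else "?" end) as $target
      | [$r.type, $target, .action]
      | @tsv' || return 1

    # Stop when has_more is false or no cursor is returned.
    page=$(printf '%s\n' "$body" |
      jq -r 'if .has_more then (.next_page // empty) else empty end')
    [ -n "$page" ] || break
  done
}
```

Call it as `list_all_permissions "$RBAC_ROLE_ID"`. Requesting the maximum `limit` of `1000` keeps the number of round trips low. Because `--fail` discards the error body, a caller that needs `error.details.error_code` would have to capture the response differently.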