---
title: List RBAC Roles
url: https://platform.claude.com/docs/en/api/organization/rbac_roles/list
---

# List RBAC Roles

**GET** `/v1/organizations/rbac_roles`

List the role-based access control (RBAC) Roles in the organization.

The RBAC Roles API is available to Claude Enterprise organizations only.

## Query parameters

- `limit: optional number`

  Number of items to return per page.

  Defaults to `20`. Ranges from `1` to `1000`.

  default: 20, minimum: 1, maximum: 1000

- `page: optional string`

  Optionally set to the `next_page` token from the previous response.
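
A minimal sketch of passing both parameters in one request. The function name `list_roles_page` is hypothetical, the client-side range check assumes `limit` is an integer, and `ANTHROPIC_API_KEY` is assumed to be set in the environment.

```bash
# Hypothetical helper: fetch one page of RBAC Roles.
# Usage: list_roles_page [limit] [page]
list_roles_page() {
  local limit="${1:-20}" page="${2:-}"

  # Assumption: limit is an integer. Reject anything outside 1 to 1000 before sending.
  if ! { [ "$limit" -ge 1 ] && [ "$limit" -le 1000 ]; } 2>/dev/null; then
    echo "limit must be an integer from 1 to 1000" >&2
    return 2
  fi

  # --get sends the --data-urlencode values as a query string.
  # The page parameter is added only when a token was supplied.
  curl --silent --show-error --get \
    --data-urlencode "limit=$limit" \
    ${page:+--data-urlencode "page=$page"} \
    -H 'anthropic-version: 2026-10-21' \
    -H "Authorization: Bearer $ANTHROPIC_API_KEY" \
    https://api.anthropic.com/v1/organizations/rbac_roles
}
```

For example, `list_roles_page 50` requests the first 50 roles, and `list_roles_page 50 "$token"` requests the page that `$token` points to. URL-encoding the token avoids assuming anything about which characters it contains.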

## Headers

- `"anthropic-version": optional string`

  The version of the Claude API you want to use.

  Read more about [versioning and our version history](https://platform.claude.com/docs/en/api/versioning?sdk=http).

## Returns

- `data: array of RBACRole`

  - `type: "rbac_role"`

    Object type.

    For RBAC Roles, this is always `"rbac_role"`.

    default: rbac_role

  - `id: string`

    ID of the RBAC Role.

  - `created_at: string`

    RFC 3339 datetime string indicating when the RBAC Role was created.

    format: date-time

  - `display_name: string`

    Name of the RBAC Role. For a built-in role, this is Anthropic's name for the access that the role grants. Anthropic may change this name, so to keep a lasting reference to a role, store its `id`.

  - `source: RBACRoleSource`

    Whether the RBAC Role is built-in or custom. More values of `type` may be added, so do not assume that a role is `custom` just because it is not `built_in`.

    - `RBACRoleSourceBuiltIn object`

      - `type: "built_in"`

        Anthropic provisions the RBAC Role, and the organization's administrators cannot change or delete it.

        default: built_in

    - `RBACRoleSourceCustom object`

      - `type: "custom"`

        The organization's administrators can change and delete the RBAC Role.

        default: custom

  - `updated_at: string`

    RFC 3339 datetime string indicating when the RBAC Role was last updated.

    format: date-time

- `has_more: boolean`

  Indicates whether there are more results beyond this page.

- `next_page: string or null`

  Opaque cursor for the next page. Pass it as the `page` parameter on the next request.
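
The `has_more` and `next_page` fields are enough to walk every page. A minimal sketch, assuming `jq` is installed and `ANTHROPIC_API_KEY` is set; the function name `list_all_roles` is hypothetical.

```bash
# Hypothetical helper: print every RBAC Role as one JSON object per line.
# Assumption: jq is available on PATH.
list_all_roles() {
  local page="" body
  while :; do
    # --fail makes curl exit non-zero on HTTP errors, which stops the loop.
    body=$(curl --silent --show-error --fail --get \
      --data-urlencode "limit=1000" \
      ${page:+--data-urlencode "page=$page"} \
      -H 'anthropic-version: 2026-10-21' \
      -H "Authorization: Bearer $ANTHROPIC_API_KEY" \
      https://api.anthropic.com/v1/organizations/rbac_roles) || return 1

    # Emit the roles on this page.
    printf '%s' "$body" | jq -c '.data[]'

    # Continue only when has_more is true and next_page is not null.
    page=$(printf '%s' "$body" |
      jq -r 'if .has_more then (.next_page // empty) else empty end')
    [ -n "$page" ] || break
  done
}
```

The cursor is passed back unchanged and never decoded, since it is opaque. Checking both fields keeps the loop from sending a `null` cursor as a literal string.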

## Errors

In addition to the errors listed below, any method can return the general [HTTP errors](https://platform.claude.com/docs/en/api/errors?sdk=http).

Each code below is the value of `error.details.error_code` in the response body.

- `organization_type_not_supported` (HTTP status 400)

  The endpoint does not support the organization's type. Each endpoint's description says which organization types it supports.

- `parent_organization_required` (HTTP status 400)

  The endpoint serves only organizations that belong to a parent organization, and this organization belongs to none.
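
Both errors above use HTTP status 400, so the status alone does not distinguish them. A minimal sketch of branching on `error.details.error_code` instead, assuming `jq` is installed; the function names and message text are hypothetical.

```bash
# Hypothetical helper: read a response body on stdin and print its error code.
# Prints nothing if the field is absent. Assumption: jq is available on PATH.
error_code_of() {
  jq -r '.error.details.error_code? // empty'
}

# Hypothetical helper: map an error code to an illustrative message.
describe_error_code() {
  case "$1" in
    organization_type_not_supported)
      echo "unsupported organization type" ;;
    parent_organization_required)
      echo "organization has no parent organization" ;;
    *)
      # Missing or unrecognized code: fall back to general HTTP error handling.
      echo "other error" ;;
  esac
}
```

With an error response saved in a hypothetical `error.json`, run `describe_error_code "$(error_code_of < error.json)"`.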

## Example

```bash
# Fetch the first page of roles; requires ANTHROPIC_API_KEY to be set.
curl https://api.anthropic.com/v1/organizations/rbac_roles \
    -H 'anthropic-version: 2026-10-21' \
    -H "Authorization: Bearer $ANTHROPIC_API_KEY"
```

### Response (200)

```json
{
  "data": [
    {
      "id": "rbac_role_016J8xVtKpDq3Wy9ZmN2hR4s",
      "created_at": "2024-10-30T23:58:27.427722Z",
      "display_name": "Project Editor",
      "source": {
        "type": "built_in"
      },
      "type": "rbac_role",
      "updated_at": "2024-10-30T23:58:27.427722Z"
    }
  ],
  "has_more": true,
  "next_page": "eyJjdXJzb3IiOiAicmJhY19yb2xlXzAxIn0"
}
```
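
A minimal sketch of processing a response like the one above: it keys each role by its stable `id` and handles unrecognized `source.type` values separately from `custom`. It assumes `jq` is installed; the function name `summarize_roles` and the labels `read-only`, `editable`, and `unknown` are hypothetical.

```bash
# Hypothetical helper: read a list response on stdin and print
# tab-separated id, label, and display_name for each role.
# Assumption: jq is available on PATH. The labels are illustrative.
summarize_roles() {
  jq -r '
    .data[]
    | [ .id,
        (if .source.type == "built_in" then "read-only"
         elif .source.type == "custom" then "editable"
         else "unknown"
         end),
        .display_name ]
    | @tsv'
}
```

For the sample response, this prints one row containing `rbac_role_016J8xVtKpDq3Wy9ZmN2hR4s`, `read-only`, and `Project Editor`. The explicit `unknown` branch keeps a future source type from being reported as editable.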