---
title: List Service Account Workspace Members
url: https://platform.claude.com/docs/en/api/organization/workspaces/service_accounts/list
---

# List Service Account Workspace Members

**GET** `/v1/organizations/workspaces/{workspace_id}/service_accounts`

**Requires an OAuth access token with the `org:admin` scope**, from `ant auth login --scope org:admin` or a workload identity federation rule; Admin API keys are not accepted. See [Manage WIF with the Admin API](https://platform.claude.com/docs/en/manage-claude/wif-admin-api?sdk=http).

List the service accounts that are members of a workspace.

Each entry includes the service account's `workspace_role`. To paginate,
set `limit` and pass the previous response's `next_page` cursor as `page`.
Requests for an archived workspace return 400; to audit memberships of an
archived workspace, use `GET /service_accounts/{id}/workspaces` instead.
The results omit the implicit default-workspace membership and any
memberships held by archived service accounts.
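
Because an archived workspace returns 400 rather than an empty list, a script may want to branch on the HTTP status. The following is a minimal sketch. The function name `list_members`, its return codes, and the variable `ANTHROPIC_OAUTH_TOKEN` are hypothetical names chosen for illustration.

```bash
# Assumption: ANTHROPIC_OAUTH_TOKEN (hypothetical name) holds an OAuth
# access token with the org:admin scope.

# Hypothetical helper: prints the response body on 200, returns 2 on 400,
# and returns 1 on any other failure.
list_members() {
  local workspace_id="$1" response status

  # -w appends the HTTP status code as the final line of the output.
  response=$(curl -sS -w '\n%{http_code}' \
    "https://api.anthropic.com/v1/organizations/workspaces/${workspace_id}/service_accounts" \
    -H 'anthropic-version: 2026-10-21' \
    -H "Authorization: Bearer $ANTHROPIC_OAUTH_TOKEN") || return 1

  status=$(printf '%s\n' "$response" | tail -n 1)

  case "$status" in
    200)
      # Drop the status line and print only the JSON body.
      printf '%s\n' "$response" | sed '$d'
      ;;
    400)
      echo "400: workspace ${workspace_id} may be archived" >&2
      return 2
      ;;
    *)
      echo "unexpected HTTP status ${status}" >&2
      return 1
      ;;
  esac
}
```

The message says "may be archived" because a 400 can have other causes, so the status alone does not prove the workspace is archived.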

## Path parameters

- `workspace_id: string`

  ID of the workspace.

## Query parameters

- `limit: optional number`

  Number of results per page.

  default: 20, minimum: 1, maximum: 100

- `page: optional string`

  Opaque cursor from a previous response's `next_page`.
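
One way to combine `limit` and `page` is to loop until `next_page` is null. This sketch assumes `jq` is installed. The function name `list_all_members` and the variable `ANTHROPIC_OAUTH_TOKEN` are hypothetical.

```bash
# Assumptions: jq is installed, and ANTHROPIC_OAUTH_TOKEN (hypothetical
# name) holds an OAuth access token with the org:admin scope.

# Hypothetical helper: prints every membership as one JSON object per line.
list_all_members() {
  local workspace_id="$1" page="" body

  while :; do
    # --get sends the --data-urlencode values as query parameters.
    # The page parameter is only added once a cursor is available.
    body=$(curl -sS --fail --get \
      "https://api.anthropic.com/v1/organizations/workspaces/${workspace_id}/service_accounts" \
      --data-urlencode "limit=100" \
      ${page:+--data-urlencode "page=$page"} \
      -H 'anthropic-version: 2026-10-21' \
      -H "Authorization: Bearer $ANTHROPIC_OAUTH_TOKEN") || return 1

    printf '%s\n' "$body" | jq -c '.data[]'

    # A null next_page becomes an empty string, which ends the loop.
    page=$(printf '%s\n' "$body" | jq -r '.next_page // empty')
    [ -n "$page" ] || break
  done
}
```

The cursor is opaque, so the sketch URL-encodes it and passes it back unchanged. Setting `limit` to its maximum of 100 keeps the number of requests low.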

## Headers

- `"anthropic-version": optional string`

  The version of the Claude API you want to use.

  Read more about [versioning and our version history](https://platform.claude.com/docs/en/api/versioning?sdk=http).

## Returns

- `data: array of ServiceAccountWorkspaceMember`

  - `type: "service_account_workspace_member"`

    default: service_account_workspace_member

  - `created_by_actor_id: string or null`

    Tagged ID (`user_...`/`svac_...`) of the actor who created this membership.

  - `implicit: boolean or null`

    `true` for the implicit default-workspace membership that every service account has when no explicit membership exists. Implicit memberships have the role `workspace_user`, cannot be removed, and are not included in this list.

  - `service_account_id: string`

    Tagged service account ID (`svac_...`).

  - `workspace_id: string`

    Tagged workspace ID (`wrkspc_...`).

  - `workspace_role: WorkspaceRole`

    Role of the service account in this workspace. `workspace_billing` is a valid `WorkspaceRole` value, but service accounts cannot hold it.

    - `"workspace_admin"`

    - `"workspace_billing"`

    - `"workspace_developer"`

    - `"workspace_restricted_developer"`

    - `"workspace_user"`

- `next_page: string or null`

  Opaque cursor for the next page, or `null` if there are no more results.
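
As an illustration of this response shape, the sketch here selects members by `workspace_role` and handles a null `created_by_actor_id`. It assumes `jq` is installed. The function name `members_with_role` and the `unknown` fallback are hypothetical choices.

```bash
# Assumption: jq is installed.

# Hypothetical helper: reads one response page on stdin and prints
# "<service_account_id><TAB><created_by_actor_id>" for each member that
# holds the given role. A null creator is printed as "unknown".
members_with_role() {
  jq -r --arg role "$1" '
    .data[]
    | select(.workspace_role == $role)
    | [.service_account_id, (.created_by_actor_id // "unknown")]
    | @tsv
  '
}
```

For example, with a response saved to a file named `response.json` (a hypothetical name), `members_with_role workspace_admin < response.json` lists the admin service accounts on that page.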

## Example

```bash
curl https://api.anthropic.com/v1/organizations/workspaces/$WORKSPACE_ID/service_accounts \
    -H 'anthropic-version: 2026-10-21' \
    -H "Authorization: Bearer $ANTHROPIC_API_KEY"
```

### Response (200)

```json
{
  "data": [
    {
      "created_by_actor_id": "created_by_actor_id",
      "implicit": true,
      "service_account_id": "service_account_id",
      "type": "service_account_workspace_member",
      "workspace_id": "workspace_id",
      "workspace_role": "workspace_admin"
    }
  ],
  "next_page": "next_page"
}
```