---
title: List Service Accounts
url: https://platform.claude.com/docs/en/api/organization/service_accounts/list
---

# List Service Accounts

**GET** `/v1/organizations/service_accounts`

**Requires an OAuth access token with the `org:admin` scope**, obtained from `ant auth login --scope org:admin` or a workload identity federation (WIF) rule; Admin API keys are not accepted. See [Manage WIF with the Admin API](https://platform.claude.com/docs/en/manage-claude/wif-admin-api?sdk=http).

List service accounts in the caller's organization.

Results are ordered by creation time, newest first. To paginate, set the page
size with `limit` and pass each response's `next_page` cursor as the `page`
parameter of the next request. Set `include_archived=true` to include
archived service accounts.
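
A minimal sketch of that pagination loop, assuming `curl` and `jq` are installed. The function name `list_all_service_accounts` and the variable `OAUTH_ACCESS_TOKEN` (an OAuth access token with the `org:admin` scope) are hypothetical, and the `anthropic-version` value is the one used in this page's example request.

```bash
# Hypothetical helper: prints every service account as one compact JSON object per line.
# Assumption: OAUTH_ACCESS_TOKEN (hypothetical name) holds an org:admin OAuth token.
list_all_service_accounts() {
  local page="" response=""
  while :; do
    # Request the largest allowed page; send `page` only once a cursor exists.
    set -- --data-urlencode "limit=100"
    if [ -n "$page" ]; then
      set -- "$@" --data-urlencode "page=$page"
    fi

    # -G puts the --data-urlencode values in the query string of a GET request.
    response=$(curl -sS --fail -G https://api.anthropic.com/v1/organizations/service_accounts \
      -H 'anthropic-version: 2026-10-21' \
      -H "Authorization: Bearer $OAUTH_ACCESS_TOKEN" \
      "$@") || return 1

    printf '%s\n' "$response" | jq -c '.data[]'

    # A null `next_page` becomes an empty string, which ends the loop.
    page=$(printf '%s\n' "$response" | jq -r '.next_page // empty')
    [ -n "$page" ] || break
  done
}
```

The loop stops on a null `next_page` rather than on a short page, because the cursor is the documented signal that no results remain.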

## Query parameters

- `include_archived: optional boolean`

  Whether to include archived service accounts in the results.

  default: false

- `limit: optional number`

  Number of results per page.

  default: 20, minimum: 1, maximum: 100

- `page: optional string`

  Opaque cursor from a previous response's `next_page`.
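
One way to combine these three parameters in a single-page request is sketched here. The function name `list_service_accounts_page`, its positional arguments, and the variable `OAUTH_ACCESS_TOKEN` are hypothetical; the defaults and the 1 to 100 range come from the list above, and checking the range client-side is an optional convenience.

```bash
# Hypothetical helper: list_service_accounts_page [limit] [include_archived] [page]
# Assumption: OAUTH_ACCESS_TOKEN (hypothetical name) holds an org:admin OAuth token.
list_service_accounts_page() {
  local limit="${1:-20}"
  local include_archived="${2:-false}"
  local page="${3:-}"

  # Reject non-numeric or out-of-range limits before sending the request.
  case "$limit" in
    *[!0-9]*) echo "limit must be an integer" >&2; return 2 ;;
  esac
  if [ "$limit" -lt 1 ] || [ "$limit" -gt 100 ]; then
    echo "limit must be between 1 and 100" >&2
    return 2
  fi

  set -- --data-urlencode "limit=$limit" \
         --data-urlencode "include_archived=$include_archived"
  # Omit `page` on the first request; URL-encode the cursor otherwise.
  if [ -n "$page" ]; then
    set -- "$@" --data-urlencode "page=$page"
  fi

  curl -sS --fail -G https://api.anthropic.com/v1/organizations/service_accounts \
    -H 'anthropic-version: 2026-10-21' \
    -H "Authorization: Bearer $OAUTH_ACCESS_TOKEN" \
    "$@"
}
```

For example, `list_service_accounts_page 50 true` requests a first page of 50 with archived accounts included. Because the cursor is opaque, the sketch URL-encodes it instead of assuming it is URL-safe.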

## Headers

- `"anthropic-version": optional string`

  The version of the Claude API you want to use.

  Read more in [versioning and version history](https://platform.claude.com/docs/en/api/versioning?sdk=http).

## Returns

- `data: array of ServiceAccount`

  - `type: "service_account"`

    default: service_account

  - `id: string`

    Tagged ID of the service account.

  - `archived_at: string or null`

    When this service account was archived, or null if it is not archived.

    format: date-time

  - `archived_by_actor_id: string or null`

    Tagged ID (`user_`/`svac_`) of the actor that archived this service account.

  - `created_at: string`

    When this service account was created.

    format: date-time

  - `created_by_actor_id: string or null`

    Tagged ID (`user_`/`svac_`) of the actor that created this service account.

  - `description: string or null`

    Optional free-text description.

  - `name: string`

    Admin-chosen slug identifier.

  - `organization_role: "admin" or "developer"`

    Org-level role. A token with `org:admin` scope can do only what the service account's roles allow. Rules granting `org:admin` are managed in the Console.

    - `"admin"`

    - `"developer"`

  - `updated_at: string`

    When this service account was last updated.

    format: date-time

  - `updated_by_actor_id: string or null`

    Tagged ID (`user_`/`svac_`) of the actor that last updated this service account.

- `next_page: string or null`

  Opaque cursor for the next page, or null if there are no more results. Pass it as the `page` query parameter.
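
The response has no separate status field, so archived state can be read from `archived_at`. A minimal sketch, assuming `jq` is installed; the function name `summarize_service_accounts` and the `active`/`archived` labels are hypothetical and not part of the API.

```bash
# Hypothetical helper: reads one response body on stdin and prints a
# tab-separated line (id, name, role, status) per service account.
summarize_service_accounts() {
  # The "active"/"archived" labels are illustrative, derived from archived_at.
  jq -r '.data[]
    | [.id, .name, .organization_role,
       (if .archived_at == null then "active" else "archived" end)]
    | @tsv'
}
```

Pipe a response body into it, for example `summarize_service_accounts < response.json` with a hypothetical saved file. Archived rows appear only when the request set `include_archived=true`.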

## Example

```bash
curl https://api.anthropic.com/v1/organizations/service_accounts \
    -H 'anthropic-version: 2026-10-21' \
    -H "Authorization: Bearer $ANTHROPIC_API_KEY"
```

### Response (200)

```json
{
  "data": [
    {
      "id": "svac_01SDCCSbTxrXDpWc1phhtcfK",
      "archived_at": "2019-12-27T18:11:19.117Z",
      "archived_by_actor_id": "archived_by_actor_id",
      "created_at": "2024-10-30T23:58:27.427722Z",
      "created_by_actor_id": "created_by_actor_id",
      "description": "description",
      "name": "ci-deploy-bot",
      "organization_role": "admin",
      "type": "service_account",
      "updated_at": "2024-10-30T23:58:27.427722Z",
      "updated_by_actor_id": "updated_by_actor_id"
    }
  ],
  "next_page": "next_page"
}
```