---
title: List Spend Limit Increase Requests
url: https://platform.claude.com/docs/en/api/organization/spend_limits/increase_requests/list
---

# List Spend Limit Increase Requests

**GET** `/v1/organizations/spend_limit_increase_requests`

List spend limit increase requests, most recent first.

Pending requests include a live `spend_summary` for the requester.
Requests whose requester is no longer a member are excluded.

## Query parameters

- `"actor_ids[]": optional array of string`

  Filter by requester, as `user_...` tagged IDs.

- `limit: optional number`

  Maximum number of requests to return per page.

  default: 20, minimum: 1, maximum: 1000

- `page: optional string`

  Opaque cursor from a previous response's `next_page`.

- `"status[]": optional array of SpendLimitIncreaseRequestStatus`

  Filter by status. Omit to return all.

  - `"approved"`

  - `"denied"`

  - `"pending"`
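
The parameters above can be combined into one request URL. This is a minimal sketch, assuming array parameters are sent by repeating the key once per value; `build_list_url` is a hypothetical helper, not part of the API.

```bash
# Hypothetical helper: build_list_url LIMIT STATUS [ACTOR_ID...]
# Assumption: array parameters repeat the key once per value.
build_list_url() {
  local limit="$1" status_filter="$2" actor_id
  shift 2

  # The documented range for limit is 1 to 1000.
  if [ "$limit" -lt 1 ] || [ "$limit" -gt 1000 ]; then
    echo "limit must be between 1 and 1000" >&2
    return 1
  fi

  # %5B%5D is the percent-encoded form of [].
  local url="https://api.anthropic.com/v1/organizations/spend_limit_increase_requests"
  url="${url}?limit=${limit}&status%5B%5D=${status_filter}"

  # Append one actor_ids[] entry per remaining argument.
  for actor_id in "$@"; do
    url="${url}&actor_ids%5B%5D=${actor_id}"
  done

  printf '%s\n' "$url"
}

# Up to 50 pending requests from a single requester.
build_list_url 50 pending user_01WxYzAbCdEfGhJkMnPqRsTu
```

Encoding the brackets keeps curl from treating `[` and `]` in the URL as a glob pattern.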

## Headers

- `"anthropic-version": optional string`

  The version of the Claude API you want to use.

  Read more about [versioning and our version history](https://platform.claude.com/docs/en/api/versioning?sdk=http).

## Returns

- `data: array of SpendLimitIncreaseRequest`

  - `type: "spend_limit_increase_request"`

    default: spend_limit_increase_request

  - `id: string`

  - `actor: SpendLimitIncreaseRequestActor`

    Who submitted the increase request.

    - `SpendLimitUserActor object`

      A user within the organization. `name` and `email_address` are
      null when the underlying account is unavailable or has been deleted;
      `deleted` is true only for deleted accounts.

      - `type: "user_actor"`

        Actor type. Always `user_actor`.

        default: user_actor

      - `deleted: boolean`

        True only when the underlying account has been deleted.

        default: false

      - `email_address: string or null`

        The user's email address. Null when the account is unavailable or has been deleted.

      - `name: string or null`

        The user's current display name. Null when the account is unavailable, has been deleted, or has no name set.

      - `user_id: string`

        Tagged ID of the user.

    - `SpendLimitScopedAPIKeyActor object`

      A scoped Admin API key acting on behalf of the organization.

      - `type: "scoped_api_key_actor"`

        default: scoped_api_key_actor

      - `scoped_api_key_id: string`

  - `created_at: string`

    format: date-time

  - `period: SpendLimitPeriod`

    - `"daily"`

    - `"monthly"`

    - `"weekly"`

  - `resolution: SpendLimitIncreaseRequestResolution or null`

    How the request was resolved, or `null` while it is pending.

    - `SpendLimitIncreaseRequestDecisionResolution object`

      The request was resolved in some way other than automatic approval: an
      approve or deny call to this API, an admin's action in claude.ai, or an
      action by Anthropic.

      - `type: "decision"`

        Always `decision` for this variant.

        default: decision

    - `SpendLimitIncreaseRequestAutoApprovalResolution object`

      The request was approved automatically under the organization's
      auto-approval setting. The member's per-user limit for the request's
      `period` was raised by a fixed amount for the rest of that period. While
      the raise is in place, that limit's `auto_raise` field says when it
      expires.

      - `type: "auto_approval"`

        Always `auto_approval` for this variant.

        default: auto_approval

      - `amount: string`

        The per-user limit the approval set, as a non-negative integer decimal string in the minor unit of `currency`.

      - `currency: string`

        ISO 4217 code of the currency of `amount` and `increase_amount`.

      - `increase_amount: string`

        The amount the approval added to the limit that stopped the member, as a non-negative integer decimal string in the minor unit of `currency`.

  - `resolved_at: string or null`

    format: date-time

  - `resolved_by: SpendLimitIncreaseRequestResolvedBy or null`

    Who approved or denied the increase request.

    - `SpendLimitUserActor object`

      A user within the organization. `name` and `email_address` are
      null when the underlying account is unavailable or has been deleted;
      `deleted` is true only for deleted accounts.

    - `SpendLimitScopedAPIKeyActor object`

      A scoped Admin API key acting on behalf of the organization.

  - `spend_summary: SpendSummary or null`

    Per-member effective-limit report row (`GET /spend_limits/effective`).

    - `actor: SpendLimitUserActor or SpendLimitScopedAPIKeyActor`

      - `SpendLimitUserActor object`

        A user within the organization. `name` and `email_address` are
        null when the underlying account is unavailable or has been deleted;
        `deleted` is true only for deleted accounts.

      - `SpendLimitScopedAPIKeyActor object`

        A scoped Admin API key acting on behalf of the organization.

    - `amount: string or null`

      Effective limit amount as a non-negative integer decimal string in the minor unit of `currency` (cents for USD). `null` means no limit applies for this row's `period`. Each period resolves independently, so another period may still cap this member.

    - `auto_raise: SpendLimitAutoRaise or null`

      The `auto_raise` of the limit that `spend_limit_id` identifies: `null` unless `source` is the member's own per-user limit (type `user`) and that limit has an automatic raise.

      - `expires_at: string`

        RFC 3339 datetime at which the raise expires: the start of the limit's next period. The limit keeps the raised amount until Anthropic reverts it some time later, so this timestamp can be in the past.

        format: date-time

      - `reverts_to: SpendLimitAutoRaiseRevertsTo`

        What the revert does: restore the member's earlier per-user amount, or remove this limit so an inherited one applies again.

        - `SpendLimitAutoRaiseRevertsToAmount object`

          The member had a per-user limit before the raise. The revert restores
          this amount.

          - `type: "amount"`

            Always `amount` for this variant.

            default: amount

          - `amount: string`

            The per-user limit the member had before the raise, as a non-negative integer decimal string in the minor unit of the limit's `currency`.

        - `SpendLimitAutoRaiseRevertsToInherited object`

          The member had no per-user limit for this period before the raise. The
          revert removes this limit, and any inherited limit applies again.

          - `type: "inherited"`

            Always `inherited` for this variant.

            default: inherited

      - `spend_limit_increase_request_id: string`

        Tagged ID (`slir_...`) of the spend limit increase request whose automatic approval set this limit.

    - `currency: string`

      ISO 4217 code of the organization's billing currency; the unit for `amount` and `period_to_date_spend`.

    - `period: SpendLimitPeriod`

      Period this row's effective limit and spend are reported for.

    - `period_to_date_spend: string`

      The member's spend so far in the current period, as a non-negative decimal string in the minor unit of `currency` (cents for USD). May carry fractional minor units up to three decimal places (e.g. `"12050.5"`), because metered usage is not rounded to whole cents. Reads as `"0"` when the spend reading is temporarily unavailable.

    - `scope: SpendLimitUserScope or SpendLimitSeatTierScope or SpendLimitRBACGroupScope or 4 more`

      - `SpendLimitUserScope object`

        Scope selecting a single member of the organization.

        - `type: "user"`

          Scope type. Always `user` for this scope.

          default: user

        - `user_id: string`

          Tagged ID of the member the spend limit applies to.

      - `SpendLimitSeatTierScope object`

        - `type: "seat_tier"`

          default: seat_tier

        - `seat_tier: string`

      - `SpendLimitRBACGroupScope object`

        - `type: "rbac_group"`

          default: rbac_group

        - `rbac_group_id: string`

      - `SpendLimitOrganizationServiceScope object`

        - `type: "organization_service"`

          default: organization_service

        - `service: string`

      - `SpendLimitOrganizationScope object`

        - `type: "organization"`

          default: organization

      - `SpendLimitWorkspaceScope object`

        Scope selecting one workspace of a Claude Console organization.

        - `type: "workspace"`

          Scope type. Always `workspace` for this scope.

          default: workspace

        - `workspace_id: string`

          Tagged ID of the workspace the spend limit applies to.

      - `SpendLimitUsageTierScope object`

        Scope of the monthly spend cap Anthropic sets for a Claude Console
        organization from its usage tier, or a higher cap Anthropic granted the
        organization. Read-only; its `created_at` and `updated_at` are the
        organization's creation time, so `amount` can change while `updated_at` stays
        the same.

        - `type: "usage_tier"`

          Scope type. Always `usage_tier` for this scope.

          default: usage_tier

    - `source: SpendLimitUserScope or SpendLimitSeatTierScope or SpendLimitRBACGroupScope or 4 more`

      - `SpendLimitUserScope object`

        Scope selecting a single member of the organization.

      - `SpendLimitSeatTierScope object`

      - `SpendLimitRBACGroupScope object`

      - `SpendLimitOrganizationServiceScope object`

      - `SpendLimitOrganizationScope object`

      - `SpendLimitWorkspaceScope object`

        Scope selecting one workspace of a Claude Console organization.

      - `SpendLimitUsageTierScope object`

        Scope of the monthly spend cap Anthropic sets for a Claude Console
        organization from its usage tier, or a higher cap Anthropic granted the
        organization. Read-only; its `created_at` and `updated_at` are the
        organization's creation time, so `amount` can change while `updated_at` stays
        the same.

    - `spend_limit_id: string`

  - `status: SpendLimitIncreaseRequestStatus`

    - `"approved"`

    - `"denied"`

    - `"pending"`

- `next_page: string or null`

  Opaque cursor. Pass it as the `page` query parameter to fetch the next page.
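
In `spend_summary`, `amount` is an integer string while `period_to_date_spend` can carry up to three decimal places. The sketch below shows one way to compare them without floating-point rounding. It assumes remaining headroom is simply `amount` minus `period_to_date_spend`; `to_milli` and `remaining_minor_units` are hypothetical helpers.

```bash
# Hypothetical helper: convert a minor-unit decimal string (up to three
# decimal places) into an integer count of thousandths of a minor unit.
to_milli() {
  local whole="${1%%.*}" frac=""
  case "$1" in
    *.*) frac="${1#*.}" ;;
  esac
  # Pad the fraction on the right and keep exactly three digits.
  frac=$(printf '%.3s' "${frac}000")
  # Prefixing 1 and subtracting 1000 stops "050" being read as octal.
  echo $(( whole * 1000 + 1$frac - 1000 ))
}

# Hypothetical helper: remaining_minor_units AMOUNT PERIOD_TO_DATE_SPEND
# Assumption: headroom = amount - period_to_date_spend, floored at zero.
remaining_minor_units() {
  if [ "$1" = "null" ]; then
    echo "no limit for this period"
    return 0
  fi
  local left=$(( $(to_milli "$1") - $(to_milli "$2") ))
  if [ "$left" -lt 0 ]; then
    left=0
  fi
  printf '%d.%03d\n' $(( left / 1000 )) $(( left % 1000 ))
}

remaining_minor_units 50000 12050.5   # prints 37949.500 (cents for USD)
```

Because `period_to_date_spend` reads as `"0"` when the spend reading is unavailable, a result equal to the full `amount` does not prove the member has spent nothing.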

## Example

```bash
curl https://api.anthropic.com/v1/organizations/spend_limit_increase_requests \
    -H 'anthropic-version: 2026-10-21' \
    -H "Authorization: Bearer $ANTHROPIC_API_KEY"
```
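
The call above returns a single page. The following is a minimal pagination sketch, assuming `jq` is installed and that a `null` `next_page` marks the last page; `list_all_pending` is a hypothetical helper.

```bash
# Hypothetical helper: print every pending request as one JSON object per line.
# Assumptions: jq is installed; next_page is null on the last page.
list_all_pending() {
  local page="" body
  while :; do
    # Rebuild the query arguments for each page (%5B%5D encodes []).
    set -- --data-urlencode 'status%5B%5D=pending' --data-urlencode 'limit=100'
    if [ -n "$page" ]; then
      set -- "$@" --data-urlencode "page=$page"
    fi

    # -G sends the data as a query string; -f fails on HTTP error responses.
    body=$(curl -sSf -G \
      https://api.anthropic.com/v1/organizations/spend_limit_increase_requests \
      -H 'anthropic-version: 2026-10-21' \
      -H "Authorization: Bearer $ANTHROPIC_API_KEY" \
      "$@") || return 1

    printf '%s' "$body" | jq -c '.data[]'

    # Yields an empty string when next_page is null, which ends the loop.
    page=$(printf '%s' "$body" | jq -r '.next_page // empty')
    [ -n "$page" ] || break
  done
}
```

Run `list_all_pending > pending.jsonl` to collect the results. The cursor is opaque, so the sketch passes it back unchanged and lets `--data-urlencode` escape it.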

### Response (200)

```json
{
  "data": [
    {
      "id": "id",
      "actor": {
        "deleted": true,
        "email_address": "email_address",
        "name": "name",
        "type": "user_actor",
        "user_id": "user_01WxYzAbCdEfGhJkMnPqRsTu"
      },
      "created_at": "2019-12-27T18:11:19.117Z",
      "period": "daily",
      "resolution": {
        "type": "decision"
      },
      "resolved_at": "2019-12-27T18:11:19.117Z",
      "resolved_by": {
        "deleted": true,
        "email_address": "email_address",
        "name": "name",
        "type": "user_actor",
        "user_id": "user_01WxYzAbCdEfGhJkMnPqRsTu"
      },
      "spend_summary": {
        "actor": {
          "deleted": true,
          "email_address": "email_address",
          "name": "name",
          "type": "user_actor",
          "user_id": "user_01WxYzAbCdEfGhJkMnPqRsTu"
        },
        "amount": "50000",
        "auto_raise": {
          "expires_at": "2019-12-27T18:11:19.117Z",
          "reverts_to": {
            "amount": "50000",
            "type": "amount"
          },
          "spend_limit_increase_request_id": "spend_limit_increase_request_id"
        },
        "currency": "USD",
        "period": "daily",
        "period_to_date_spend": "12050.5",
        "scope": {
          "type": "user",
          "user_id": "user_01WxYzAbCdEfGhJkMnPqRsTu"
        },
        "source": {
          "type": "user",
          "user_id": "user_01WxYzAbCdEfGhJkMnPqRsTu"
        },
        "spend_limit_id": "spend_limit_id"
      },
      "status": "approved",
      "type": "spend_limit_increase_request"
    }
  ],
  "next_page": "next_page"
}
```
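
`actor` and `resolution` are unions distinguished by their `type` field, and `resolution` is `null` while a request is pending. A minimal sketch of branching on those variants, assuming `jq` is installed; `summarize_requests` and its output labels are hypothetical.

```bash
# Hypothetical helper: read a list response on stdin and print one
# tab-separated row per request: id, status, requester, resolution.
# Assumption: jq is installed. The output labels are illustrative only.
summarize_requests() {
  jq -r '
    .data[]
    | [
        .id,
        .status,
        # name can be null, so fall back to the tagged user ID.
        (if .actor.type == "user_actor"
         then (.actor.name // .actor.user_id)
         else .actor.scoped_api_key_id
         end),
        # resolution is null while the request is pending.
        (if .resolution == null then "unresolved"
         elif .resolution.type == "auto_approval"
         then "auto +\(.resolution.increase_amount) \(.resolution.currency) minor units"
         else "decision"
         end)
      ]
    | @tsv
  '
}
```

Pipe a response body into it, for example `summarize_requests < response.json`, where `response.json` is a saved response.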