---
title: List Telemetry Destination Workspaces
url: https://platform.claude.com/docs/en/api/organization/telemetry_destinations/workspaces/list
---

# List Telemetry Destination Workspaces

**GET** `/v1/organizations/telemetry_destinations/{destination_id}/workspaces`

List the workspaces on a destination's workspace list, newest entry first.

The list includes archived workspaces. A destination whose `workspaces.type` is `all` has no workspace list, so the response's `data` array is empty.

To learn how to choose a destination's workspaces, see the [OpenTelemetry export guide](https://platform.claude.com/docs/en/manage-claude/opentelemetry/api?sdk=http#choose-workspaces-for-a-destination).

## Path parameters

- `destination_id: string`

  ID of the destination (`tdst_...`).

## Query parameters

- `limit: optional number`

  Number of entries to return per page, between 1 and 1,000. Defaults to 20.

  format: int32

- `page: optional string`

  Opaque cursor from a previous response's `next_page`. Omit it to get the first page.
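
The following is a minimal sketch of how the two query parameters might be passed with `curl`. The function name `list_workspaces_page` and its arguments are hypothetical, and the sketch assumes `ANTHROPIC_API_KEY` is set in the environment.

```bash
# Hypothetical helper: fetch one page of a destination's workspace list.
# Usage: list_workspaces_page DESTINATION_ID [LIMIT] [PAGE]
# Assumes ANTHROPIC_API_KEY is set in the environment.
list_workspaces_page() {
  local destination_id="$1"
  local limit="${2:-20}"  # 20 matches the documented default
  local page="${3:-}"     # empty means "first page"

  # Reuse the positional parameters to hold the query arguments for curl.
  set -- --data-urlencode "limit=$limit"
  if [ -n "$page" ]; then
    set -- "$@" --data-urlencode "page=$page"
  fi

  # -G appends the --data-urlencode values to the URL as a GET query string.
  # --fail makes curl exit with a nonzero status on HTTP errors (400 and above).
  curl -sS --fail -G \
    "https://api.anthropic.com/v1/organizations/telemetry_destinations/$destination_id/workspaces" \
    -H 'anthropic-version: 2026-10-21' \
    -H "Authorization: Bearer $ANTHROPIC_API_KEY" \
    "$@"
}
```

For example, `list_workspaces_page "$DESTINATION_ID" 100` requests the first 100 entries. Because the cursor is opaque, the sketch URL-encodes it instead of assuming it is safe to paste into a URL.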

## Headers

- `"anthropic-version": optional string`

  The version of the Claude API you want to use.

  Read more about [versioning and our version history](https://platform.claude.com/docs/en/api/versioning?sdk=http).

## Returns

- `data: array of TelemetryDestinationWorkspace`

  Entries on this page, newest first.

  - `type: "telemetry_destination_workspace"`

  - `created_at: string`

    Time the workspace was added to the list.

    format: date-time

  - `telemetry_destination_id: string`

    ID of the telemetry destination (`tdst_...`).

  - `workspace_id: string`

    ID of the workspace (`wrkspc_...`).

- `next_page: string or null`

  Cursor for the next page, to pass as the `page` query parameter. `null` on the last page.
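
One way to read the whole list is to feed each `next_page` value back in as `page` until it is `null`. The sketch below does that and prints every `workspace_id`. The function name `list_all_workspace_ids` is hypothetical, and the sketch assumes `jq` is installed and `ANTHROPIC_API_KEY` is set in the environment.

```bash
# Hypothetical helper: print the ID of every workspace on a destination's list.
# Usage: list_all_workspace_ids DESTINATION_ID
# Assumes jq is installed and ANTHROPIC_API_KEY is set in the environment.
list_all_workspace_ids() {
  local url="https://api.anthropic.com/v1/organizations/telemetry_destinations/$1/workspaces"
  local page=""
  local body=""

  while :; do
    # Request the largest documented page size; add the cursor after the first page.
    set -- --data-urlencode "limit=1000"
    if [ -n "$page" ]; then
      set -- "$@" --data-urlencode "page=$page"
    fi

    # -G sends the parameters as a GET query string; stop if the request fails.
    body=$(curl -sS --fail -G "$url" \
      -H 'anthropic-version: 2026-10-21' \
      -H "Authorization: Bearer $ANTHROPIC_API_KEY" \
      "$@") || return 1

    # Print one workspace ID per line (nothing if data is empty).
    printf '%s\n' "$body" | jq -r '.data[].workspace_id'

    # "// empty" turns a null next_page into no output, which ends the loop.
    page=$(printf '%s\n' "$body" | jq -r '.next_page // empty')
    [ -n "$page" ] || break
  done
}
```

Call it as `list_all_workspace_ids "$DESTINATION_ID"`. It prints nothing for a destination whose `workspaces.type` is `all`, because that destination has no list.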

## Example

```bash
curl "https://api.anthropic.com/v1/organizations/telemetry_destinations/$DESTINATION_ID/workspaces" \
    -H 'anthropic-version: 2026-10-21' \
    -H "Authorization: Bearer $ANTHROPIC_API_KEY"
```

### Response (200)

```json
{
  "data": [
    {
      "created_at": "2019-12-27T18:11:19.117Z",
      "telemetry_destination_id": "telemetry_destination_id",
      "type": "telemetry_destination_workspace",
      "workspace_id": "workspace_id"
    }
  ],
  "next_page": "next_page"
}
```

## Example (Claude Platform on AWS)

```bash
curl "https://aws-external-anthropic.$AWS_REGION.api.aws/v1/organizations/telemetry_destinations/$DESTINATION_ID/workspaces" \
    -H 'anthropic-version: 2026-10-21' \
    --aws-sigv4 "aws:amz:$AWS_REGION:aws-external-anthropic" \
    --user "$AWS_ACCESS_KEY_ID:$AWS_SECRET_ACCESS_KEY" \
    -H "x-amz-security-token: $AWS_SESSION_TOKEN" \
    -H "anthropic-workspace-id: $ANTHROPIC_AWS_WORKSPACE_ID"
```

## Example (Google Cloud, Anthropic managed)

```bash
curl "https://claude.googleapis.com/v1/projects/$ANTHROPIC_GOOGLE_CLOUD_PROJECT/locations/global/claudeOrganization/invoke/v1/organizations/telemetry_destinations/$DESTINATION_ID/workspaces" \
    -H 'anthropic-version: 2026-10-21' \
    -H "Authorization: Bearer $(gcloud auth application-default print-access-token)"
```