---
title: List Telemetry Destinations
url: https://platform.claude.com/docs/en/api/organization/telemetry_destinations/list
---

# List Telemetry Destinations

**GET** `/v1/organizations/telemetry_destinations`

List the organization's telemetry destinations, newest first. Optionally, return only the destinations that cover the given workspaces.

See the [OpenTelemetry export guide](https://platform.claude.com/docs/en/manage-claude/opentelemetry/api?sdk=http) to learn more about destinations.

## Query parameters

- `limit: optional number`

  Number of destinations to return per page, between 1 and 1,000. Defaults to 20.

  format: int32

- `page: optional string`

  Opaque cursor from a previous response's `next_page`. Leave it out to get the first page.

- `"workspace_ids[]": optional array of string`

  Return only the destinations that cover at least one of these workspaces (`wrkspc_...`).

  Send at most 100 IDs, as `workspace_ids[]`. A destination covers a workspace when its `workspaces.type` is `all`, when its `include` list has the workspace, or when its `exclude` list doesn't have it. Both enabled and disabled destinations can match. An ID that doesn't belong to one of the organization's workspaces doesn't match any destination, not even one whose type is `all`.
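
The `workspace_ids[]` matching rule can be sketched as a small shell function. This is an illustration of the rule as described on this page, not the server's code. The helpers `in_list` and `matches_filter`, the space-separated ID lists, and the IDs themselves are hypothetical.

```bash
# Hypothetical helper: succeed if the ID $2 is in the space-separated list $1.
in_list() {
  case " $1 " in
    *" $2 "*) return 0 ;;
    *) return 1 ;;
  esac
}

# Hypothetical helper: succeed if a destination covers at least one given ID.
# Usage: matches_filter TYPE DESTINATION_LIST ORG_WORKSPACES ID...
matches_filter() {
  local type="$1" list="$2" org="$3" id
  shift 3
  for id in "$@"; do
    # An ID outside the organization never matches, even when the type is "all".
    in_list "$org" "$id" || continue
    case "$type" in
      all) return 0 ;;
      include) if in_list "$list" "$id"; then return 0; fi ;;
      exclude) if ! in_list "$list" "$id"; then return 0; fi ;;
    esac
  done
  return 1
}

# Placeholder IDs: wrkspc_b is excluded, but wrkspc_a is still covered.
if matches_filter exclude "wrkspc_b" "wrkspc_a wrkspc_b" wrkspc_a wrkspc_b; then
  echo "match"  # prints "match"
fi
```

The function takes no state argument, because enabled and disabled destinations match the same way.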

## Headers

- `"anthropic-version": optional string`

  The version of the Claude API you want to use.

  Read more about [versioning and our version history](https://platform.claude.com/docs/en/api/versioning?sdk=http).

## Returns

- `data: array of TelemetryDestination`

  Destinations on this page, newest first.

  - `type: "telemetry_destination"`

  - `id: string`

    The unique ID of the destination (`tdst_...`).

  - `created_at: string`

    Time the destination was created.

    format: date-time

  - `delivery_health: TelemetryDestinationDeliveryHealth`

    The most recent delivery results for this destination.

    - `traces: TelemetryDestinationSignalDeliveryHealth`

      The most recent results of span deliveries to this destination.

      - `last_error: string or null`

        A message that describes the most recent failed delivery to the destination, or `null` if no delivery has failed yet.

        Examples are `temporary DNS failure`, `TLS failure`, `timeout`, `connection failure`, `invalid address`, `HTTP error (status 503)`, and `redirect (status 301)`. The message is `invalid address` both for a hostname that doesn't exist and for an address that isn't publicly routable. It never contains the endpoint's response body, a header value, a network address, or TLS details.

        `last_error` and `last_error_at` always change together. A later successful delivery doesn't clear them. If `last_success_at` is later than `last_error_at`, a delivery has succeeded since this failure.

        See the [OpenTelemetry export guide](https://platform.claude.com/docs/en/manage-claude/opentelemetry/api?sdk=http#delivery-errors) to learn the likely cause of each error.

      - `last_error_at: string or null`

        Time of the failure that `last_error` describes. Changes together with `last_error`. Null until a delivery first fails.

        format: date-time

      - `last_success_at: string or null`

        Time of the most recent successful delivery to the destination, or `null` if no delivery has succeeded yet.

        format: date-time

  - `display_name: string or null`

    Human-readable name for the destination. Null when none was set.

  - `endpoint_url: string`

    The base URL of the destination's OTLP/HTTP endpoint, exactly as registered.

    The API appends the per-signal path, such as `/v1/traces`, on delivery, unless `traces.endpoint_url` is set.

  - `header_names: array of string`

    Names of the registered request headers. Header values are write-only and are never returned.

  - `state: TelemetryDestinationState`

    Whether the destination receives deliveries.

    - `TelemetryDestinationStateEnabled object`

      The telemetry destination receives the spans of the workspaces that it covers.

      - `type: "enabled"`

    - `TelemetryDestinationStateDisabled object`

      The API doesn't deliver anything to the telemetry destination.

      Spans produced while it is disabled aren't delivered later.

      - `type: "disabled"`

      - `reason: TelemetryDestinationDisabledReason`

        Whether a caller or the API disabled the destination and, when the API did, why. Read-only.

        - `TelemetryDestinationDisabledReasonCaller object`

          A caller disabled the destination with an update that set `state` to `disabled`.

          - `type: "caller"`

        - `TelemetryDestinationDisabledReasonSustainedFailure object`

          The API disabled the destination because deliveries to it kept failing, with no successful delivery in between, for longer than a threshold. Anthropic configures that threshold, and it is not part of this contract. The reason is `invalid_address` instead when the most recent failure was caused by an invalid address.

          - `type: "sustained_failure"`

        - `TelemetryDestinationDisabledReasonInvalidAddress object`

          The API disabled the destination because deliveries to it failed for longer than the `sustained_failure` threshold, and the most recent failure was caused by an invalid address.

          An address is invalid when the DNS answer says that the endpoint's hostname doesn't exist or doesn't have an address, or when the address that the API would connect to isn't publicly routable or is reserved, for example a loopback, link-local, private-network, or cloud-metadata address. The API doesn't connect to such an address, and it retries the delivery a bounded number of times, as it does after a timeout. A DNS lookup that times out or returns a server failure counts as a temporary DNS failure, not an invalid address.

          - `type: "invalid_address"`

        - `TelemetryDestinationDisabledReasonRedirect object`

          The API disabled the destination because the endpoint answered a delivery with a 3xx status. Redirects are never followed, and one such answer disables the destination at once.

          - `type: "redirect"`

  - `traces: TelemetryDestinationTraces`

    The destination's settings for the traces it receives.

    - `content_mode: TelemetryDestinationContentMode`

      What the exported spans contain.

      - `"metadata_only"`

        The spans contain identifiers, timing, status, token counts, and similar metadata. They don't contain prompt text, completion text, or tool inputs and outputs.

      - `"content"`

        The spans contain the same metadata as `metadata_only`, plus message and tool content.

        An organization with a data-handling restriction, such as under HIPAA, can't choose this mode. The API exports only metadata for such an organization, even to a destination that already has `content`.

    - `enabled: boolean`

      Whether the destination receives traces. A destination whose `enabled` is false keeps its other settings.

    - `endpoint_url: string or null`

      The full URL that the API posts traces to, exactly as registered, or `null` if the destination doesn't have one.

      When it is `null`, the API posts traces to the destination's `endpoint_url` with `/v1/traces` appended.

    - `max_content_bytes: number or null`

      The most bytes of content that one exported span can contain, or `null` if only the API's maximum applies.

      Content means model prompts and responses, and tool inputs and outputs. The API shortens longer content to this size before it delivers the span. A destination whose `content_mode` is `metadata_only` keeps this value, and the limit applies once `content_mode` is `content`.

      format: int32

  - `updated_at: string`

    Time of the last change to the destination's configuration or state. Changes to `delivery_health` don't change `updated_at`.

    An update that sets a header value always changes `updated_at`, even when the value is the same as before. Adding or removing a single workspace on the destination's list doesn't change `updated_at`, but an update that changes the list does.

    format: date-time

  - `workspaces: TelemetryDestinationWorkspaces`

    Which of the organization's workspaces the destination covers.

    - `TelemetryDestinationWorkspacesAll object`

      The destination covers every workspace of the organization, including the default workspace, archived workspaces, and workspaces created later. It doesn't have a list.

      - `type: "all"`

    - `TelemetryDestinationWorkspacesInclude object`

      The destination covers the workspaces on its list, and no others.

      - `type: "include"`

    - `TelemetryDestinationWorkspacesExclude object`

      The destination covers every workspace of the organization except the workspaces on its list. A workspace created later is covered until it is added to the list.

      - `type: "exclude"`

- `next_page: string or null`

  Cursor for the next page. Null on the last page.
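
Two of these fields have to be read together with another field: the URL that traces are posted to, and the delivery health. A minimal sketch, assuming that a `null` field is passed as an empty string and that both timestamps are UTC in the same format, so they sort as plain strings. The function names, the status labels, and the example URL are hypothetical.

```bash
# Hypothetical helper: print the URL that traces are posted to.
# Usage: traces_url ENDPOINT_URL TRACES_ENDPOINT_URL
traces_url() {
  if [ -n "${2:-}" ]; then
    printf '%s\n' "$2"            # traces.endpoint_url is already a full URL
  else
    printf '%s/v1/traces\n' "$1"  # endpoint_url with /v1/traces appended
  fi
}

# Hypothetical helper: summarize delivery_health.traces with made-up labels.
# Usage: delivery_status LAST_ERROR_AT LAST_SUCCESS_AT
delivery_status() {
  local error_at="${1:-}" success_at="${2:-}"
  if [ -z "$error_at" ] && [ -z "$success_at" ]; then
    echo "no-deliveries"
  elif [ -z "$error_at" ]; then
    echo "healthy"
  elif [ -n "$success_at" ] && [ "$success_at" \> "$error_at" ]; then
    # Assumption: same-format UTC timestamps, so string order is time order.
    echo "recovered"
  else
    echo "failing"
  fi
}

traces_url "https://otel.example.com" ""  # prints "https://otel.example.com/v1/traces"
delivery_status "2019-12-27T18:11:19.117Z" "2019-12-27T18:20:00.000Z"  # prints "recovered"
```

The sketch compares timestamps instead of checking `last_error` alone, because a later success doesn't clear `last_error`.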

## Example

```bash
curl https://api.anthropic.com/v1/organizations/telemetry_destinations \
    -H 'anthropic-version: 2026-10-21' \
    -H "Authorization: Bearer $ANTHROPIC_API_KEY"
```
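
To filter by workspace, the same request can carry `workspace_ids[]` in the query string. A minimal sketch, assuming that the parameter is repeated once per ID. The function name `list_for_workspaces` is hypothetical.

```bash
# Hypothetical helper: list destinations that cover at least one given workspace.
# Usage: list_for_workspaces WORKSPACE_ID...
list_for_workspaces() {
  local count="$#" id
  if [ "$count" -lt 1 ] || [ "$count" -gt 100 ]; then
    echo "pass between 1 and 100 workspace IDs" >&2
    return 2
  fi

  # Assumption: one workspace_ids[]=ID pair per ID.
  # Append a curl option for each ID, then drop the original IDs.
  for id in "$@"; do
    set -- "$@" --data-urlencode "workspace_ids[]=$id"
  done
  shift "$count"

  # -G sends the data options in the query string of a GET request.
  curl -sS --fail -G https://api.anthropic.com/v1/organizations/telemetry_destinations \
      -H 'anthropic-version: 2026-10-21' \
      -H "Authorization: Bearer $ANTHROPIC_API_KEY" \
      "$@"
}
```

Call it with one or more of the organization's workspace IDs, for example `list_for_workspaces "$WORKSPACE_ID"`, where `WORKSPACE_ID` is a variable you set. It returns only the first page of results.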

### Response (200)

```json
{
  "data": [
    {
      "id": "id",
      "created_at": "2019-12-27T18:11:19.117Z",
      "delivery_health": {
        "traces": {
          "last_error": "last_error",
          "last_error_at": "2019-12-27T18:11:19.117Z",
          "last_success_at": "2019-12-27T18:11:19.117Z"
        }
      },
      "display_name": "display_name",
      "endpoint_url": "endpoint_url",
      "header_names": [
        "string"
      ],
      "state": {
        "type": "enabled"
      },
      "traces": {
        "content_mode": "metadata_only",
        "enabled": true,
        "endpoint_url": "endpoint_url",
        "max_content_bytes": 0
      },
      "type": "telemetry_destination",
      "updated_at": "2019-12-27T18:11:19.117Z",
      "workspaces": {
        "type": "all"
      }
    }
  ],
  "next_page": "next_page"
}
```
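
To read every page, send each response's `next_page` back as `page` until it is `null`. A minimal sketch, assuming that `jq` is installed. The function name `list_all_destinations` is hypothetical.

```bash
# Hypothetical helper: print every destination as one JSON object per line.
# Assumption: jq is available to parse the responses.
list_all_destinations() {
  local page="" body
  while :; do
    # Leave out the page parameter on the first request.
    if [ -n "$page" ]; then
      set -- --data-urlencode "page=$page"
    else
      set --
    fi

    body=$(curl -sS --fail -G https://api.anthropic.com/v1/organizations/telemetry_destinations \
        -H 'anthropic-version: 2026-10-21' \
        -H "Authorization: Bearer $ANTHROPIC_API_KEY" \
        -d limit=1000 "$@") || return 1

    printf '%s\n' "$body" | jq -c '.data[]' || return 1

    # "// empty" prints nothing when next_page is null, which ends the loop.
    page=$(printf '%s\n' "$body" | jq -r '.next_page // empty') || return 1
    [ -n "$page" ] || break
  done
}
```

The cursor is opaque, so the sketch URL-encodes it and passes it back unchanged. To see which destinations are disabled and why, pipe the output through `jq -r 'select(.state.type == "disabled") | "\(.id) \(.state.reason.type)"'`.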

## Example (Claude Platform on AWS)

```bash
curl https://aws-external-anthropic.$AWS_REGION.api.aws/v1/organizations/telemetry_destinations \
    -H 'anthropic-version: 2026-10-21' \
    --aws-sigv4 "aws:amz:$AWS_REGION:aws-external-anthropic" \
    --user "$AWS_ACCESS_KEY_ID:$AWS_SECRET_ACCESS_KEY" \
    -H "x-amz-security-token: $AWS_SESSION_TOKEN" \
    -H "anthropic-workspace-id: $ANTHROPIC_AWS_WORKSPACE_ID"
```

## Example (Google Cloud, Anthropic managed)

```bash
curl https://claude.googleapis.com/v1/projects/$ANTHROPIC_GOOGLE_CLOUD_PROJECT/locations/global/claudeOrganization/invoke/v1/organizations/telemetry_destinations \
    -H 'anthropic-version: 2026-10-21' \
    -H "Authorization: Bearer $(gcloud auth application-default print-access-token)"
```