---
title: List User Activity
url: https://platform.claude.com/docs/en/api/organization/analytics/users/list
---

# List User Activity

**GET** `/v1/organizations/analytics/users`

Get per-user activity for a given day or date range, with cursor-based pagination.

Returns activity metrics for each user in the organization, sorted by email
address by default. Use `group_by[]` for per-RBAC-group aggregates, or `filter[]` to
scope results to specific members, groups, or a chat project. Available
to organizations on a Claude Enterprise plan. Requires an API key with
the `read:analytics` scope.
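
A minimal sketch of the three request shapes described above: per-user rows, per-group rows, and filtered rows. The function names are hypothetical, and the sketch assumes `ANTHROPIC_API_KEY` holds a key with the `read:analytics` scope.

```bash
# Hypothetical helper: sends each name=value argument as a query parameter.
# Assumption: ANTHROPIC_API_KEY holds a key with the read:analytics scope.
list_user_activity() {
  # Replace each argument with a --data-urlencode pair so values are encoded.
  for param in "$@"; do
    set -- "$@" --data-urlencode "$param"
    shift
  done
  # -G puts the data in the query string; -g disables curl's [] URL globbing.
  curl -sS -g -G https://api.anthropic.com/v1/organizations/analytics/users \
    -H 'anthropic-version: 2026-10-21' \
    -H "Authorization: Bearer $ANTHROPIC_API_KEY" \
    "$@"
}

# Hypothetical wrapper: one row per user for a single UTC day.
users_for_day() { list_user_activity "date=$1"; }

# Hypothetical wrapper: one row per RBAC group for a single UTC day.
groups_for_day() { list_user_activity "date=$1" 'group_by[]=rbac_group_id'; }

# Hypothetical wrapper: rows for either of two users (same dimension, so OR).
two_users_for_day() {
  list_user_activity "date=$1" "filter[]=user_id:$2" "filter[]=user_id:$3"
}
```

For example, `groups_for_day 2026-02-01` requests the per-group rows for that day.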

## Query parameters

- `date: optional string`

  UTC date in YYYY-MM-DD format. The day to get user activity for; must be no earlier than 2026-01-01. Use either `date` or `starting_date`, not both. Data is typically available with a 1-day lag (varies by query; the error for a too-recent date names the latest available day) and may be revised by a few percent over the following days.

  format: date

- `ending_date: optional string`

  UTC date in YYYY-MM-DD format. End of the date range (exclusive); only valid with `starting_date`, and at most 366 days after it. Data is typically available with a 1-day lag (varies by query; the error for a too-recent date names the latest available day), so this can be at most today. When omitted, it defaults to today; that default is resolved once, when the first page is served, and reused for the rest of the pagination sequence.

  format: date

- `"filter[]": optional array of string`

  Filters as `dimension:value`, e.g. `filter[]=rbac_group_id:{id}`. Repeat the parameter to combine filters: values within one dimension are combined with OR, and different dimensions are combined with AND. Supported dimensions on this endpoint: `project_id`, `rbac_group_id`, `user_id`. An unsupported dimension returns 400. At most 100 entries.

  Value forms: `project_id` takes a tagged project id (`claude_proj_...`); `rbac_group_id` takes the tagged id (`rbac_group_...`, as emitted in responses and by the spend-limits API) or a bare group UUID, and matches users who held the group at any point during each covered UTC day (time-of-usage attribution); `user_id` takes a tagged user id (`user_...`), as emitted in responses.

  A `project_id` filter limits each member's row to their claude.ai chat activity in that project and cannot be combined with `group_by[]` or an `rbac_group_id` filter. On these rows, every count in `chat_cowork_unified_metrics.sessions` is 0, because sessions are not measured per project. On any day a member sent a chat message in Chat and Cowork unified, all of that member's project activity for the day is counted in `chat_cowork_unified_metrics.chat` instead of `chat_metrics`.

  maxItems: 100

- `"group_by[]": optional array of AnalyticsUserGroupBy`

  Dimensions to break results out by (e.g. `group_by[]=rbac_group_id`). Supported on this endpoint: `rbac_group_id`. Rows are already per-member, so the one supported grouping aggregates them per RBAC group instead. Grouped rows carry the requested dimension values as additional fields and paginate like ungrouped responses via `next_page`; an unsupported dimension returns 400. `rbac_group_id` attributes a user to every group they held at any point during each covered UTC day, so grouped rows are not an exclusive partition and can sum above org-level totals. At most 100 entries.

  maxItems: 100

- `limit: optional number`

  Number of results per page (1-1000, default 100).

  minimum: 1, maximum: 1000

- `order: optional AnalyticsOrder`

  Sort direction: `asc` or `desc`. Applies to `order_by`, or to the endpoint's default sort field when `order_by` is omitted. Defaults to `asc` for the default sort field and to `desc` when `order_by` names a metric (a top-N ranking).

  - `"asc"`

  - `"desc"`

- `order_by: optional string`

  Sort field. Supported on this endpoint: `email_address`, `chat_cowork_unified_metrics.chat.message_count`, `chat_cowork_unified_metrics.sessions.action_count`, `chat_cowork_unified_metrics.sessions.artifacts_created_count`, `chat_cowork_unified_metrics.sessions.file_edit_count`, `chat_cowork_unified_metrics.sessions.message_count`, `chat_metrics.distinct_skills_used_count`, `chat_metrics.message_count`, `claude_code_metrics.core_metrics.artifacts_created_count`, `claude_code_metrics.core_metrics.commit_count`, `claude_code_metrics.core_metrics.distinct_session_count`, `claude_code_metrics.core_metrics.lines_of_code.added_count`, `claude_code_metrics.core_metrics.lines_of_code.removed_count`, `claude_code_metrics.core_metrics.pull_request_count`, `cowork_metrics.action_count`, `cowork_metrics.artifacts_created_count`, `cowork_metrics.distinct_connectors_used_count`, `cowork_metrics.distinct_plugins_used_count`, `cowork_metrics.distinct_session_count`, `cowork_metrics.file_edit_count`, `cowork_metrics.message_count`, `design_metrics.distinct_projects_used_count`, `design_metrics.distinct_session_count`, `design_metrics.message_count`, `last_activity_date`, `office_metrics.excel.distinct_session_count`, `office_metrics.excel.message_count`, `office_metrics.outlook.distinct_session_count`, `office_metrics.outlook.message_count`, `office_metrics.powerpoint.distinct_session_count`, `office_metrics.powerpoint.message_count`, `office_metrics.word.distinct_session_count`, `office_metrics.word.message_count`, `web_search_count`. An unsupported value returns 400.

  The default is `email_address`. If the request also has `group_by[]`, sending `order_by=email_address`, or sending `order` without `order_by`, returns 400. `last_activity_date` can be used only with `starting_date`. The `chat_cowork_unified_metrics` values can be used only where Chat and Cowork unified is available. With a `project_id` filter, the only metrics supported are `chat_metrics.message_count`, `chat_cowork_unified_metrics.chat.message_count`, and `last_activity_date`.

- `page: optional string`

  Opaque cursor from a previous response's `next_page` field.

- `starting_date: optional string`

  UTC date in YYYY-MM-DD format. Start of a date range (inclusive); must be no earlier than 2026-01-01. Use either `date` or `starting_date`, not both.

  Enables rollup mode, which returns one row per entity aggregated over the whole range. Addable counters are summed across days, and a distinct count is never summed where summing could double-count. A distinct count's range value is one of: recomputed exactly over the window; approximate, with typical error under 2%; null; or, for the creation-event counts (whose per-day values cannot overlap), a per-day sum that is itself exact. Each field's own description says which applies.

  Data is typically available with a 1-day lag (varies by query; the error for a too-recent date names the latest available day) and may be revised by a few percent over the following days.

  format: date
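
Several of the parameters above restrict one another. The following is a minimal sketch of a client-side check for those combinations before sending a request. The function names and messages are hypothetical, dates are assumed to be valid `YYYY-MM-DD` strings, and only some of the documented rules are covered.

```bash
# Hypothetical helper: converts YYYY-MM-DD to a day number for subtraction.
# Assumption: the input is a valid Gregorian date.
day_number() {
  local y m d rest
  y=${1%%-*}; rest=${1#*-}; m=${rest%-*}; d=${rest#*-}
  m=${m#0}; d=${d#0}  # drop leading zeros so 08 and 09 are not read as octal
  # Start the year in March so a leap day falls at the end of the year.
  if [ "$m" -le 2 ]; then y=$((y - 1)); m=$((m + 12)); fi
  echo $((365 * y + y / 4 - y / 100 + y / 400 + (153 * (m - 3) + 2) / 5 + d))
}

# Hypothetical helper: prints "ok", or prints the first problem and returns 1.
check_params() {
  local day='' start='' end='' grouped='' project='' group_filter=''
  local order='' order_by='' param
  for param in "$@"; do
    case $param in
      date=*) day=${param#*=} ;;
      starting_date=*) start=${param#*=} ;;
      ending_date=*) end=${param#*=} ;;
      'group_by[]='*) grouped=1 ;;
      'filter[]=project_id:'*) project=1 ;;
      'filter[]=rbac_group_id:'*) group_filter=1 ;;
      order=*) order=1 ;;
      order_by=*) order_by=${param#*=} ;;
    esac
  done

  if [ -n "$day" ] && [ -n "$start" ]; then
    echo 'use date or starting_date, not both'
  elif [ -n "$end" ] && [ -z "$start" ]; then
    echo 'ending_date requires starting_date'
  elif [ -n "$end" ] &&
    [ $(( $(day_number "$end") - $(day_number "$start") )) -gt 366 ]; then
    echo 'range is longer than 366 days'
  elif [ -n "$project" ] && [ -n "$grouped$group_filter" ]; then
    echo 'project_id cannot be combined with grouping or a group filter'
  elif [ -n "$grouped" ] && [ "$order_by" = email_address ]; then
    echo 'grouped rows cannot be sorted by email_address'
  elif [ -n "$grouped" ] && [ -n "$order" ] && [ -z "$order_by" ]; then
    echo 'grouped rows need order_by when order is set'
  elif [ "$order_by" = last_activity_date ] && [ -z "$start" ]; then
    echo 'last_activity_date requires starting_date'
  else
    echo ok
    return 0
  fi
  return 1
}

check_params date=2026-02-01 'group_by[]=rbac_group_id'  # prints: ok
```

The server remains the source of truth: this sketch does not check data availability, supported `order_by` values, or the range length when `ending_date` is omitted.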

## Headers

- `"anthropic-version": optional string`

  The version of the Claude API you want to use.

  Read more about versioning and our version history [here](https://platform.claude.com/docs/en/api/versioning?sdk=http).

## Returns

- `data: array of AnalyticsUserActivity`

  - `chat_metrics: AnalyticsChatMetrics`

    Claude.ai activity metrics for a single user on a given day.

    - `connectors_used_count: number`

      Number of MCP connector invocations.

    - `distinct_artifacts_created_count: number`

      Number of distinct artifacts created. Exact in date-range mode: a creation belongs to exactly one day, so the per-day counts never overlap and their sum over the window is the exact count of distinct creations in it.

    - `distinct_connectors_used_count: number or null`

      Distinct claude.ai connectors this user used. Excludes calls whose connector could not be identified and all calls from organizations with zero data retention. Approximate (typical error <2%) in date-range mode. Null on aggregated rows where a distinct count cannot be computed.

    - `distinct_conversation_count: number or null`

      Number of distinct conversations the user participated in. Approximate (typical error <2%) in date-range mode. Null on aggregated rows where a distinct count cannot be computed.

    - `distinct_files_uploaded_count: number or null`

      Number of distinct files linked to the user. This includes files they upload and images Claude's tools return while Claude works, but usually not files Claude delivers to them in Chat. An image or PDF uploaded to a chat while the code execution and file creation feature is on often counts as two files. Long text pasted into Chat usually counts as one file. Approximate (typical error <2%) in date-range mode. Null on aggregated rows where a distinct count cannot be computed.

    - `distinct_projects_created_count: number`

      Number of distinct projects created. Exact in date-range mode: a creation belongs to exactly one day, so the per-day counts never overlap and their sum over the window is the exact count of distinct creations in it.

    - `distinct_projects_used_count: number or null`

      Number of distinct projects used. Approximate (typical error <2%) in date-range mode. Null on aggregated rows where a distinct count cannot be computed.

    - `distinct_shared_artifacts_viewed_count: number or null`

      Number of distinct shared artifacts the user viewed. Approximate (typical error <2%) in date-range mode. Null on aggregated rows where a distinct count cannot be computed.

    - `distinct_skills_used_count: number or null`

      Number of distinct skills used. Approximate (typical error <2%) in date-range mode. Null on aggregated rows where a distinct count cannot be computed.

    - `message_count: number`

      Number of messages sent

    - `shared_conversations_viewed_count: number`

      Number of times the user opened a shared conversation in a project

    - `thinking_message_count: number`

      Number of messages that used extended thinking

  - `claude_apps_tagged_request_count: number or null`

    Number of the user's requests to Claude models that ran under a tag, across all products. A request in a project counts if the project has a tag. Any other request counts if its chat or session has one. A recent day's count can still grow. Null if tags aren't available to the organization, the date range is over 31 days, rows are grouped, the request filters by `rbac_group_id` or `project_id`, or the counts can't be read.

  - `claude_code_metrics: AnalyticsClaudeCodeMetrics`

    Claude Code activity metrics for a single user on a given day.

    - `core_metrics: AnalyticsCoreCodeMetrics`

      Core Claude Code activity metrics for a single user on a given day.

      - `artifacts_created_count: number`

        Number of artifacts created in Claude Code sessions: an artifact counts once, on the day a session first saves it. Counted from 2026-08-17; 0 on earlier days. Exact in date-range mode: a creation belongs to exactly one day, so the per-day counts never overlap and their sum over the window is the exact count of distinct creations in it.

      - `commit_count: number`

        Number of commits made via Claude Code

      - `distinct_session_count: number or null`

        Number of distinct Claude Code sessions. On aggregated rows and in date-range mode, this is the sum of per-day distinct counts. A session almost never spans more than one UTC day, so in practice the sum is the true distinct count.

      - `lines_of_code: AnalyticsLinesOfCode`

        Lines of code added and removed via Claude Code.

        - `added_count: number`

          Lines of code added

        - `removed_count: number`

          Lines of code removed

      - `pull_request_count: number`

        Number of pull requests created via Claude Code

    - `tool_actions: AnalyticsToolActions`

      Per-tool accepted/rejected counts for Claude Code file modification tools.

      - `edit_tool: AnalyticsToolActionCounts`

        Accepted/rejected counts for a single Claude Code tool type.

        - `accepted_count: number`

          Number of tool proposals accepted

        - `rejected_count: number`

          Number of tool proposals rejected

      - `multi_edit_tool: AnalyticsToolActionCounts`

        Accepted/rejected counts for a single Claude Code tool type.

      - `notebook_edit_tool: AnalyticsToolActionCounts`

        Accepted/rejected counts for a single Claude Code tool type.

      - `write_tool: AnalyticsToolActionCounts`

        Accepted/rejected counts for a single Claude Code tool type.

  - `connector_file_download_count: number or null`

    Number of completed connector file downloads by the user, into any product. File content that a connector takes or returns inside a tool call does not count, which excludes the Google Drive, Gmail, and Microsoft 365 connectors. A transfer on a day when the user had no other activity is not reported. Null when the organization has a customer-managed encryption key, when the row is filtered by project, when no covered day was measured, or when the value cannot be read for the request. Counted from 2026-12-14; a date range that starts earlier covers only the days since.

  - `connector_file_upload_count: number or null`

    Number of completed connector file uploads by the user, from any product. File content that a connector takes or returns inside a tool call does not count, which excludes the Google Drive, Gmail, and Microsoft 365 connectors. A transfer on a day when the user had no other activity is not reported. Null when the organization has a customer-managed encryption key, when the row is filtered by project, when no covered day was measured, or when the value cannot be read for the request. Counted from 2026-12-14; a date range that starts earlier covers only the days since.

  - `cowork_metrics: AnalyticsCoworkMetrics`

    Cowork activity metrics for a single user on a given day.

    - `action_count: number`

      Number of tool actions completed in Cowork sessions

    - `artifacts_created_count: number`

      Number of artifacts created in Cowork sessions: an artifact counts once, on the day a session first saves it. Counted from 2026-08-17; 0 on earlier days. Exact in date-range mode: a creation belongs to exactly one day, so the per-day counts never overlap and their sum over the window is the exact count of distinct creations in it.

    - `connectors_used_count: number`

      Total number of connector invocations in Cowork sessions

    - `dispatch_turn_count: number`

      Number of Dispatch (background agent) turns completed

    - `distinct_connectors_used_count: number or null`

      Number of distinct connectors used in Cowork sessions. Approximate (typical error <2%) in date-range mode. Null on aggregated rows where a distinct count cannot be computed.

    - `distinct_plugins_used_count: number or null`

      Number of distinct plugins used in Cowork sessions. Null while Cowork plugin-use metrics are not enabled for this organization. Approximate (typical error <2%) in date-range mode. Null on aggregated rows where a distinct count cannot be computed.

    - `distinct_session_count: number or null`

      Number of distinct Cowork sessions. Approximate (typical error <2%) in date-range mode. Null on aggregated rows where a distinct count cannot be computed.

    - `distinct_skills_used_count: number or null`

      Number of distinct skills used in Cowork sessions. Approximate (typical error <2%) in date-range mode. Null on aggregated rows where a distinct count cannot be computed.

    - `edit_tool_count: number or null`

      Number of successful Edit tool calls in Cowork sessions. Null while the file-edit metrics are not enabled for this organization.

    - `file_edit_count: number or null`

      Number of successful file-edit tool calls (Edit, MultiEdit, Write, NotebookEdit) in Cowork sessions. Null, never 0, while the file-edit metrics are not enabled for this organization.

    - `message_count: number`

      Number of messages sent in Cowork sessions

    - `multi_edit_tool_count: number or null`

      Number of successful MultiEdit tool calls in Cowork sessions. Null while the file-edit metrics are not enabled for this organization.

    - `notebook_edit_tool_count: number or null`

      Number of successful NotebookEdit tool calls in Cowork sessions. Null while the file-edit metrics are not enabled for this organization.

    - `plugins_used_count: number or null`

      Total number of plugin invocations in Cowork sessions. Null while Cowork plugin-use metrics are not enabled for this organization.

    - `sessions_with_file_edits_count: number or null`

      Number of distinct Cowork sessions with at least one successful file-edit tool call. Null while the file-edit metrics are not enabled for this organization. Approximate (typical error <2%) in date-range mode. Null on aggregated rows where a distinct count cannot be computed.

    - `skills_used_count: number`

      Total number of skill invocations in Cowork sessions

    - `write_tool_count: number or null`

      Number of successful Write tool calls in Cowork sessions. Null while the file-edit metrics are not enabled for this organization.

  - `design_metrics: AnalyticsDesignMetrics`

    Claude Design activity metrics for a single user on a given day.

    - `distinct_projects_created_count: number`

      Number of distinct Claude Design projects created. Exact in date-range mode: a creation belongs to exactly one day, so the per-day counts never overlap and their sum over the window is the exact count of distinct creations in it.

    - `distinct_projects_used_count: number or null`

      Number of distinct Claude Design projects the user worked in. Approximate (typical error <2%) in date-range mode. Null on aggregated rows where a distinct count cannot be computed.

    - `distinct_session_count: number or null`

      Number of distinct Claude Design sessions. Approximate (typical error <2%) in date-range mode. Null on aggregated rows where a distinct count cannot be computed.

    - `message_count: number`

      Number of messages sent in Claude Design sessions

  - `distinct_user_count: number or null`

    Number of distinct active users represented by this row. Only set for grouped rollups (`group_by[]`); null for per-user rows. In date-range mode, recomputed as an exact distinct count of the group's active members over the requested window, never a sum of per-day values.

  - `office_metrics: AnalyticsOfficeMetrics`

    Office Agent activity metrics for a single user on a given day, broken out by Office product.

    - `excel: AnalyticsOfficeProductMetrics`

      Office Agent activity metrics for a single user on a given day within one Office product.

      - `connectors_used_count: number`

        Number of MCP connector invocations

      - `distinct_connectors_used_count: number or null`

        Number of distinct MCP connectors used. Approximate (typical error <2%) in date-range mode. Null on aggregated rows where a distinct count cannot be computed.

      - `distinct_session_count: number or null`

        Number of distinct Office Agent sessions. Approximate (typical error <2%) in date-range mode. Null on aggregated rows where a distinct count cannot be computed.

      - `distinct_skills_used_count: number or null`

        Number of distinct skills used. Approximate (typical error <2%) in date-range mode. Null on aggregated rows where a distinct count cannot be computed.

      - `message_count: number`

        Number of messages sent

      - `skills_used_count: number`

        Number of skill invocations

    - `outlook: AnalyticsOfficeProductMetrics`

      Office Agent activity metrics for a single user on a given day within one Office product.

    - `powerpoint: AnalyticsOfficeProductMetrics`

      Office Agent activity metrics for a single user on a given day within one Office product.

    - `word: AnalyticsOfficeProductMetrics`

      Office Agent activity metrics for a single user on a given day within one Office product.

  - `science_metrics: AnalyticsScienceMetrics`

    Claude Science activity metrics for a single user on a given day.

    - `delegation_count: number`

      Number of delegations (handoffs to a specialized agent) in Claude Science sessions

    - `distinct_session_count: number or null`

      Number of distinct Claude Science sessions. Approximate (typical error <2%) in date-range mode. Null on aggregated rows where a distinct count cannot be computed.

    - `message_count: number`

      Number of messages sent in Claude Science sessions

    - `remote_compute_job_count: number`

      Number of remote compute jobs launched from Claude Science sessions

    - `skills_used_count: number`

      Total number of skill invocations in Claude Science sessions

  - `user: AnalyticsUser or null`

    The user this row describes. Null on rows aggregated across users.

    - `type: "user"`

      Object type. Always `user`.

      default: user

    - `id: string`

      Tagged user identifier (e.g. `user_...`)

    - `email_address: string`

      Email address of the user

  - `web_search_count: number`

    Number of web searches performed

  - `chat_cowork_unified_metrics: optional AnalyticsChatCoworkUnifiedMetrics or null`

    Activity recorded while the member had Chat and Cowork unified (Cowork's features inside claude.ai chat) turned on, split into `chat` (chat activity) and `sessions` (Cowork activity). Omitted from the response where Chat and Cowork unified is not available.

    - `chat: AnalyticsChatCoworkUnifiedChatMetrics`

      Chat activity recorded while members had Chat and Cowork unified turned
      on.

      - `connectors_used_count: number`

        Same measure as `chat_metrics.connectors_used_count`, for activity recorded while members had Chat and Cowork unified turned on.

      - `distinct_artifacts_created_count: number`

        Same measure as `chat_metrics.distinct_artifacts_created_count`, for activity recorded while members had Chat and Cowork unified turned on. Exact in date-range mode: a creation belongs to exactly one day, so the per-day counts never overlap and their sum over the window is the exact count of distinct creations in it.

      - `distinct_connectors_used_count: number or null`

        Same measure as `chat_metrics.distinct_connectors_used_count`, for activity recorded while members had Chat and Cowork unified turned on. Approximate (typical error <2%) in date-range mode. Null on aggregated rows where a distinct count cannot be computed.

      - `distinct_conversation_count: number or null`

        Number of distinct chat conversations the user participated in while they had Chat and Cowork unified turned on. A chat can be left out on a day when all its messages count in `sessions.message_count`. Approximate (typical error <2%) in date-range mode. Null on aggregated rows where a distinct count cannot be computed.

      - `distinct_files_uploaded_count: number or null`

        Number of distinct files linked to the user while they had Chat and Cowork unified turned on, such as files they upload and images Claude's tools return while Claude works. Unlike `chat_metrics.distinct_files_uploaded_count`, this count often includes files Claude delivers to them in Chat. Long text pasted into Chat usually counts as one file. Approximate (typical error <2%) in date-range mode. Null on aggregated rows where a distinct count cannot be computed.

      - `distinct_projects_created_count: number`

        Same measure as `chat_metrics.distinct_projects_created_count`, for activity recorded while members had Chat and Cowork unified turned on. Exact in date-range mode: a creation belongs to exactly one day, so the per-day counts never overlap and their sum over the window is the exact count of distinct creations in it.

      - `distinct_projects_used_count: number or null`

        Same measure as `chat_metrics.distinct_projects_used_count`, for activity recorded while members had Chat and Cowork unified turned on. Approximate (typical error <2%) in date-range mode. Null on aggregated rows where a distinct count cannot be computed.

      - `distinct_shared_artifacts_viewed_count: number or null`

        Always null: shared-artifact views are not currently measured.

      - `distinct_skills_used_count: number or null`

        Same measure as `chat_metrics.distinct_skills_used_count`, for activity recorded while members had Chat and Cowork unified turned on. Approximate (typical error <2%) in date-range mode. Null on aggregated rows where a distinct count cannot be computed.

      - `message_count: number`

        Number of chat messages sent while members had Chat and Cowork unified
        turned on. A chat can start counting as a Cowork session, for example when
        Claude runs code or edits a file in it. Later messages in that chat can then
        count in `sessions.message_count` instead of here, so this count is not
        directly comparable with `chat_metrics.message_count`.

      - `shared_conversations_viewed_count: number`

        Same measure as `chat_metrics.shared_conversations_viewed_count`, for activity recorded while members had Chat and Cowork unified turned on.

      - `thinking_message_count: number`

        Number of chat messages that used extended thinking while members had
        Chat and Cowork unified turned on. It leaves out messages that count in
        `sessions.message_count`, and `sessions` has no thinking count.

    - `sessions: AnalyticsChatCoworkUnifiedSessionsMetrics`

      Cowork session activity recorded while members had Chat and Cowork
      unified turned on.

      - `action_count: number`

        Same measure as `cowork_metrics.action_count`, for activity recorded while members had Chat and Cowork unified turned on.

      - `artifacts_created_count: number`

        Same measure as `cowork_metrics.artifacts_created_count`, for activity recorded while members had Chat and Cowork unified turned on. Exact in date-range mode: a creation belongs to exactly one day, so the per-day counts never overlap and their sum over the window is the exact count of distinct creations in it.

      - `connectors_used_count: number`

        Same measure as `cowork_metrics.connectors_used_count`, for activity recorded while members had Chat and Cowork unified turned on.

      - `dispatch_turn_count: number`

        Same measure as `cowork_metrics.dispatch_turn_count`, for activity recorded while members had Chat and Cowork unified turned on.

      - `distinct_connectors_used_count: number or null`

        Same measure as `cowork_metrics.distinct_connectors_used_count`, for activity recorded while members had Chat and Cowork unified turned on. Approximate (typical error <2%) in date-range mode. Null on aggregated rows where a distinct count cannot be computed.

      - `distinct_plugins_used_count: number or null`

        Same measure as `cowork_metrics.distinct_plugins_used_count`, for activity recorded while members had Chat and Cowork unified turned on. Approximate (typical error <2%) in date-range mode. Null on aggregated rows where a distinct count cannot be computed.

      - `distinct_session_count: number or null`

        Same measure as `cowork_metrics.distinct_session_count`, for activity recorded while members had Chat and Cowork unified turned on. Approximate (typical error <2%) in date-range mode. Null on aggregated rows where a distinct count cannot be computed.

      - `distinct_skills_used_count: number or null`

        Same measure as `cowork_metrics.distinct_skills_used_count`, for activity recorded while members had Chat and Cowork unified turned on. Approximate (typical error <2%) in date-range mode. Null on aggregated rows where a distinct count cannot be computed.

      - `edit_tool_count: number or null`

        Same measure as `cowork_metrics.edit_tool_count`, for activity recorded while members had Chat and Cowork unified turned on.

      - `file_edit_count: number or null`

        Same measure as `cowork_metrics.file_edit_count`, for activity recorded while members had Chat and Cowork unified turned on.

      - `message_count: number`

        Same measure as `cowork_metrics.message_count`, for activity recorded while members had Chat and Cowork unified turned on.

      - `multi_edit_tool_count: number or null`

        Same measure as `cowork_metrics.multi_edit_tool_count`, for activity recorded while members had Chat and Cowork unified turned on. Claude no longer has a multi-edit tool, so expect 0 when not null; each edit is now a separate Edit tool call, counted in `edit_tool_count` and `file_edit_count`.

      - `notebook_edit_tool_count: number or null`

        Same measure as `cowork_metrics.notebook_edit_tool_count`, for activity recorded while members had Chat and Cowork unified turned on.

      - `plugins_used_count: number or null`

        Same measure as `cowork_metrics.plugins_used_count`, for activity recorded while members had Chat and Cowork unified turned on.

      - `sessions_with_file_edits_count: number or null`

        Same measure as `cowork_metrics.sessions_with_file_edits_count`, for activity recorded while members had Chat and Cowork unified turned on. Approximate (typical error <2%) in date-range mode. Null on aggregated rows where a distinct count cannot be computed.

      - `skills_used_count: number`

        Same measure as `cowork_metrics.skills_used_count`, for activity recorded while members had Chat and Cowork unified turned on.

      - `write_tool_count: number or null`

        Same measure as `cowork_metrics.write_tool_count`, for activity recorded while members had Chat and Cowork unified turned on.

  - `claude_tag_metrics: optional AnalyticsClaudeTagMetrics or null`

    Claude Tag activity in Slack by a user who has linked a Claude account. Activity by Slack users who have not linked an account appears only in the `/summaries` Claude Tag counts, so these rows do not add up to those counts. Omitted from the response on deployments that do not offer Claude Tag reporting.

    - `active_day_count: number or null`

      1 on a day the user was active in Claude Tag in Slack, otherwise 0. Summed over the window in date-range mode, so it is the number of active days; on grouped rows, the total of each member's active days. Null when Claude Tag data cannot be read for the request. Otherwise, 0 on a row filtered by project, and null on any other row when no covered day was measured.

    - `active_message_count: number or null`

      Number of the user's Slack messages that made them active: @-mentions, direct messages, group direct message asks, and thread posts Claude answered. Other messages are not counted. Null when Claude Tag data cannot be read for the request. Otherwise, 0 on a row filtered by project, and null on any other row when no covered day was measured.

  - `last_activity_date: optional string or null`

    Most recent UTC day (YYYY-MM-DD) within the requested window on which the user had any counted activity. In single-day mode it equals the requested `date`; in date-range rollup mode it is the latest active day from `starting_date` (inclusive) to `ending_date` (exclusive), and never a day earlier than the window start. On filtered requests (`filter[]`), only days matching the filter count: with `filter[]=rbac_group_id:{id}` it is the last day the user was active while a member of that group, consistent with the row's other metrics. On grouped (`group_by[]`) rows, it is the latest day any member of the group was active (the requested `date` in single-day mode). Omitted from the response while last-activity reporting is not enabled for this organization.

    format: date

  - `rbac_group_id: optional string or null`

    Tagged RBAC group identifier (`rbac_group_...`), matching the spend-limits API spelling. Present only when the request grouped by `rbac_group_id`.

  - `rbac_group_name: optional string or null`

    Resolved RBAC group display name, alongside `rbac_group_id` when name resolution is available. Null if the group has been deleted or its name could not be resolved; `rbac_group_id` remains the stable key.

- `next_page: string or null`

  Opaque cursor for the next page, or null if there are no more results.
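
The window rule for `last_activity_date` in date-range mode (inclusive start, exclusive end) can be sketched locally. This is a minimal illustration of the documented behavior, not the service's implementation: the helper name `last_active_day` and the sample dates are hypothetical.

```bash
# Hypothetical helper: print the latest active day in [start, end).
# Usage: last_active_day START END DAY...   (all dates YYYY-MM-DD)
last_active_day() {
  local start end day num best=0 latest=""
  # Dropping the dashes turns 2026-03-01 into 20260301, which compares numerically.
  start=$(printf '%s' "$1" | tr -d '-')
  end=$(printf '%s' "$2" | tr -d '-')
  shift 2
  for day in "$@"; do
    num=$(printf '%s' "$day" | tr -d '-')
    # Start is inclusive (-ge), end is exclusive (-lt); keep the largest match.
    if [ "$num" -ge "$start" ] && [ "$num" -lt "$end" ] && [ "$num" -gt "$best" ]; then
      best=$num
      latest=$day
    fi
  done
  printf '%s\n' "$latest"
}

# 2026-02-27 is before the window and 2026-03-08 is the exclusive end.
last_active_day 2026-03-01 2026-03-08 2026-02-27 2026-03-05 2026-03-08  # prints 2026-03-05
```

Activity on `ending_date` itself falls outside the window, so including a given day means setting `ending_date` to the day after it.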

## Example

```bash
curl https://api.anthropic.com/v1/organizations/analytics/users \
    -H 'anthropic-version: 2026-10-21' \
    -H "Authorization: Bearer $ANTHROPIC_API_KEY"
```
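
The same request can be narrowed to a date range and a single RBAC group with `starting_date`, `ending_date`, and `filter[]`. A minimal sketch, assuming `ANTHROPIC_API_KEY` is set; the wrapper name `user_activity_for_group` and the sample group id are hypothetical.

```bash
# Hypothetical wrapper: date-range rollup for one RBAC group.
# Usage: user_activity_for_group STARTING_DATE ENDING_DATE RBAC_GROUP_ID
user_activity_for_group() {
  # --get sends the --data-urlencode pairs as a query string.
  # curl encodes only the value, so the name filter[] is written pre-encoded.
  curl --get https://api.anthropic.com/v1/organizations/analytics/users \
      --data-urlencode "starting_date=$1" \
      --data-urlencode "ending_date=$2" \
      --data-urlencode "filter%5B%5D=rbac_group_id:$3" \
      -H 'anthropic-version: 2026-10-21' \
      -H "Authorization: Bearer $ANTHROPIC_API_KEY"
}

# Example call (placeholder group id), covering March 1 through March 7:
# user_activity_for_group 2026-03-01 2026-03-08 rbac_group_example
```

Repeating the `filter[]` pair with another `rbac_group_id` value would match members of either group, since repeated values within a dimension are combined with OR.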

### Response (200)

```json
{
  "data": [
    {
      "chat_metrics": {
        "connectors_used_count": 0,
        "distinct_artifacts_created_count": 0,
        "distinct_connectors_used_count": 0,
        "distinct_conversation_count": 0,
        "distinct_files_uploaded_count": 0,
        "distinct_projects_created_count": 0,
        "distinct_projects_used_count": 0,
        "distinct_shared_artifacts_viewed_count": 0,
        "distinct_skills_used_count": 0,
        "message_count": 0,
        "shared_conversations_viewed_count": 0,
        "thinking_message_count": 0
      },
      "claude_apps_tagged_request_count": 0,
      "claude_code_metrics": {
        "core_metrics": {
          "artifacts_created_count": 0,
          "commit_count": 0,
          "distinct_session_count": 0,
          "lines_of_code": {
            "added_count": 0,
            "removed_count": 0
          },
          "pull_request_count": 0
        },
        "tool_actions": {
          "edit_tool": {
            "accepted_count": 0,
            "rejected_count": 0
          },
          "multi_edit_tool": {
            "accepted_count": 0,
            "rejected_count": 0
          },
          "notebook_edit_tool": {
            "accepted_count": 0,
            "rejected_count": 0
          },
          "write_tool": {
            "accepted_count": 0,
            "rejected_count": 0
          }
        }
      },
      "connector_file_download_count": 0,
      "connector_file_upload_count": 0,
      "cowork_metrics": {
        "action_count": 0,
        "artifacts_created_count": 0,
        "connectors_used_count": 0,
        "dispatch_turn_count": 0,
        "distinct_connectors_used_count": 0,
        "distinct_plugins_used_count": 0,
        "distinct_session_count": 0,
        "distinct_skills_used_count": 0,
        "edit_tool_count": 0,
        "file_edit_count": 0,
        "message_count": 0,
        "multi_edit_tool_count": 0,
        "notebook_edit_tool_count": 0,
        "plugins_used_count": 0,
        "sessions_with_file_edits_count": 0,
        "skills_used_count": 0,
        "write_tool_count": 0
      },
      "design_metrics": {
        "distinct_projects_created_count": 0,
        "distinct_projects_used_count": 0,
        "distinct_session_count": 0,
        "message_count": 0
      },
      "distinct_user_count": 0,
      "office_metrics": {
        "excel": {
          "connectors_used_count": 0,
          "distinct_connectors_used_count": 0,
          "distinct_session_count": 0,
          "distinct_skills_used_count": 0,
          "message_count": 0,
          "skills_used_count": 0
        },
        "outlook": {
          "connectors_used_count": 0,
          "distinct_connectors_used_count": 0,
          "distinct_session_count": 0,
          "distinct_skills_used_count": 0,
          "message_count": 0,
          "skills_used_count": 0
        },
        "powerpoint": {
          "connectors_used_count": 0,
          "distinct_connectors_used_count": 0,
          "distinct_session_count": 0,
          "distinct_skills_used_count": 0,
          "message_count": 0,
          "skills_used_count": 0
        },
        "word": {
          "connectors_used_count": 0,
          "distinct_connectors_used_count": 0,
          "distinct_session_count": 0,
          "distinct_skills_used_count": 0,
          "message_count": 0,
          "skills_used_count": 0
        }
      },
      "science_metrics": {
        "delegation_count": 0,
        "distinct_session_count": 0,
        "message_count": 0,
        "remote_compute_job_count": 0,
        "skills_used_count": 0
      },
      "user": {
        "id": "id",
        "email_address": "email_address",
        "type": "user"
      },
      "web_search_count": 0,
      "chat_cowork_unified_metrics": {
        "chat": {
          "connectors_used_count": 0,
          "distinct_artifacts_created_count": 0,
          "distinct_connectors_used_count": 0,
          "distinct_conversation_count": 0,
          "distinct_files_uploaded_count": 0,
          "distinct_projects_created_count": 0,
          "distinct_projects_used_count": 0,
          "distinct_shared_artifacts_viewed_count": 0,
          "distinct_skills_used_count": 0,
          "message_count": 0,
          "shared_conversations_viewed_count": 0,
          "thinking_message_count": 0
        },
        "sessions": {
          "action_count": 0,
          "artifacts_created_count": 0,
          "connectors_used_count": 0,
          "dispatch_turn_count": 0,
          "distinct_connectors_used_count": 0,
          "distinct_plugins_used_count": 0,
          "distinct_session_count": 0,
          "distinct_skills_used_count": 0,
          "edit_tool_count": 0,
          "file_edit_count": 0,
          "message_count": 0,
          "multi_edit_tool_count": 0,
          "notebook_edit_tool_count": 0,
          "plugins_used_count": 0,
          "sessions_with_file_edits_count": 0,
          "skills_used_count": 0,
          "write_tool_count": 0
        }
      },
      "claude_tag_metrics": {
        "active_day_count": 0,
        "active_message_count": 0
      },
      "last_activity_date": "2019-12-27",
      "rbac_group_id": "rbac_group_id",
      "rbac_group_name": "rbac_group_name"
    }
  ],
  "next_page": "next_page"
}
```
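
To collect every row for a day, a client can keep requesting pages until `next_page` is null. In this sketch, the cursor is passed back in the `page` query parameter. The function name `fetch_all_pages` is hypothetical.

```bash
# Hypothetical helper: print each page of results for one UTC day.
# Usage: fetch_all_pages YYYY-MM-DD
fetch_all_pages() {
  local day="$1" cursor="" body
  while :; do
    # Reuse the positional parameters to hold the optional cursor argument.
    # The cursor is sent in the "page" query parameter.
    if [ -n "$cursor" ]; then
      set -- --data-urlencode "page=$cursor"
    else
      set --
    fi
    # --fail makes curl exit non-zero on HTTP errors, which stops the loop.
    body=$(curl --silent --show-error --fail --get \
        https://api.anthropic.com/v1/organizations/analytics/users \
        --data-urlencode "date=$day" "$@" \
        -H 'anthropic-version: 2026-10-21' \
        -H "Authorization: Bearer $ANTHROPIC_API_KEY") || return 1
    printf '%s\n' "$body"
    # Extract a quoted next_page value; a null cursor yields an empty string.
    cursor=$(printf '%s\n' "$body" | sed -n 's/.*"next_page" *: *"\([^"]*\)".*/\1/p')
    [ -n "$cursor" ] || break
  done
}

# Example call:
# fetch_all_pages 2026-03-01 > activity.json
```

The cursor is opaque, so the loop sends it back unchanged rather than interpreting it. The `sed` extraction keeps the sketch dependency-free; where `jq` is available, `jq -r '.next_page // empty'` is a more robust way to read the field.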