---
title: List Users
url: https://platform.claude.com/docs/en/api/organization/users/list
---

# List Users

**GET** `/v1/organizations/users`

List the organization's members.

## Query parameters

- `after_id: optional string`

  ID of the object to use as a cursor for pagination. When provided, returns the page of results immediately after this object.

- `before_id: optional string`

  ID of the object to use as a cursor for pagination. When provided, returns the page of results immediately before this object.

- `email: optional string`

  Filter by user email.

  format: email

- `limit: optional number`

  Number of items to return per page.

  Defaults to `20`. Ranges from `1` to `1000`.

  default: 20, minimum: 1, maximum: 1000

- `"roles[]": optional array of string`

  Filter to users whose `role` equals one of the supplied values. Repeat the parameter to supply several values; they are combined with OR.

  Accepted values depend on the organization type: Console and API organizations accept `user`, `developer`, `billing`, `admin`, and `claude_code_user`; Claude Enterprise organizations accept `user`, `owner`, `primary_owner`, `membership_admin`, and `managed`.
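
A minimal sketch of how the repeatable `roles[]` parameter can be combined with `limit` in one URL. The helper name `list_users_url` is hypothetical, and the sketch assumes the server accepts the percent-encoded key `roles%5B%5D` as equivalent to `roles[]`.

```bash
# Hypothetical helper: prints a List Users URL.
# $1 is the page size; every remaining argument is a role to match.
list_users_url() {
  url="https://api.anthropic.com/v1/organizations/users?limit=$1"
  shift
  for role in "$@"; do
    # %5B%5D is the percent-encoded form of [] (assumed to be decoded by the server).
    url="$url&roles%5B%5D=$role"
  done
  printf '%s\n' "$url"
}

list_users_url 100 admin developer
# https://api.anthropic.com/v1/organizations/users?limit=100&roles%5B%5D=admin&roles%5B%5D=developer
```

Because the values are combined with OR, this URL asks for users whose role is either `admin` or `developer`. The listed role names contain only letters and underscores, so the values themselves need no encoding.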

## Headers

- `"anthropic-version": optional string`

  The version of the Claude API you want to use.

  Read more about [versioning and our version history](https://platform.claude.com/docs/en/api/versioning?sdk=http).

## Returns

- `data: array of OrganizationUser`

  - `type: "user"`

    Object type.

    For Users, this is always `"user"`.

    default: user

  - `id: string`

    ID of the User.

  - `added_at: string`

    RFC 3339 datetime string indicating when the User joined the Organization.

    format: date-time

  - `email: string`

    Email of the User.

  - `name: string`

    Name of the User.

  - `role: OrganizationRole`

    Organization role of the User.

    - `"admin"`

    - `"billing"`

    - `"claude_code_user"`

    - `"developer"`

    - `"managed"`

    - `"membership_admin"`

    - `"owner"`

    - `"primary_owner"`

    - `"user"`

- `first_id: string or null`

  First ID in the `data` list. Can be used as the `before_id` for the previous page.

- `has_more: boolean`

  Indicates whether there are more results in the requested page direction.

- `last_id: string or null`

  Last ID in the `data` list. Can be used as the `after_id` for the next page.
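
The `has_more` and `last_id` fields can drive forward pagination: pass each page's `last_id` as the next request's `after_id` until `has_more` is false. A minimal sketch, assuming the headers from the Example section; `fetch_users_page` and `list_all_users` are hypothetical helper names, and plain text matching stands in for a real JSON parser.

```bash
# Hypothetical helper: fetches one page. $1 is the after_id cursor (empty for the first page).
fetch_users_page() {
  curl --silent --show-error --fail -G https://api.anthropic.com/v1/organizations/users \
    -H 'anthropic-version: 2026-10-21' \
    -H "Authorization: Bearer $ANTHROPIC_API_KEY" \
    -d limit=1000 \
    ${1:+-d "after_id=$1"}
}

# Hypothetical helper: prints the raw JSON body of every page, in order.
list_all_users() {
  cursor=''
  while :; do
    page=$(fetch_users_page "$cursor") || return 1
    printf '%s\n' "$page"

    # Stop unless has_more is true (assumes compact or single-space JSON formatting).
    case $page in
      *'"has_more":true'* | *'"has_more": true'*) ;;
      *) break ;;
    esac

    # last_id becomes the next cursor; it may be null, which yields an empty string here.
    cursor=$(printf '%s\n' "$page" | sed -n 's/.*"last_id": *"\([^"]*\)".*/\1/p')
    [ -n "$cursor" ] || break
  done
}

# Example call (needs network access and a valid key):
# list_all_users > pages.json
```

Using the maximum `limit` of `1000` keeps the number of requests low. Paging backward would follow the same pattern with `first_id` and `before_id`.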

## Example

```bash
# Fetch the first page of members using the default page size (20)
curl https://api.anthropic.com/v1/organizations/users \
    -H 'anthropic-version: 2026-10-21' \
    -H "Authorization: Bearer $ANTHROPIC_API_KEY"
```

### Response (200)

```json
{
  "data": [
    {
      "id": "user_01WxYzAbCdEfGhJkMnPqRsTu",
      "added_at": "2024-10-30T23:58:27.427722Z",
      "email": "user@example.com",
      "name": "Jane Doe",
      "role": "admin",
      "type": "user"
    }
  ],
  "first_id": "first_id",
  "has_more": true,
  "last_id": "last_id"
}
```
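
The same request can be narrowed with the `email` query parameter. A minimal sketch, reusing the headers above; `find_user_by_email` is a hypothetical helper name and the address in the example call is illustrative.

```bash
# Hypothetical helper: lists members matching the email address in $1.
find_user_by_email() {
  # -G sends the data as a query string; --data-urlencode escapes characters such as + and @.
  curl -G https://api.anthropic.com/v1/organizations/users \
    -H 'anthropic-version: 2026-10-21' \
    -H "Authorization: Bearer $ANTHROPIC_API_KEY" \
    --data-urlencode "email=$1"
}

# Example call with an illustrative address (needs network access and a valid key):
# find_user_by_email 'jane+admin@example.com'
```

Encoding the value matters because many servers decode an unescaped `+` in a query string as a space. The response keeps the same list shape, so any match appears inside the `data` array.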