---
title: List Workspace Members
url: https://platform.claude.com/docs/en/api/organization/workspaces/members/list
---

# List Workspace Members

**GET** `/v1/organizations/workspaces/{workspace_id}/members`

Returns a paginated list of the members of a Workspace.

## Path parameters

- `workspace_id: string`

  ID of the Workspace.

## Query parameters

- `after_id: optional string`

  ID of the object to use as a cursor for pagination. When provided, returns the page of results immediately after this object.

- `before_id: optional string`

  ID of the object to use as a cursor for pagination. When provided, returns the page of results immediately before this object.

- `limit: optional number`

  Number of items to return per page.

  Defaults to `20`. Ranges from `1` to `1000`.

  default: 20, minimum: 1, maximum: 1000
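
As a minimal sketch of how the path and query parameters combine into a request URL, the function below checks `limit` against the documented range and appends an optional cursor. The helper name `members_url` is hypothetical. The sketch assumes IDs contain only URL-safe characters and that a request carries at most one cursor.

```bash
# Hypothetical helper: builds the request URL for this endpoint.
# Usage: members_url WORKSPACE_ID [LIMIT] [after_id|before_id CURSOR]
members_url() {
  local workspace_id="$1" limit="${2:-20}" direction="${3:-}" cursor="${4:-}"
  local url

  # Reject anything that is not a plain non-negative integer.
  case "$limit" in
    *[!0-9]*) echo "limit must be an integer" >&2; return 1 ;;
  esac

  # Enforce the documented range of 1 to 1000.
  if ! { [ "$limit" -ge 1 ] && [ "$limit" -le 1000 ]; }; then
    echo "limit must be between 1 and 1000" >&2
    return 1
  fi

  url="https://api.anthropic.com/v1/organizations/workspaces/${workspace_id}/members?limit=${limit}"

  # Assumption: one cursor per request, and IDs need no URL encoding.
  case "$direction" in
    '') ;;
    after_id|before_id)
      if [ -z "$cursor" ]; then
        echo "$direction requires a cursor" >&2
        return 1
      fi
      url="${url}&${direction}=${cursor}"
      ;;
    *) echo "direction must be after_id or before_id" >&2; return 1 ;;
  esac

  printf '%s\n' "$url"
}

members_url wrkspc_01AbCdEfGhJkLmNpQrStUvWx 100
# https://api.anthropic.com/v1/organizations/workspaces/wrkspc_01AbCdEfGhJkLmNpQrStUvWx/members?limit=100
```

Quote the resulting URL when passing it to `curl`, since an unquoted `&` would be interpreted by the shell.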

## Headers

- `"anthropic-version": optional string`

  The version of the Claude API you want to use.

  For details, see [versioning and version history](https://platform.claude.com/docs/en/api/versioning?sdk=http).

## Returns

- `data: array of WorkspaceMember`

  - `type: "workspace_member"`

    Object type.

    For Workspace Members, this is always `"workspace_member"`.

    default: workspace_member

  - `user_id: string`

    ID of the User.

  - `workspace_id: string`

    ID of the Workspace.

  - `workspace_role: WorkspaceRole`

    Role of the Workspace Member. One of:

    - `"workspace_admin"`

    - `"workspace_billing"`

    - `"workspace_developer"`

    - `"workspace_restricted_developer"`

    - `"workspace_user"`

- `first_id: string or null`

  First ID in the `data` list. Can be used as the `before_id` for the previous page.

- `has_more: boolean`

  Indicates whether there are more results in the requested page direction.

- `last_id: string or null`

  Last ID in the `data` list. Can be used as the `after_id` for the next page.
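
One way to retrieve every member is to page forward, passing each response's `last_id` as the next request's `after_id` until `has_more` is `false`. The sketch below assumes `curl` and `jq` are installed, reuses the headers from this page's example request, and assumes IDs need no URL encoding. The function name `list_all_members` is hypothetical.

```bash
# Hypothetical helper: prints every member of a Workspace, one JSON object per line.
# Assumes curl and jq are installed and ANTHROPIC_API_KEY is set.
list_all_members() {
  local workspace_id="$1" after_id="" url page

  while :; do
    # Request the largest allowed page to keep the number of calls low.
    url="https://api.anthropic.com/v1/organizations/workspaces/${workspace_id}/members?limit=1000"
    if [ -n "$after_id" ]; then
      # Assumption: IDs are URL-safe and can be appended as-is.
      url="${url}&after_id=${after_id}"
    fi

    # -f makes curl exit non-zero on HTTP errors, which aborts the loop.
    page=$(curl -fsS "$url" \
      -H 'anthropic-version: 2026-10-21' \
      -H "Authorization: Bearer $ANTHROPIC_API_KEY") || return 1

    # Emit the members on this page.
    printf '%s\n' "$page" | jq -c '.data[]'

    # Stop once the API reports no further results in this direction.
    [ "$(printf '%s\n' "$page" | jq -r '.has_more')" = "true" ] || break

    # last_id may be null; without a cursor there is nothing to continue from.
    after_id=$(printf '%s\n' "$page" | jq -r '.last_id // empty')
    [ -n "$after_id" ] || break
  done
}
```

Call it as `list_all_members "$WORKSPACE_ID"`. Paging backward follows the same pattern, with `first_id` passed as `before_id`.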

## Example

```bash
# Fetch the first page of members (default limit: 20).
curl "https://api.anthropic.com/v1/organizations/workspaces/$WORKSPACE_ID/members" \
    -H 'anthropic-version: 2026-10-21' \
    -H "Authorization: Bearer $ANTHROPIC_API_KEY"
```

### Response (200)

```json
{
  "data": [
    {
      "type": "workspace_member",
      "user_id": "user_01WxYzAbCdEfGhJkMnPqRsTu",
      "workspace_id": "wrkspc_01AbCdEfGhJkLmNpQrStUvWx",
      "workspace_role": "workspace_admin"
    }
  ],
  "first_id": "first_id",
  "has_more": true,
  "last_id": "last_id"
}
```
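
None of the listed query parameters filter by role, so selecting members with a given `workspace_role` can be done on the client. A minimal sketch, assuming `jq` is installed; the function name `user_ids_with_role` is hypothetical.

```bash
# Hypothetical helper: reads one response page on stdin and prints the
# user_id of each member whose workspace_role matches the first argument.
# Assumes jq is installed.
user_ids_with_role() {
  jq -r --arg role "$1" '.data[] | select(.workspace_role == $role) | .user_id'
}
```

Piping the sample response above through `user_ids_with_role workspace_admin` prints `user_01WxYzAbCdEfGhJkMnPqRsTu`. The filter only sees one page, so apply it to each page when `has_more` is `true`.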