---
title: List Workspace Rate Limits
url: https://platform.claude.com/docs/en/api/organization/workspaces/rate_limits/list
---

# List Workspace Rate Limits

**GET** `/v1/organizations/workspaces/{workspace_id}/rate_limits`

List a workspace's rate limits.

By default, returns only the groups and limiter types that have a
workspace-level override. With `include_inherited=true`, returns every
group the workspace can see that has organization-level limits, and lists
both the values each group inherits from the organization and the
workspace's own overrides. Each value's `source` field indicates whether
it is inherited or overridden.
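
A minimal sketch for comparing the two modes, assuming `jq` is installed
and that `WORKSPACE_ID` and `ANTHROPIC_API_KEY` are set. The function
names `list_rate_limits` and `count_by_source` are hypothetical helpers,
not part of the API.

```bash
# Hypothetical helper: fetch rate limits, passing $1 as include_inherited
# (defaults to false, matching the endpoint's default).
list_rate_limits() {
  curl -fsS -G "https://api.anthropic.com/v1/organizations/workspaces/$WORKSPACE_ID/rate_limits" \
      -H 'anthropic-version: 2026-10-21' \
      -H "Authorization: Bearer $ANTHROPIC_API_KEY" \
      --data-urlencode "include_inherited=${1:-false}"
}

# Hypothetical helper (assumes jq): read a response on stdin and print
# one "<source type> <count>" line per distinct source type.
count_by_source() {
  jq -r '[.data[].limits[].source.type] | group_by(.) | .[] | "\(.[0]) \(length)"'
}
```

`list_rate_limits | count_by_source` should report only `workspace`
values, while `list_rate_limits true | count_by_source` may also report
`organization` values.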

When `limit` is omitted, every matching entry is returned in a single
page. When `limit` truncates the result, pass the response's `next_page`
value as the `page` parameter to fetch the remaining entries.
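
One way to follow the cursor is sketched here, assuming `jq` is installed
and that `WORKSPACE_ID` and `ANTHROPIC_API_KEY` are set. The function name
`list_all_rate_limits` and the page size of 100 are illustrative choices,
and resending the same `limit` on every request is an assumption.

```bash
# Hypothetical helper (assumes jq): print every entry as one JSON line,
# following next_page until it is null.
list_all_rate_limits() {
  url="https://api.anthropic.com/v1/organizations/workspaces/$WORKSPACE_ID/rate_limits"
  page=""
  while :; do
    # limit=100 is an arbitrary page size, resent on each request (assumption).
    # The page parameter is sent only once a cursor is available.
    body=$(curl -fsS -G "$url" \
        -H 'anthropic-version: 2026-10-21' \
        -H "Authorization: Bearer $ANTHROPIC_API_KEY" \
        --data-urlencode "limit=100" \
        ${page:+--data-urlencode "page=$page"}) || return 1

    printf '%s\n' "$body" | jq -c '.data[]'

    # A null next_page becomes an empty string, which ends the loop.
    page=$(printf '%s\n' "$body" | jq -r '.next_page // empty')
    [ -n "$page" ] || break
  done
}
```

Because the cursor is opaque, the sketch URL-encodes it and passes it back
unchanged instead of parsing it.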

## Path parameters

- `workspace_id: string`

  The ID of the workspace.

## Query parameters

- `group_type: optional "batch" or "files" or "model_group" or 3 more`

  Filter by group type.

  - `"batch"`

  - `"files"`

  - `"model_group"`

  - `"skills"`

  - `"token_count"`

  - `"web_search"`

- `include_inherited: optional boolean`

  Also list the limiter values the workspace inherits from the organization, including groups with no workspace-level override.

  default: false

- `limit: optional number`

  Maximum number of items to return per page. Ranges from `1` to `1000`.

  When omitted, every remaining entry is returned in a single page and `next_page` is `null`.

  minimum: 1, maximum: 1000

- `page: optional string`

  Opaque cursor from a previous response's `next_page`.
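
As a sketch of combining these parameters, the hypothetical helper `list_group_limits` requests a single group type, including inherited values. It assumes `WORKSPACE_ID` and `ANTHROPIC_API_KEY` are set and that `group_type` and `include_inherited` can be sent together.

```bash
# Hypothetical helper: list overridden and inherited limits for group type $1.
list_group_limits() {
  # Reject values outside the documented group_type set before calling the API.
  case "$1" in
    batch|files|model_group|skills|token_count|web_search) ;;
    *) echo "unknown group_type: $1" >&2; return 2 ;;
  esac

  # -G sends the --data-urlencode pairs as a query string on a GET request.
  # Combining both parameters in one request is an assumption.
  curl -fsS -G "https://api.anthropic.com/v1/organizations/workspaces/$WORKSPACE_ID/rate_limits" \
      -H 'anthropic-version: 2026-10-21' \
      -H "Authorization: Bearer $ANTHROPIC_API_KEY" \
      --data-urlencode "group_type=$1" \
      --data-urlencode "include_inherited=true"
}
```

For example, `list_group_limits model_group` would request only model-group entries. Since `limit` is omitted, they arrive in a single page.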

## Headers

- `"anthropic-version": optional string`

  The version of the Claude API you want to use.

  Read more about [versioning and our version history](https://platform.claude.com/docs/en/api/versioning?sdk=http).

## Returns

- `data: array of WorkspaceRateLimit`

  Rate-limit entries for the workspace: one per group with at least one override, or, with `include_inherited` set to `true`, one per group the workspace can see that has organization-level limits.

  - `type: "workspace_rate_limit"`

    Object type. Always `workspace_rate_limit` for workspace rate-limit entries.

    default: workspace_rate_limit

  - `group: OrganizationRateLimitModelGroup or OrganizationRateLimitBatchGroup or OrganizationRateLimitTokenCountGroup or 3 more`

    The rate-limit group this entry's limits apply to.

    - `OrganizationRateLimitModelGroup object`

      - `type: "model_group"`

        Always `model_group`: a family of models.

        default: model_group

      - `id: string`

        Opaque identifier of the rate-limit group (for example, `rlg_01VPTCmyiu5ZLsWkcxYG2pY8`). It is the same in every organization and never changes, unlike the entry's own identifier, which differs per organization.

      - `display_name: string`

        Human-readable name of the model group (for example, `Claude Sonnet 4.x`). For display only; it may change.

    - `OrganizationRateLimitBatchGroup object`

      - `type: "batch"`

        Always `batch`: the Message Batches API.

        default: batch

      - `id: string`

        Opaque identifier of the rate-limit group (for example, `rlg_01VPTCmyiu5ZLsWkcxYG2pY8`). It is the same in every organization and never changes, unlike the entry's own identifier, which differs per organization.

    - `OrganizationRateLimitTokenCountGroup object`

      - `type: "token_count"`

        Always `token_count`: the Token Count API.

        default: token_count

      - `id: string`

        Opaque identifier of the rate-limit group (for example, `rlg_01VPTCmyiu5ZLsWkcxYG2pY8`). It is the same in every organization and never changes, unlike the entry's own identifier, which differs per organization.

    - `OrganizationRateLimitFilesGroup object`

      - `type: "files"`

        Always `files`: the Files API.

        default: files

      - `id: string`

        Opaque identifier of the rate-limit group (for example, `rlg_01VPTCmyiu5ZLsWkcxYG2pY8`). It is the same in every organization and never changes, unlike the entry's own identifier, which differs per organization.

    - `OrganizationRateLimitSkillsGroup object`

      - `type: "skills"`

        Always `skills`: the Skills API.

        default: skills

      - `id: string`

        Opaque identifier of the rate-limit group (for example, `rlg_01VPTCmyiu5ZLsWkcxYG2pY8`). It is the same in every organization and never changes, unlike the entry's own identifier, which differs per organization.

    - `OrganizationRateLimitWebSearchGroup object`

      - `type: "web_search"`

        Always `web_search`: the Messages API web search tool.

        default: web_search

      - `id: string`

        Opaque identifier of the rate-limit group (for example, `rlg_01VPTCmyiu5ZLsWkcxYG2pY8`). It is the same in every organization and never changes, unlike the entry's own identifier, which differs per organization.

  - `limits: array of WorkspaceRateLimitValue`

    The workspace's limiter values for this group. By default only the limiter types with a workspace-level override are listed. With `include_inherited` set to `true`, the limiter types the workspace inherits from the organization are listed too, each marked by `source`.

    - `type: string`

      The limiter type (for example, `requests_per_minute` or `input_tokens_per_minute_cache_aware`).

    - `org_limit: number or null`

      The organization-level value for the same limiter type, for reference. `null` when the organization has no limit configured for this limiter type.

    - `source: WorkspaceRateLimitWorkspaceSource or WorkspaceRateLimitOrganizationSource`

      Where `value` comes from. `organization` values are listed only when `include_inherited` is `true`, and then `value` equals `org_limit`.

      - `WorkspaceRateLimitWorkspaceSource object`

        - `type: "workspace"`

          Always `workspace`: a workspace-level override is stored.

          default: workspace

      - `WorkspaceRateLimitOrganizationSource object`

        - `type: "organization"`

          Always `organization`: no workspace-level override is stored, so the organization's value applies.

          default: organization

    - `value: number`

      The workspace's value for this limiter type: the workspace-level override when `source.type` is `workspace`, otherwise the organization's value.

  - `models: array of string or null`

    Model names this entry's limits apply to, including aliases. `null` when `group.type` is not `"model_group"`. The list covers the models this workspace has access to, so it can differ between workspaces.

  - `rate_limit_id: string`

    The `id` of the organization-level `RateLimit` entry that this workspace entry applies to.

  - `workspace_id: string`

    The ID of the workspace this entry applies to.

- `next_page: string or null`

  Opaque cursor for the next page of results, or `null` when no entries remain beyond this response.
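
A minimal sketch of how `models`, `limits`, and `source` fit together: the hypothetical helper `limit_for_model` looks up one limiter value for one model. It assumes `jq` is installed and that the response was fetched with `include_inherited=true`; otherwise inherited values are absent and the helper may print nothing.

```bash
# Hypothetical helper (assumes jq): read a response on stdin and print
# "<value> (<source type>)" for model $1 and limiter type $2.
limit_for_model() {
  jq -r --arg model "$1" --arg limiter "$2" '
    .data[]
    # models is null for non-model groups, so treat null as an empty list.
    | select((.models // []) | any(. == $model))
    | .limits[]
    | select(.type == $limiter)
    | "\(.value) (\(.source.type))"'
}
```

For example, `limit_for_model "$MODEL" requests_per_minute < response.json`, where `MODEL` and `response.json` are placeholders. Matching on `models` rather than `display_name` avoids depending on a label that may change.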

## Example

```bash
# Requires WORKSPACE_ID and ANTHROPIC_API_KEY to be set.
curl "https://api.anthropic.com/v1/organizations/workspaces/$WORKSPACE_ID/rate_limits" \
    -H 'anthropic-version: 2026-10-21' \
    -H "Authorization: Bearer $ANTHROPIC_API_KEY"
```

### Response (200)

```json
{
  "data": [
    {
      "group": {
        "id": "id",
        "display_name": "display_name",
        "type": "model_group"
      },
      "limits": [
        {
          "org_limit": 0,
          "source": {
            "type": "workspace"
          },
          "type": "type",
          "value": 0
        }
      ],
      "models": [
        "string"
      ],
      "rate_limit_id": "rate_limit_id",
      "type": "workspace_rate_limit",
      "workspace_id": "workspace_id"
    }
  ],
  "next_page": "next_page"
}
```
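
To compare workspace values against organization values at a glance, a response of this shape could be flattened into tab-separated rows. This is a sketch that assumes `jq` is installed; `limits_table` is a hypothetical helper, and the `none` placeholder for a `null` `org_limit` is an illustrative choice.

```bash
# Hypothetical helper (assumes jq): read a response on stdin and print one
# tab-separated row per limiter: group, limiter type, value, org limit, source.
limits_table() {
  jq -r '
    .data[]
    # Only model groups have display_name; fall back to the group type.
    | (.group.display_name // .group.type) as $group
    | .limits[]
    # "none" is an illustrative stand-in for a null org_limit.
    | [$group, .type, .value, (.org_limit // "none"), .source.type]
    | @tsv'
}
```

Piping the sample response into `limits_table` prints a single row with the fields `display_name`, `type`, `0`, `0`, and `workspace`.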

## Example (Claude Platform on AWS)

```bash
# --aws-sigv4 signs the request with AWS Signature Version 4 (curl 7.75.0 or later).
curl "https://aws-external-anthropic.$AWS_REGION.api.aws/v1/organizations/workspaces/$WORKSPACE_ID/rate_limits" \
    -H 'anthropic-version: 2026-10-21' \
    --aws-sigv4 "aws:amz:$AWS_REGION:aws-external-anthropic" \
    --user "$AWS_ACCESS_KEY_ID:$AWS_SECRET_ACCESS_KEY" \
    -H "x-amz-security-token: $AWS_SESSION_TOKEN" \
    -H "anthropic-workspace-id: $ANTHROPIC_AWS_WORKSPACE_ID"
```

## Example (Google Cloud, Anthropic managed)

```bash
# Authenticates with an access token from Application Default Credentials.
curl "https://claude.googleapis.com/v1/projects/$ANTHROPIC_GOOGLE_CLOUD_PROJECT/locations/global/claudeOrganization/invoke/v1/organizations/workspaces/$WORKSPACE_ID/rate_limits" \
    -H 'anthropic-version: 2026-10-21' \
    -H "Authorization: Bearer $(gcloud auth application-default print-access-token)"
```