---
title: List Workspaces
url: https://platform.claude.com/docs/en/api/organization/workspaces/list
---

# List Workspaces

**GET** `/v1/organizations/workspaces`

Returns a paginated list of the organization's Workspaces.

## Query parameters

- `after_id: optional string`

  ID of the object to use as a cursor for pagination. When provided, returns the page of results immediately after this object.

- `before_id: optional string`

  ID of the object to use as a cursor for pagination. When provided, returns the page of results immediately before this object.

- `"ids[]": optional array of string`

  Return only the Workspaces with these IDs (at most 100). `include_archived` and `include_default` still apply, and Workspaces the caller can't list are omitted from the results.

- `include_archived: optional boolean`

  Whether to include archived Workspaces in the response.

  default: false

- `include_default: optional boolean`

  Whether to include the organization's default Workspace in the response.

  default: false

- `limit: optional number`

  Number of items to return per page.

  Defaults to `20`. Ranges from `1` to `1000`.

  default: 20, minimum: 1, maximum: 1000

- `"user_profile_ids[]": optional array of string`

  Return only the Workspaces that have one of these user profiles (`uprof_...`) attached (at most 10 IDs). `before_id` isn't accepted with this filter; page forward with `after_id`.

  maxItems: 10
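
The two array filters can be sent with a small wrapper such as the sketch below, which checks the documented limits (100 for `ids[]`, 10 for `user_profile_ids[]`) before making the request. The function name `list_workspaces_filtered` is hypothetical, and the sketch assumes that array values are sent by repeating the key (`ids[]=a&ids[]=b`).

```bash
# Hypothetical helper. Usage: list_workspaces_filtered KEY ID [ID...]
list_workspaces_filtered() {
  local key="$1" max id
  shift
  case "$key" in
    'ids[]') max=100 ;;
    'user_profile_ids[]') max=10 ;;
    *) echo "unsupported filter: $key" >&2; return 1 ;;
  esac
  if [ "$#" -lt 1 ] || [ "$#" -gt "$max" ]; then
    echo "$key accepts between 1 and $max IDs" >&2
    return 1
  fi

  # Replace each positional ID with a curl argument pair.
  # Assumption: the API reads arrays as a repeated key.
  for id in "$@"; do
    set -- "$@" --data-urlencode "$key=$id"
    shift
  done

  # -G moves the -d/--data-urlencode values into the query string of a GET.
  curl -sS -G https://api.anthropic.com/v1/organizations/workspaces \
      -H 'anthropic-version: 2026-10-21' \
      -H "Authorization: Bearer $ANTHROPIC_API_KEY" \
      -d include_archived=true \
      -d limit=1000 \
      "$@"
}
```

For example, `list_workspaces_filtered 'ids[]' wrkspc_01AbCdEfGhJkLmNpQrStUvWx` looks up one Workspace even if it is archived. The sketch raises `limit` because the default of `20` would split a long ID list across several pages.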

## Headers

- `"anthropic-version": optional string`

  The version of the Claude API you want to use.

  Read more about [versioning and our version history](https://platform.claude.com/docs/en/api/versioning?sdk=http).

## Returns

- `data: array of Workspace`

  - `type: "workspace"`

    Object type.

    For Workspaces, this is always `"workspace"`.

    default: workspace

  - `id: string`

    ID of the Workspace.

  - `archived_at: string or null`

    RFC 3339 datetime string indicating when the Workspace was archived, or `null` if the Workspace is not archived.

    format: date-time

  - `compartment_id: string`

    Identifier for this Workspace's encryption compartment. When you configure an
    AWS KMS customer-managed encryption key (CMEK) that isn't bound to a user
    profile, reference this value in your KMS key-policy condition to scope the key
    to this compartment. On GCP and Azure, Anthropic enforces the compartment
    binding automatically, so you do not need to reference this value in your key
    configuration.

    See the CMEK integration guide for the required key configuration. Unless your
    organization is on Claude Platform on AWS, that configuration includes a
    separate value used during key validation. On Claude Platform on AWS there is no
    separate validation value: your organization's own key is validated against this
    Workspace's `compartment_id` when the key is attached. If the key policy uses the
    compartment condition, add this value to the policy before attaching the key.

  - `created_at: string`

    RFC 3339 datetime string indicating when the Workspace was created.

    format: date-time

  - `data_residency: DataResidency`

    Data residency configuration.

    - `allowed_inference_geos: array of AllowedInferenceGeo or "unrestricted"`

      Permitted inference geo values. `"unrestricted"` means all geos are allowed.

      - `Geos = array of AllowedInferenceGeo`

        - `"global"`

        - `"us"`

      - `"unrestricted"`

    - `default_inference_geo: "global" or "us"`

      Inference geo applied when a request does not specify one.

      - `"global"`

      - `"us"`

    - `workspace_geo: "us"`

      Geographic region where the Workspace's data is stored. Immutable after creation.

  - `display_color: string`

    Hex color code representing the Workspace in the Anthropic Console.

  - `external_key_id: string or null`

    ID of the customer-managed encryption key (CMEK) configuration to use for this
    Workspace. Setting this field requires CMEK to be enabled for your
    organization. When set, data stored for this Workspace is encrypted with the
    referenced key. Create key configurations with the External Keys API.

    On Claude Platform on AWS, the value for an AWS KMS key is the key's ARN, and
    your organization's own key must be a single-Region key in the same Region as
    the Workspace. If that key is outside the Workspace's AWS account, it can be
    attached only by updating an active Workspace. On that platform the key is
    validated against this Workspace when it is attached, so a key-policy problem is
    reported as an error on the request that attaches the key.

    This field is write-once: after a key is attached to a Workspace, it cannot be
    detached or replaced. To rotate key material, rotate the underlying key in your
    cloud KMS; the `external_key_id` stays the same.

  - `name: string`

    Name of the Workspace.

  - `tags: map[string]`

    User-defined tags as string key-value pairs. Keys may not begin with `anthropic`.

  - `user_profile_id: string or null`

    ID of the user profile attached to the Workspace, or `null` if it has none. Every inference request through a Workspace that has a user profile must name that profile.

- `first_id: string or null`

  First ID in the `data` list. Can be used as the `before_id` for the previous page.

- `has_more: boolean`

  Whether there are more results in the requested page direction.

- `last_id: string or null`

  Last ID in the `data` list. Can be used as the `after_id` for the next page.
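
Together, `has_more` and `last_id` are enough to walk forward through every page. A minimal sketch, assuming `jq` is installed; the function name `list_all_workspace_ids` is hypothetical.

```bash
# Hypothetical helper: print the ID of every Workspace, one per line.
# Assumption: jq is available for JSON parsing.
list_all_workspace_ids() {
  local cursor="" page
  while :; do
    # ${cursor:+...} expands to nothing on the first request, so no after_id is sent.
    page=$(curl -sS --fail -G https://api.anthropic.com/v1/organizations/workspaces \
        -H 'anthropic-version: 2026-10-21' \
        -H "Authorization: Bearer $ANTHROPIC_API_KEY" \
        -d include_archived=true \
        -d include_default=true \
        -d limit=1000 \
        ${cursor:+-d "after_id=$cursor"}) || return 1

    printf '%s\n' "$page" | jq -r '.data[].id'

    # Stop when the API reports no further results in this direction.
    [ "$(printf '%s\n' "$page" | jq -r '.has_more')" = true ] || break

    # last_id can be null; treat that as the end instead of looping forever.
    cursor=$(printf '%s\n' "$page" | jq -r '.last_id // empty')
    [ -n "$cursor" ] || break
  done
}
```

Paging backward would follow the same pattern with `first_id` passed as `before_id`, except when filtering by `user_profile_ids[]`, which supports forward paging only.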

## Example

```bash
curl https://api.anthropic.com/v1/organizations/workspaces \
    -H 'anthropic-version: 2026-10-21' \
    -H "Authorization: Bearer $ANTHROPIC_API_KEY"
```

### Response (200)

```json
{
  "data": [
    {
      "id": "wrkspc_01AbCdEfGhJkLmNpQrStUvWx",
      "archived_at": "2024-11-01T23:59:27.427722Z",
      "compartment_id": "f8a7b6c5-4d3e-4f1a-8b9c-0d1e2f3a4b5c",
      "created_at": "2024-10-30T23:58:27.427722Z",
      "data_residency": {
        "allowed_inference_geos": "unrestricted",
        "default_inference_geo": "global",
        "workspace_geo": "us"
      },
      "display_color": "#6C5BB9",
      "external_key_id": "ekey_01SDCCSbTxrXDpWc1phhtcfK",
      "name": "Workspace Name",
      "tags": {
        "env": "prod",
        "team": "platform"
      },
      "type": "workspace",
      "user_profile_id": "uprof_01SDCCSbTxrXDpWc1phhtcfK"
    }
  ],
  "first_id": "first_id",
  "has_more": true,
  "last_id": "last_id"
}
```
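
Several response fields need care when parsed: `archived_at` and `external_key_id` can be `null`, and `allowed_inference_geos` is either an array or the string `"unrestricted"`. One way to handle these cases is sketched below, assuming `jq` is installed. The name `summarize_workspaces` and the labels `active`, `archived`, and `none` are hypothetical and not part of the API.

```bash
# Hypothetical helper: read a response on stdin and print one tab-separated
# row per Workspace. Assumption: jq is available.
# Columns: id, name, status, allowed geos, external key ID, compartment ID.
summarize_workspaces() {
  jq -r '
    .data[]
    | [ .id,
        .name,
        (if .archived_at == null then "active" else "archived" end),
        (.data_residency.allowed_inference_geos
          | if type == "array" then join(",") else . end),
        (.external_key_id // "none"),
        .compartment_id ]
    | @tsv'
}
```

Piping the sample response into `summarize_workspaces` prints a single row with status `archived` and allowed geos `unrestricted`.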

## Example (Claude Platform on AWS)

```bash
curl "https://aws-external-anthropic.$AWS_REGION.api.aws/v1/organizations/workspaces" \
    -H 'anthropic-version: 2026-10-21' \
    --aws-sigv4 "aws:amz:$AWS_REGION:aws-external-anthropic" \
    --user "$AWS_ACCESS_KEY_ID:$AWS_SECRET_ACCESS_KEY" \
    -H "x-amz-security-token: $AWS_SESSION_TOKEN" \
    -H "anthropic-workspace-id: $ANTHROPIC_AWS_WORKSPACE_ID"
```

## Example (Google Cloud, Anthropic managed)

```bash
curl "https://claude.googleapis.com/v1/projects/$ANTHROPIC_GOOGLE_CLOUD_PROJECT/locations/global/claudeOrganization/invoke/v1/organizations/workspaces" \
    -H 'anthropic-version: 2026-10-21' \
    -H "Authorization: Bearer $(gcloud auth application-default print-access-token)"
```
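
If `gcloud` fails inside the inline `$(...)`, curl still runs and sends an empty bearer token. A minimal sketch that fetches the token first and stops on failure follows. The function name `list_workspaces_gcp` is hypothetical.

```bash
# Hypothetical helper: extra arguments are passed to curl as query parameters.
list_workspaces_gcp() {
  local token
  # Assign separately from `local` so a gcloud failure is not masked.
  token=$(gcloud auth application-default print-access-token) || return 1

  curl -sS -G "https://claude.googleapis.com/v1/projects/$ANTHROPIC_GOOGLE_CLOUD_PROJECT/locations/global/claudeOrganization/invoke/v1/organizations/workspaces" \
      -H 'anthropic-version: 2026-10-21' \
      -H "Authorization: Bearer $token" \
      "$@"
}
```

For example, `list_workspaces_gcp -d include_default=true -d limit=100` requests up to 100 Workspaces, including the default one.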