---
title: List Workspaces For Service Account
url: https://platform.claude.com/docs/en/api/organization/service_accounts/workspaces/list
---

# List Workspaces For Service Account

**GET** `/v1/organizations/service_accounts/{service_account_id}/workspaces`

**Requires an OAuth access token with the `org:admin` scope**, from `ant auth login --scope org:admin` or a workload identity federation rule; Admin API keys are not accepted. See [Manage WIF with the Admin API](https://platform.claude.com/docs/en/manage-claude/wif-admin-api?sdk=http).

List the workspaces a service account is a member of.

Each entry includes the service account's `workspace_role` in that
workspace. To paginate, set `limit` and pass the previous response's
`next_page` cursor as `page`.

When the service account has no explicit default-workspace membership, the
implicit membership (`implicit: true`) is returned as the first entry on
the first page. With `limit=1`, the first page may therefore return up to 2
entries (the implicit entry plus one explicit membership) so that a
pagination cursor can be derived.

Memberships are returned only while the service account is active. Without
a `page` cursor, an archived service account returns an empty list.

A `page` cursor that does not match an active membership returns a 400
invalid-request error. A cursor stops matching when the membership is
removed, the workspace is deleted, or the service account is archived. To
recover, restart pagination from the first page.
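
The pagination and recovery rules above can be sketched as a small shell function. This is a minimal sketch, not an official client: the function name `list_workspace_ids`, the variable `ANTHROPIC_OAUTH_TOKEN`, and the cap of 3 restarts are hypothetical, and it assumes that any 400 received while sending a cursor means the cursor is stale.

```bash
# Hypothetical helper: print every workspace ID for one service account.
# Assumes ANTHROPIC_OAUTH_TOKEN (hypothetical name) holds an org:admin OAuth token.
list_workspace_ids() {
  local url="https://api.anthropic.com/v1/organizations/service_accounts/$1/workspaces"
  local cursor="" ids="" restarts=0 response status body page_ids

  while :; do
    # Send `page` only when a cursor is present; the first request omits it.
    if [ -n "$cursor" ]; then set -- --data-urlencode "page=$cursor"; else set --; fi

    # -w appends the HTTP status code as the last line of output.
    response=$(curl -sS -G "$url" -d limit=100 "$@" \
      -H 'anthropic-version: 2026-10-21' \
      -H "Authorization: Bearer $ANTHROPIC_OAUTH_TOKEN" \
      -w '\n%{http_code}') || return 1
    status=$(printf '%s\n' "$response" | tail -n 1)
    body=$(printf '%s\n' "$response" | sed '$d')

    # Assumption: a 400 with a cursor means it is stale. Discard results and restart.
    if [ "$status" = 400 ] && [ -n "$cursor" ] && [ "$restarts" -lt 3 ]; then
      cursor=""
      ids=""
      restarts=$((restarts + 1))
      continue
    fi
    if [ "$status" != 200 ]; then
      echo "HTTP $status: $body" >&2
      return 1
    fi

    # Split on commas so each field sits on its own line, then extract the IDs.
    page_ids=$(printf '%s\n' "$body" | tr ',' '\n' |
      sed -n 's/.*"workspace_id": *"\([^"]*\)".*/\1/p')
    ids=$(printf '%s\n%s' "$ids" "$page_ids")

    # A null next_page does not match the pattern, which ends the loop.
    cursor=$(printf '%s\n' "$body" |
      sed -n 's/.*"next_page": *"\([^"]*\)".*/\1/p')
    [ -n "$cursor" ] || break
  done

  # Drop blank lines left by the first or an empty page.
  printf '%s\n' "$ids" | sed '/^$/d'
}
```

Call it as `list_workspace_ids "$SERVICE_ACCOUNT_ID"`. Results are buffered and printed only at the end so that a restart does not emit duplicate IDs. The `sed` extraction keeps the sketch dependency-free; a JSON-aware tool such as `jq` is sturdier.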

## Path parameters

- `service_account_id: string`

  ID of the service account.

## Query parameters

- `limit: optional number`

  Number of results per page.

  default: 20, minimum: 1, maximum: 100

- `page: optional string`

  Opaque cursor from a previous response's `next_page`.
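
One way to pass these parameters is sketched here: check `limit` against the documented range locally and URL-encode the cursor, since its contents are opaque. The function name `fetch_workspaces_page` and the variable `ANTHROPIC_OAUTH_TOKEN` are hypothetical.

```bash
# Hypothetical helper: fetch_workspaces_page <service_account_id> [limit] [cursor]
# Assumes ANTHROPIC_OAUTH_TOKEN (hypothetical name) holds an org:admin OAuth token.
fetch_workspaces_page() {
  local id="$1" limit="${2:-20}" cursor="${3:-}"

  # Reject non-numeric values, then enforce the documented 1 to 100 range.
  case "$limit" in
    *[!0-9]*) echo "limit must be a number" >&2; return 2 ;;
  esac
  if [ "$limit" -lt 1 ] || [ "$limit" -gt 100 ]; then
    echo "limit must be between 1 and 100" >&2
    return 2
  fi

  # -G sends -d and --data-urlencode values as query parameters.
  set -- -d "limit=$limit"
  if [ -n "$cursor" ]; then
    set -- "$@" --data-urlencode "page=$cursor"
  fi

  curl -sS -G \
    "https://api.anthropic.com/v1/organizations/service_accounts/$id/workspaces" \
    "$@" \
    -H 'anthropic-version: 2026-10-21' \
    -H "Authorization: Bearer $ANTHROPIC_OAUTH_TOKEN"
}
```

For example, `fetch_workspaces_page "$SERVICE_ACCOUNT_ID" 50 "$NEXT_PAGE"` requests up to 50 results after the cursor stored in the hypothetical `NEXT_PAGE` variable.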

## Headers

- `"anthropic-version": optional string`

  The version of the Claude API you want to use.

  Read more about [versioning and our version history](https://platform.claude.com/docs/en/api/versioning?sdk=http).

## Returns

- `data: array of ServiceAccountWorkspaceMember`

  - `type: "service_account_workspace_member"`

    default: service_account_workspace_member

  - `created_by_actor_id: string or null`

    Tagged ID (`user_...`/`svac_...`) of the actor who created this membership.

  - `implicit: boolean or null`

    True when this is the implicit default-workspace membership, which every service account has when it has no explicit default-workspace membership. Implicit memberships have role `workspace_user` and cannot be removed.

  - `service_account_id: string`

    Tagged service account ID (`svac_...`).

  - `workspace_id: string`

    Tagged workspace ID (`wrkspc_...`).

  - `workspace_role: WorkspaceRole`

    Role of the service account in this workspace. Service accounts cannot hold the `workspace_billing` role.

    - `"workspace_admin"`

    - `"workspace_billing"`

    - `"workspace_developer"`

    - `"workspace_restricted_developer"`

    - `"workspace_user"`

- `next_page: string or null`

  Opaque cursor for the next page, or null when there are no more results.
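
Because implicit memberships cannot be removed, it can help to label them when reading a response. This minimal sketch does so with the hypothetical function `summarize_memberships`. It assumes each `data` entry is a flat object with the fields above, and it treats an `implicit` value of null as explicit.

```bash
# Hypothetical helper: read a response on stdin and print one tab-separated
# line per membership: workspace_id, workspace_role, implicit or explicit.
summarize_memberships() {
  # Strip whitespace, then split on "}" (assumes flat entries) for one entry per line.
  tr -d ' \t\r\n' | tr '}' '\n' | while IFS= read -r entry; do
    ws=$(printf '%s\n' "$entry" | sed -n 's/.*"workspace_id":"\([^"]*\)".*/\1/p')
    [ -n "$ws" ] || continue  # Skip fragments that are not memberships.
    role=$(printf '%s\n' "$entry" | sed -n 's/.*"workspace_role":"\([^"]*\)".*/\1/p')

    # Assumption: only a literal true counts as implicit; false and null do not.
    case "$entry" in
      *'"implicit":true'*) kind=implicit ;;
      *) kind=explicit ;;
    esac
    printf '%s\t%s\t%s\n' "$ws" "$role" "$kind"
  done
}
```

Pipe a response body into it, for example `summarize_memberships < response.json`, where `response.json` is a hypothetical saved response.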

## Example

```bash
curl https://api.anthropic.com/v1/organizations/service_accounts/$SERVICE_ACCOUNT_ID/workspaces \
    -H 'anthropic-version: 2026-10-21' \
    -H "Authorization: Bearer $ANTHROPIC_API_KEY"
```

### Response (200)

```json
{
  "data": [
    {
      "created_by_actor_id": "created_by_actor_id",
      "implicit": true,
      "service_account_id": "service_account_id",
      "type": "service_account_workspace_member",
      "workspace_id": "workspace_id",
      "workspace_role": "workspace_admin"
    }
  ],
  "next_page": "next_page"
}
```