---
title: Members
url: https://platform.claude.com/docs/en/api/organization/workspaces/members
---

# Members

## List Workspace Members

**GET** `/v1/organizations/workspaces/{workspace_id}/members`

Lists the members of a Workspace, one page at a time.

### Path parameters

- `workspace_id: string`

  ID of the Workspace.

### Query parameters

- `after_id: optional string`

  ID of the object to use as a cursor for pagination. When provided, returns the page of results immediately after this object.

- `before_id: optional string`

  ID of the object to use as a cursor for pagination. When provided, returns the page of results immediately before this object.

- `limit: optional number`

  Number of items to return per page.

  Defaults to `20`. Ranges from `1` to `1000`.

  default: 20, minimum: 1, maximum: 1000
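As a minimal sketch of how these parameters combine, the hypothetical helper `members_url` prints the request URL for one page.

```bash
# Hypothetical helper: print the list URL for one page of members.
# Usage: members_url WORKSPACE_ID [LIMIT] [after_id|before_id CURSOR]
members_url() {
  local workspace_id="$1" limit="${2:-20}" direction="${3:-}" cursor="${4:-}" url

  # Enforce the documented range of 1 to 1000 before sending anything.
  case "$limit" in
    *[!0-9]*) echo "limit must be an integer" >&2; return 1 ;;
  esac
  if [ "$limit" -lt 1 ] || [ "$limit" -gt 1000 ]; then
    echo "limit must be between 1 and 1000" >&2
    return 1
  fi

  url="https://api.anthropic.com/v1/organizations/workspaces/${workspace_id}/members?limit=${limit}"

  # Append the cursor, if one was given.
  case "$direction" in
    '') ;;
    after_id|before_id) url="${url}&${direction}=${cursor}" ;;
    *) echo "cursor must be after_id or before_id" >&2; return 1 ;;
  esac

  printf '%s\n' "$url"
}

members_url wrkspc_01AbCdEfGhJkLmNpQrStUvWx 100
```

Quote the resulting URL when passing it to `curl`, because an unquoted `&` ends the shell command.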

### Headers

- `"anthropic-version": optional string`

  The version of the Claude API you want to use.

  Read more about [versioning and our version history](https://platform.claude.com/docs/en/api/versioning?sdk=http).

### Returns

- `data: array of WorkspaceMember`

  - `type: "workspace_member"`

    Object type.

    For Workspace Members, this is always `"workspace_member"`.

    default: workspace_member

  - `user_id: string`

    ID of the User.

  - `workspace_id: string`

    ID of the Workspace.

  - `workspace_role: WorkspaceRole`

    Role of the Workspace Member.

    - `"workspace_admin"`

    - `"workspace_billing"`

    - `"workspace_developer"`

    - `"workspace_restricted_developer"`

    - `"workspace_user"`

- `first_id: string or null`

  First ID in the `data` list. Can be used as the `before_id` for the previous page.

- `has_more: boolean`

  Indicates whether there are more results in the requested page direction.

- `last_id: string or null`

  Last ID in the `data` list. Can be used as the `after_id` for the next page.
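One way to use these pagination fields is to pass `last_id` as `after_id` until `has_more` is false. The sketch below does this in a hypothetical function, `list_all_member_ids`. It matches JSON fields with `grep` and `sed`, which assumes the values contain no escaped quotes; a JSON parser such as `jq` is more robust.

```bash
# Hypothetical helper: print the user_id of every member, one per line.
# Usage: list_all_member_ids WORKSPACE_ID
list_all_member_ids() {
  local workspace_id="$1" cursor="" page

  while :; do
    # -G appends the --data-urlencode pairs as a query string.
    # after_id is sent only once a cursor is known.
    page=$(curl -sS --fail -G \
      "https://api.anthropic.com/v1/organizations/workspaces/${workspace_id}/members" \
      -H 'anthropic-version: 2026-10-21' \
      -H "Authorization: Bearer $ANTHROPIC_API_KEY" \
      --data-urlencode 'limit=1000' \
      ${cursor:+--data-urlencode "after_id=$cursor"}) || return 1

    # Assumption: values contain no escaped quotes.
    printf '%s\n' "$page" | grep -o '"user_id": *"[^"]*"' | cut -d '"' -f 4

    # Stop on the last page.
    case "$page" in
      *'"has_more": true'*|*'"has_more":true'*) ;;
      *) return 0 ;;
    esac

    # Treat last_id as an opaque cursor; fail rather than loop if it is missing.
    cursor=$(printf '%s\n' "$page" | sed -n 's/.*"last_id": *"\([^"]*\)".*/\1/p')
    [ -n "$cursor" ] || return 1
  done
}
```

To page backward instead, send `first_id` as `before_id`.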

### Example

```bash
curl "https://api.anthropic.com/v1/organizations/workspaces/$WORKSPACE_ID/members" \
    -H 'anthropic-version: 2026-10-21' \
    -H "Authorization: Bearer $ANTHROPIC_API_KEY"
```

#### Response (200)

```json
{
  "data": [
    {
      "type": "workspace_member",
      "user_id": "user_01WxYzAbCdEfGhJkMnPqRsTu",
      "workspace_id": "wrkspc_01AbCdEfGhJkLmNpQrStUvWx",
      "workspace_role": "workspace_admin"
    }
  ],
  "first_id": "first_id",
  "has_more": true,
  "last_id": "last_id"
}
```

## Create Workspace Member

**POST** `/v1/organizations/workspaces/{workspace_id}/members`

Adds a User to a Workspace with the specified role.

### Path parameters

- `workspace_id: string`

  ID of the Workspace.

### Headers

- `"anthropic-version": optional string`

  The version of the Claude API you want to use.

  Read more about [versioning and our version history](https://platform.claude.com/docs/en/api/versioning?sdk=http).

### Body parameters

- `user_id: string`

  ID of the User.

- `workspace_role: NoBillingWorkspaceRole`

  Role of the new Workspace Member. Cannot be `workspace_billing`.

  - `"workspace_admin"`

  - `"workspace_developer"`

  - `"workspace_restricted_developer"`

  - `"workspace_user"`
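Because `workspace_billing` is not allowed here, a client can reject it before sending the request. A minimal sketch, using a hypothetical helper `create_member_body` and assuming User IDs need no JSON escaping:

```bash
# Hypothetical helper: print the JSON body for Create Workspace Member.
# Usage: create_member_body USER_ID ROLE
create_member_body() {
  local user_id="$1" role="$2"

  # Accept only the four NoBillingWorkspaceRole values.
  case "$role" in
    workspace_admin|workspace_developer|workspace_restricted_developer|workspace_user) ;;
    *) echo "role not allowed on create: $role" >&2; return 1 ;;
  esac

  # Assumption: user_id contains no characters that need JSON escaping.
  printf '{"user_id": "%s", "workspace_role": "%s"}\n' "$user_id" "$role"
}

create_member_body user_01WxYzAbCdEfGhJkMnPqRsTu workspace_user
# prints {"user_id": "user_01WxYzAbCdEfGhJkMnPqRsTu", "workspace_role": "workspace_user"}
```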

### Returns

- `WorkspaceMember object`

  - `type: "workspace_member"`

    Object type.

    For Workspace Members, this is always `"workspace_member"`.

    default: workspace_member

  - `user_id: string`

    ID of the User.

  - `workspace_id: string`

    ID of the Workspace.

  - `workspace_role: WorkspaceRole`

    Role of the Workspace Member.

    - `"workspace_admin"`

    - `"workspace_billing"`

    - `"workspace_developer"`

    - `"workspace_restricted_developer"`

    - `"workspace_user"`

### Errors

Any method can also return the general [HTTP errors](https://platform.claude.com/docs/en/api/errors?sdk=http).

Each code below is the value of `error.details.error_code` in the response body.

- `workspace_member_limit_exceeded` (HTTP status 400)

  The workspace has reached the member limit that Anthropic set for it.

- `sandbox_egress_restricted` (HTTP status 403)

  The request came from a Claude sandbox with restricted network access, and such sandboxes are not allowed to make this request. Send it from outside the sandbox, or from a sandbox with unrestricted network access.
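A caller might branch on these codes as sketched below. The function name `add_member` and its exit statuses (`2`, `3`, `1`) are hypothetical. The sketch also assumes that `error_code` appears at most once in the response body and that the arguments need no JSON escaping.

```bash
# Hypothetical helper: create a member and map known error codes to exit statuses.
# Usage: add_member WORKSPACE_ID USER_ID ROLE
add_member() {
  local workspace_id="$1" user_id="$2" role="$3" response http_status body code

  # -w appends the HTTP status on its own final line.
  # Assumption: user_id and role need no JSON escaping.
  response=$(curl -sS -w '\n%{http_code}' \
    "https://api.anthropic.com/v1/organizations/workspaces/${workspace_id}/members" \
    -H 'Content-Type: application/json' \
    -H 'anthropic-version: 2026-10-21' \
    -H "Authorization: Bearer $ANTHROPIC_API_KEY" \
    -d "{\"user_id\": \"${user_id}\", \"workspace_role\": \"${role}\"}") || return 1

  http_status=$(printf '%s\n' "$response" | tail -n 1)
  body=$(printf '%s\n' "$response" | sed '$d')

  if [ "$http_status" = 200 ]; then
    printf '%s\n' "$body"
    return 0
  fi

  # Assumption: error.details.error_code is the only "error_code" key in the body.
  code=$(printf '%s\n' "$body" | sed -n 's/.*"error_code": *"\([^"]*\)".*/\1/p')
  case "$code" in
    workspace_member_limit_exceeded) echo "member limit reached" >&2; return 2 ;;
    sandbox_egress_restricted) echo "blocked by sandbox network policy" >&2; return 3 ;;
    *) echo "request failed with HTTP $http_status" >&2; return 1 ;;
  esac
}
```

The function omits `--fail` so that the error body stays available for inspection.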

### Example

```bash
curl "https://api.anthropic.com/v1/organizations/workspaces/$WORKSPACE_ID/members" \
    -H 'Content-Type: application/json' \
    -H 'anthropic-version: 2026-10-21' \
    -H "Authorization: Bearer $ANTHROPIC_API_KEY" \
    -d '{
          "user_id": "user_01WxYzAbCdEfGhJkMnPqRsTu",
          "workspace_role": "workspace_admin"
        }'
```

#### Response (200)

```json
{
  "type": "workspace_member",
  "user_id": "user_01WxYzAbCdEfGhJkMnPqRsTu",
  "workspace_id": "wrkspc_01AbCdEfGhJkLmNpQrStUvWx",
  "workspace_role": "workspace_admin"
}
```

## Get Workspace Member

**GET** `/v1/organizations/workspaces/{workspace_id}/members/{user_id}`

Retrieves a single Workspace Member, including the member's role.

### Path parameters

- `workspace_id: string`

  ID of the Workspace.

- `user_id: string`

  ID of the User.

### Headers

- `"anthropic-version": optional string`

  The version of the Claude API you want to use.

  Read more about [versioning and our version history](https://platform.claude.com/docs/en/api/versioning?sdk=http).

### Returns

- `WorkspaceMember object`

  - `type: "workspace_member"`

    Object type.

    For Workspace Members, this is always `"workspace_member"`.

    default: workspace_member

  - `user_id: string`

    ID of the User.

  - `workspace_id: string`

    ID of the Workspace.

  - `workspace_role: WorkspaceRole`

    Role of the Workspace Member.

    - `"workspace_admin"`

    - `"workspace_billing"`

    - `"workspace_developer"`

    - `"workspace_restricted_developer"`

    - `"workspace_user"`

### Example

```bash
curl "https://api.anthropic.com/v1/organizations/workspaces/$WORKSPACE_ID/members/$USER_ID" \
    -H 'anthropic-version: 2026-10-21' \
    -H "Authorization: Bearer $ANTHROPIC_API_KEY"
```

#### Response (200)

```json
{
  "type": "workspace_member",
  "user_id": "user_01WxYzAbCdEfGhJkMnPqRsTu",
  "workspace_id": "wrkspc_01AbCdEfGhJkLmNpQrStUvWx",
  "workspace_role": "workspace_admin"
}
```
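Scripts often need only the role from this response. A minimal sketch, using a hypothetical helper `member_role` and assuming the response has the shape shown above:

```bash
# Hypothetical helper: print the workspace_role of one member.
# Usage: member_role WORKSPACE_ID USER_ID
member_role() {
  local workspace_id="$1" user_id="$2" response

  # --fail makes curl exit non-zero on HTTP 400 and above.
  response=$(curl -sS --fail \
    "https://api.anthropic.com/v1/organizations/workspaces/${workspace_id}/members/${user_id}" \
    -H 'anthropic-version: 2026-10-21' \
    -H "Authorization: Bearer $ANTHROPIC_API_KEY") || return 1

  # Assumption: the body is a single WorkspaceMember object.
  printf '%s\n' "$response" | sed -n 's/.*"workspace_role": *"\([^"]*\)".*/\1/p'
}
```

For example, `[ "$(member_role "$WORKSPACE_ID" "$USER_ID")" = workspace_admin ]` succeeds only when the member is a Workspace admin.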

## Update Workspace Member

**POST** `/v1/organizations/workspaces/{workspace_id}/members/{user_id}`

Changes the role of a Workspace Member.

### Path parameters

- `workspace_id: string`

  ID of the Workspace.

- `user_id: string`

  ID of the User.

### Headers

- `"anthropic-version": optional string`

  The version of the Claude API you want to use.

  Read more about [versioning and our version history](https://platform.claude.com/docs/en/api/versioning?sdk=http).

### Body parameters

- `workspace_role: WorkspaceRole`

  New workspace role for the User.

  - `"workspace_admin"`

  - `"workspace_billing"`

  - `"workspace_developer"`

  - `"workspace_restricted_developer"`

  - `"workspace_user"`
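Unlike Create Workspace Member, this parameter lists all five roles, including `workspace_billing`. The sketch below checks the role against that list, sends the update, and confirms the result. The name `update_member_role` is hypothetical, and the final check assumes the response reports the newly applied role.

```bash
# Hypothetical helper: change a member's role and confirm the result.
# Usage: update_member_role WORKSPACE_ID USER_ID ROLE
update_member_role() {
  local workspace_id="$1" user_id="$2" role="$3" response applied

  # Accept only the five WorkspaceRole values.
  case "$role" in
    workspace_admin|workspace_billing|workspace_developer) ;;
    workspace_restricted_developer|workspace_user) ;;
    *) echo "unknown role: $role" >&2; return 1 ;;
  esac

  # -d makes curl send a POST request.
  response=$(curl -sS --fail \
    "https://api.anthropic.com/v1/organizations/workspaces/${workspace_id}/members/${user_id}" \
    -H 'Content-Type: application/json' \
    -H 'anthropic-version: 2026-10-21' \
    -H "Authorization: Bearer $ANTHROPIC_API_KEY" \
    -d "{\"workspace_role\": \"${role}\"}") || return 1

  # Assumption: the returned WorkspaceMember carries the new role.
  applied=$(printf '%s\n' "$response" | sed -n 's/.*"workspace_role": *"\([^"]*\)".*/\1/p')
  [ "$applied" = "$role" ]
}
```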

### Returns

- `WorkspaceMember object`

  - `type: "workspace_member"`

    Object type.

    For Workspace Members, this is always `"workspace_member"`.

    default: workspace_member

  - `user_id: string`

    ID of the User.

  - `workspace_id: string`

    ID of the Workspace.

  - `workspace_role: WorkspaceRole`

    Role of the Workspace Member.

    - `"workspace_admin"`

    - `"workspace_billing"`

    - `"workspace_developer"`

    - `"workspace_restricted_developer"`

    - `"workspace_user"`

### Errors

Any method can also return the general [HTTP errors](https://platform.claude.com/docs/en/api/errors?sdk=http).

Each code below is the value of `error.details.error_code` in the response body.

- `workspace_member_limit_exceeded` (HTTP status 400)

  The workspace has reached the member limit that Anthropic set for it.

- `sandbox_egress_restricted` (HTTP status 403)

  The request came from a Claude sandbox with restricted network access, and such sandboxes are not allowed to make this request. Send it from outside the sandbox, or from a sandbox with unrestricted network access.

### Example

```bash
curl "https://api.anthropic.com/v1/organizations/workspaces/$WORKSPACE_ID/members/$USER_ID" \
    -H 'Content-Type: application/json' \
    -H 'anthropic-version: 2026-10-21' \
    -H "Authorization: Bearer $ANTHROPIC_API_KEY" \
    -d '{
          "workspace_role": "workspace_admin"
        }'
```

#### Response (200)

```json
{
  "type": "workspace_member",
  "user_id": "user_01WxYzAbCdEfGhJkMnPqRsTu",
  "workspace_id": "wrkspc_01AbCdEfGhJkLmNpQrStUvWx",
  "workspace_role": "workspace_admin"
}
```

## Delete Workspace Member

**DELETE** `/v1/organizations/workspaces/{workspace_id}/members/{user_id}`

Removes a User from a Workspace.

### Path parameters

- `workspace_id: string`

  ID of the Workspace.

- `user_id: string`

  ID of the User.

### Headers

- `"anthropic-version": optional string`

  The version of the Claude API you want to use.

  Read more about [versioning and our version history](https://platform.claude.com/docs/en/api/versioning?sdk=http).

### Returns

- `type: "workspace_member_deleted"`

  Deleted object type.

  For Workspace Members, this is always `"workspace_member_deleted"`.

  default: workspace_member_deleted

- `user_id: string`

  ID of the User.

- `workspace_id: string`

  ID of the Workspace.

### Errors

Any method can also return the general [HTTP errors](https://platform.claude.com/docs/en/api/errors?sdk=http).

Each code below is the value of `error.details.error_code` in the response body.

- `sandbox_egress_restricted` (HTTP status 403)

  The request came from a Claude sandbox with restricted network access, and such sandboxes are not allowed to make this request. Send it from outside the sandbox, or from a sandbox with unrestricted network access.

### Example

```bash
curl "https://api.anthropic.com/v1/organizations/workspaces/$WORKSPACE_ID/members/$USER_ID" \
    -X DELETE \
    -H 'anthropic-version: 2026-10-21' \
    -H "Authorization: Bearer $ANTHROPIC_API_KEY"
```

#### Response (200)

```json
{
  "type": "workspace_member_deleted",
  "user_id": "user_01WxYzAbCdEfGhJkMnPqRsTu",
  "workspace_id": "wrkspc_01AbCdEfGhJkLmNpQrStUvWx"
}
```
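Each request removes one User, so removing several takes a loop. A minimal sketch, using a hypothetical helper `remove_members` and assuming that `"workspace_member_deleted"` appears in the body only when the deletion succeeds:

```bash
# Hypothetical helper: remove several Users from a Workspace.
# Usage: remove_members WORKSPACE_ID USER_ID...
remove_members() {
  local workspace_id="$1" user_id response failed=0
  shift

  for user_id in "$@"; do
    response=$(curl -sS -X DELETE \
      "https://api.anthropic.com/v1/organizations/workspaces/${workspace_id}/members/${user_id}" \
      -H 'anthropic-version: 2026-10-21' \
      -H "Authorization: Bearer $ANTHROPIC_API_KEY") || response=""

    # Assumption: only a successful delete returns this type value.
    case "$response" in
      *'"workspace_member_deleted"'*) echo "removed $user_id" ;;
      *) echo "failed to remove $user_id" >&2; failed=1 ;;
    esac
  done

  # Non-zero if any removal failed.
  return "$failed"
}
```

The loop continues after a failure, so one bad ID does not block the remaining removals.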

## Domain types

### Member Remove Response

- `MemberRemoveResponse object`

  - `type: "workspace_member_deleted"`

    Deleted object type.

    For Workspace Members, this is always `"workspace_member_deleted"`.

    default: workspace_member_deleted

  - `user_id: string`

    ID of the User.

  - `workspace_id: string`

    ID of the Workspace.