---
title: Members
url: https://platform.claude.com/docs/en/api/organization/rbac_groups/members
---

# Members

## List RBAC Group Members

**GET** `/v1/organizations/rbac_groups/{rbac_group_id}/members`

List the members of an RBAC Group. Results are paginated.

The RBAC Groups API is available to Claude Enterprise organizations only.

### Path parameters

- `rbac_group_id: string`

  ID of the RBAC Group.

### Query parameters

- `limit: optional number`

  Number of items to return per page.

  Defaults to `20`. Ranges from `1` to `1000`.

  default: 20, minimum: 1, maximum: 1000

- `page: optional string`

  Set to the `next_page` token from the previous response to retrieve the next page. Omit on the first request.
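
A minimal sketch of passing both query parameters, assuming `ANTHROPIC_API_KEY` is set. The function name `fetch_members_page` is hypothetical; the URL and headers are copied from the `curl` examples on this page.

```bash
# Hypothetical helper: fetch one page of members.
# Usage: fetch_members_page GROUP_ID LIMIT [PAGE_TOKEN]
fetch_members_page() {
  local group_id="$1" limit="$2" page="${3:-}"

  # Reject anything that is not an integer in the documented 1 to 1000 range.
  if ! [ "$limit" -ge 1 ] 2>/dev/null || ! [ "$limit" -le 1000 ] 2>/dev/null; then
    echo "limit must be an integer from 1 to 1000" >&2
    return 2
  fi

  # Reuse the positional parameters as the list of query arguments.
  set -- --data-urlencode "limit=$limit"
  if [ -n "$page" ]; then
    set -- "$@" --data-urlencode "page=$page"
  fi

  # -G moves the encoded data into the query string and sends a GET.
  curl -sS -G "https://api.anthropic.com/v1/organizations/rbac_groups/$group_id/members" \
    "$@" \
    -H 'anthropic-version: 2026-10-21' \
    -H "Authorization: Bearer $ANTHROPIC_API_KEY"
}
```

For example, `fetch_members_page "$RBAC_GROUP_ID" 100` requests the first 100 members. URL-encoding `page` avoids assuming anything about which characters the token contains.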

### Headers

- `"anthropic-version": optional string`

  The version of the Claude API you want to use.

  See [API versioning](https://platform.claude.com/docs/en/api/versioning?sdk=http) for details and the version history.

### Returns

- `data: array of RBACGroupMember`

  - `type: "rbac_group_member"`

    Object type.

    For RBAC Group Members, this is always `"rbac_group_member"`.

    default: rbac_group_member

  - `created_at: string`

    RFC 3339 timestamp of when the User was added to the RBAC Group.

    format: date-time

  - `email: string`

    Email of the User.

  - `rbac_group_id: string`

    ID of the RBAC Group.

  - `user_id: string`

    ID of the User.

- `has_more: boolean`

  Whether more results exist in the requested page direction.

- `next_page: string or null`

  Token to pass as `page` in the next request to retrieve the next page of data.

### Example

```bash
curl "https://api.anthropic.com/v1/organizations/rbac_groups/$RBAC_GROUP_ID/members" \
    -H 'anthropic-version: 2026-10-21' \
    -H "Authorization: Bearer $ANTHROPIC_API_KEY"
```

#### Response (200)

```json
{
  "data": [
    {
      "created_at": "2024-10-30T23:58:27.427722Z",
      "email": "user@example.com",
      "rbac_group_id": "rbac_group_012rppKaSVsmTo6NqRDXQXNF",
      "type": "rbac_group_member",
      "user_id": "user_01WxYzAbCdEfGhJkMnPqRsTu"
    }
  ],
  "has_more": false,
  "next_page": "eyJjdXJzb3IiOiAicmJhY19ncm91cF8wMSJ9"
}
```
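
One way to walk every page is to feed `next_page` back in as `page` until `has_more` is `false`. This is a sketch, assuming `ANTHROPIC_API_KEY` is set; `list_all_member_ids` is a hypothetical name, and the text matching stands in for a real JSON parser such as `jq`.

```bash
# Hypothetical helper: print the user_id of every member, one per line.
# Usage: list_all_member_ids GROUP_ID
list_all_member_ids() {
  local group_id="$1" page="" body

  while :; do
    # Request the largest documented page size; add the token after page one.
    set -- --data-urlencode 'limit=1000'
    if [ -n "$page" ]; then
      set -- "$@" --data-urlencode "page=$page"
    fi

    # -f makes curl exit non-zero on HTTP 400 and above.
    body=$(curl -fsS -G \
      "https://api.anthropic.com/v1/organizations/rbac_groups/$group_id/members" \
      "$@" \
      -H 'anthropic-version: 2026-10-21' \
      -H "Authorization: Bearer $ANTHROPIC_API_KEY") || return 1

    # Print each user_id value; "|| true" tolerates an empty page.
    printf '%s\n' "$body" | { grep -o '"user_id": *"[^"]*"' || true; } | cut -d'"' -f4

    # Stop once has_more is no longer true.
    case "$body" in
      *'"has_more":true'* | *'"has_more": true'*) ;;
      *) break ;;
    esac

    # A null next_page yields an empty string, which also ends the loop.
    page=$(printf '%s\n' "$body" | sed -n 's/.*"next_page": *"\([^"]*\)".*/\1/p')
    [ -n "$page" ] || break
  done
}
```

Checking both `has_more` and `next_page` is a defensive choice: the loop ends if either field signals that nothing is left to fetch.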

## Add RBAC Group Member

**POST** `/v1/organizations/rbac_groups/{rbac_group_id}/members`

Add a User to an RBAC Group. Membership of groups provisioned by an identity provider (source type `"scim"`) cannot be modified via the API.

The RBAC Groups API is available to Claude Enterprise organizations only.

### Path parameters

- `rbac_group_id: string`

  ID of the RBAC Group.

### Headers

- `"anthropic-version": optional string`

  The version of the Claude API you want to use.

  See [API versioning](https://platform.claude.com/docs/en/api/versioning?sdk=http) for details and the version history.

### Body parameters

- `user_id: string`

  ID of the User.

### Returns

- `RBACGroupMember object`

  - `type: "rbac_group_member"`

    Object type.

    For RBAC Group Members, this is always `"rbac_group_member"`.

    default: rbac_group_member

  - `created_at: string`

    RFC 3339 timestamp of when the User was added to the RBAC Group.

    format: date-time

  - `email: string`

    Email of the User.

  - `rbac_group_id: string`

    ID of the RBAC Group.

  - `user_id: string`

    ID of the User.

### Errors

Any method can also return the general [HTTP errors](https://platform.claude.com/docs/en/api/errors?sdk=http).

Each code below is the value of `error.details.error_code` in the response body.

- `rbac_group_grants_owner_access` (HTTP status 400)

  A role attached to an RBAC Group in the request grants owner access, so this API does not add members to that group (directly or through an invite), remove its members, or delete it. Make the change in the organization's admin settings in Claude.

- `rbac_group_owner_access_unconfirmed` (HTTP status 400)

  The API could not finish checking whether an RBAC Group in the request grants owner access, so it made no change. Retrying the same request will not help. Make the change in the organization's admin settings in Claude.

- `sandbox_egress_restricted` (HTTP status 403)

  The request came from a Claude sandbox with restricted network access, and such sandboxes are not allowed to make this request. Send it from outside the sandbox, or from a sandbox with unrestricted network access.
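
The error codes above can be mapped to a next step with a small dispatcher. This sketch assumes the response body is passed as the first argument. The name `member_error_hint` and its messages are hypothetical, and the sample body is trimmed to the `error.details.error_code` path rather than showing a full error response.

```bash
# Hypothetical helper: turn an error response body into a short hint.
member_error_hint() {
  local code
  # Text match on "error_code"; assumes the key appears once in the body.
  code=$(printf '%s\n' "$1" | sed -n 's/.*"error_code": *"\([^"]*\)".*/\1/p')

  case "$code" in
    rbac_group_grants_owner_access | rbac_group_owner_access_unconfirmed)
      echo "make the change in admin settings" ;;
    sandbox_egress_restricted)
      echo "send from an unrestricted network" ;;
    *)
      # No recognized code: fall back to the general HTTP errors.
      echo "see general HTTP errors" ;;
  esac
}

# Trimmed sample body (assumption: other error fields omitted).
member_error_hint '{"error": {"details": {"error_code": "sandbox_egress_restricted"}}}'
# prints "send from an unrestricted network"
```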

### Example

```bash
curl "https://api.anthropic.com/v1/organizations/rbac_groups/$RBAC_GROUP_ID/members" \
    -H 'Content-Type: application/json' \
    -H 'anthropic-version: 2026-10-21' \
    -H "Authorization: Bearer $ANTHROPIC_API_KEY" \
    -d '{
          "user_id": "user_01WxYzAbCdEfGhJkMnPqRsTu"
        }'
```

#### Response (200)

```json
{
  "created_at": "2024-10-30T23:58:27.427722Z",
  "email": "user@example.com",
  "rbac_group_id": "rbac_group_012rppKaSVsmTo6NqRDXQXNF",
  "type": "rbac_group_member",
  "user_id": "user_01WxYzAbCdEfGhJkMnPqRsTu"
}
```
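
The body accepts a single `user_id`, so adding several Users takes one request each. A minimal sketch, assuming `ANTHROPIC_API_KEY` is set and that User IDs need no JSON escaping; `add_members` is a hypothetical name.

```bash
# Hypothetical helper: add each User to the group, stopping at the first failure.
# Usage: add_members GROUP_ID USER_ID...
add_members() {
  local group_id="$1" user_id http_code
  shift

  for user_id in "$@"; do
    # Discard the body and capture only the HTTP status code.
    # Assumption: user_id has no characters that need JSON escaping.
    http_code=$(curl -sS -o /dev/null -w '%{http_code}' \
      "https://api.anthropic.com/v1/organizations/rbac_groups/$group_id/members" \
      -H 'Content-Type: application/json' \
      -H 'anthropic-version: 2026-10-21' \
      -H "Authorization: Bearer $ANTHROPIC_API_KEY" \
      -d "{\"user_id\": \"$user_id\"}") || return 1

    if [ "$http_code" != 200 ]; then
      echo "failed to add $user_id (HTTP $http_code)" >&2
      return 1
    fi
    echo "added $user_id"
  done
}
```

Stopping early seems reasonable because the listed error codes concern the group or the caller's network, so later requests in the same loop would likely fail the same way.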

## Remove RBAC Group Member

**DELETE** `/v1/organizations/rbac_groups/{rbac_group_id}/members/{user_id}`

Remove a User from an RBAC Group. Membership of groups provisioned by an identity provider (source type `"scim"`) cannot be modified via the API.

The RBAC Groups API is available to Claude Enterprise organizations only.

### Path parameters

- `rbac_group_id: string`

  ID of the RBAC Group.

- `user_id: string`

  ID of the User.

### Headers

- `"anthropic-version": optional string`

  The version of the Claude API you want to use.

  See [API versioning](https://platform.claude.com/docs/en/api/versioning?sdk=http) for details and the version history.

### Returns

- `DeletedRBACGroupMember object`

  - `type: "rbac_group_member_deleted"`

    Deleted object type. For RBAC Group Members, this is always `"rbac_group_member_deleted"`.

    default: rbac_group_member_deleted

  - `rbac_group_id: string`

    ID of the RBAC Group.

  - `user_id: string`

    ID of the User.

### Errors

Any method can also return the general [HTTP errors](https://platform.claude.com/docs/en/api/errors?sdk=http).

Each code below is the value of `error.details.error_code` in the response body.

- `rbac_group_grants_owner_access` (HTTP status 400)

  A role attached to an RBAC Group in the request grants owner access, so this API does not add members to that group (directly or through an invite), remove its members, or delete it. Make the change in the organization's admin settings in Claude.

- `rbac_group_owner_access_unconfirmed` (HTTP status 400)

  The API could not finish checking whether an RBAC Group in the request grants owner access, so it made no change. Retrying the same request will not help. Make the change in the organization's admin settings in Claude.

- `sandbox_egress_restricted` (HTTP status 403)

  The request came from a Claude sandbox with restricted network access, and such sandboxes are not allowed to make this request. Send it from outside the sandbox, or from a sandbox with unrestricted network access.

### Example

```bash
curl "https://api.anthropic.com/v1/organizations/rbac_groups/$RBAC_GROUP_ID/members/$USER_ID" \
    -X DELETE \
    -H 'anthropic-version: 2026-10-21' \
    -H "Authorization: Bearer $ANTHROPIC_API_KEY"
```

#### Response (200)

```json
{
  "rbac_group_id": "rbac_group_012rppKaSVsmTo6NqRDXQXNF",
  "type": "rbac_group_member_deleted",
  "user_id": "user_01WxYzAbCdEfGhJkMnPqRsTu"
}
```
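
A script may want to confirm the removal rather than assume it. This sketch checks both the HTTP status and the returned `type`, assuming `ANTHROPIC_API_KEY` is set; `remove_member` is a hypothetical name.

```bash
# Hypothetical helper: remove a User and confirm the deletion response.
# Usage: remove_member GROUP_ID USER_ID
remove_member() {
  local group_id="$1" user_id="$2" response http_code body

  # -w appends the status code on its own line after the body.
  response=$(curl -sS -X DELETE -w '\n%{http_code}' \
    "https://api.anthropic.com/v1/organizations/rbac_groups/$group_id/members/$user_id" \
    -H 'anthropic-version: 2026-10-21' \
    -H "Authorization: Bearer $ANTHROPIC_API_KEY") || return 1

  http_code=$(printf '%s\n' "$response" | tail -n 1) # last line
  body=$(printf '%s\n' "$response" | sed '$d')       # everything before it

  # Succeed only on a 200 whose body names the deleted object type.
  case "$http_code:$body" in
    200:*'"rbac_group_member_deleted"'*)
      echo "removed $user_id" ;;
    *)
      printf 'HTTP %s: %s\n' "$http_code" "$body" >&2
      return 1 ;;
  esac
}
```

On failure the body goes to standard error, so `error.details.error_code` stays visible to the caller.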

## Domain types

### Deleted RBAC Group Member

- `DeletedRBACGroupMember object`

  - `type: "rbac_group_member_deleted"`

    Deleted object type. For RBAC Group Members, this is always `"rbac_group_member_deleted"`.

    default: rbac_group_member_deleted

  - `rbac_group_id: string`

    ID of the RBAC Group.

  - `user_id: string`

    ID of the User.

### RBAC Group Member

- `RBACGroupMember object`

  - `type: "rbac_group_member"`

    Object type.

    For RBAC Group Members, this is always `"rbac_group_member"`.

    default: rbac_group_member

  - `created_at: string`

    RFC 3339 timestamp of when the User was added to the RBAC Group.

    format: date-time

  - `email: string`

    Email of the User.

  - `rbac_group_id: string`

    ID of the RBAC Group.

  - `user_id: string`

    ID of the User.
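
Because `type` is a fixed string on both objects, it can serve as a discriminator. A rough sketch for a single flat object; `string_field` and `describe_member_object` are hypothetical names, the sample IDs are placeholders, and the `sed` match stands in for a real JSON parser.

```bash
# Hypothetical helper: read one string field from a flat JSON object.
# Assumption: values contain no escaped quotes.
string_field() {
  printf '%s\n' "$1" | sed -n "s/.*\"$2\": *\"\([^\"]*\)\".*/\1/p"
}

# Hypothetical helper: branch on the "type" field.
describe_member_object() {
  local user group
  user=$(string_field "$1" user_id)
  group=$(string_field "$1" rbac_group_id)

  case "$(string_field "$1" type)" in
    rbac_group_member)         echo "$user is in $group" ;;
    rbac_group_member_deleted) echo "$user was removed from $group" ;;
    *)                         echo "unknown object type" >&2; return 1 ;;
  esac
}

describe_member_object '{"type": "rbac_group_member_deleted", "rbac_group_id": "g1", "user_id": "u1"}'
# prints "u1 was removed from g1"
```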