---
title: Permissions
url: https://platform.claude.com/docs/en/api/organization/rbac_roles/permissions
---

# Permissions

## List RBAC Role Permissions

**GET** `/v1/organizations/rbac_roles/{rbac_role_id}/permissions`

List the permissions an RBAC Role grants.

The RBAC Roles API is available to Claude Enterprise organizations only.

### Path parameters

- `rbac_role_id: string`

  ID of the RBAC Role.

### Query parameters

- `limit: optional number`

  Number of items to return per page.

  Defaults to `20`. Ranges from `1` to `1000`.

  default: 20, minimum: 1, maximum: 1000

- `page: optional string`

  Optionally set to the `next_page` token from the previous response.

### Headers

- `"anthropic-version": optional string`

  The version of the Claude API you want to use.

  Read more about [versioning and our version history](https://platform.claude.com/docs/en/api/versioning?sdk=http).

### Returns

- `data: array of RBACRolePermission`

  - `type: "rbac_role_permission"`

    Object type.

    For RBAC Role Permissions, this is always `"rbac_role_permission"`.

    default: rbac_role_permission

  - `action: string`

    Action the permission grants on the resource.

    The set of possible actions depends on the resource type.

    An `organization` grant carries a product-feature entitlement (for example
    `chat`), an admin-panel permission entitlement (`permission_*`), or a
    blanket capability-access mode.

    There are two blanket modes. `capability_access_all` grants every
    product-feature entitlement except `inference_hooks_inspection`, which a
    role holds only through its own row. `capability_access_all_ga` grants the
    subset of those entitlements that covers stable features, as that subset
    stands at permission-check time. Neither mode grants model-access
    entitlements. A consumer enumerating a role's per-feature grants should
    treat a blanket row as granting every product-feature entitlement it
    covers; otherwise it will under-report the role's effective access.

    A `connector_tool` grant carries a tool-access action (`use` or
    `always_allow`). A `connector_scope` grant carries the scope action `grant`
    (the role may receive the named OAuth scope when tokens are minted for the
    connector). `connector` and `all_connectors` grants carry a tool-access
    action, the scope action, or an authentication-method action (`interactive`
    or `managed`).

  - `resource: RBACOrganizationPermissionResource or RBACConnectorToolPermissionResource or RBACConnectorScopePermissionResource or 2 more`

    What the permission applies to.

    A tagged union: `type` names the kind of resource and determines which
    identifier fields are present.

    - `RBACOrganizationPermissionResource object`

      - `type: "organization"`

        Kind of resource the permission applies to.

        default: organization

      - `organization_id: string`

        UUID of the organization the permission applies to.

    - `RBACConnectorToolPermissionResource object`

      - `type: "connector_tool"`

        Kind of resource the permission applies to.

        default: connector_tool

      - `connector_id: string`

        ID of the connector the permission applies to.

      - `tool_name: string`

        Published name of the connector tool the permission applies to.

        When the published name contains characters outside `[a-zA-Z0-9_-]` (or
        collides with a reserved form), the server encodes it into a stable
        `{prefix}_{32-hex}` form: a shortened, readable prefix of the name plus
        a hash. The published name cannot be recovered from the encoded form.

    - `RBACConnectorScopePermissionResource object`

      - `type: "connector_scope"`

        Kind of resource the permission applies to.

        default: connector_scope

      - `connector_id: string`

        ID of the connector the permission applies to.

      - `scope: string`

        OAuth scope the permission names. The role may receive this scope when
        tokens are minted for the connector.

        Subject to the same encoding rule as `tool_name`: a scope containing
        characters outside `[a-zA-Z0-9_-]` (or colliding with a reserved form)
        appears server-encoded in a stable `{prefix}_{32-hex}` form. OAuth
        scopes routinely contain `:` and `/`, so most appear encoded.

    - `RBACConnectorPermissionResource object`

      - `type: "connector"`

        Kind of resource the permission applies to.

        default: connector

      - `connector_id: string`

        ID of the connector the permission applies to.

    - `RBACAllConnectorsPermissionResource object`

      - `type: "all_connectors"`

        Kind of resource the permission applies to.

        default: all_connectors

- `has_more: boolean`

  Indicates whether there are more results beyond this page.

- `next_page: string or null`

  Opaque cursor for the next page. Pass as the `page` parameter on the next
  request.
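
The blanket modes described under `action` are easy to under-count, so here is a minimal sketch of expanding them into a per-feature list. It assumes you maintain your own catalogs of product features and of stable features, since this response does not enumerate them. `ALL_FEATURES`, `STABLE_FEATURES`, `feature_a`, `feature_b`, `permission_example`, and `effective_features` are hypothetical names.

```bash
# Hypothetical catalogs (assumption): replace with lists you maintain.
ALL_FEATURES="chat feature_a feature_b inference_hooks_inspection"
STABLE_FEATURES="feature_a"

# Hypothetical helper. Reads the `action` values of a role's `organization`
# rows on stdin (one per line) and prints the product features they cover.
effective_features() {
  while IFS= read -r action; do
    case "$action" in
      capability_access_all) covered=$ALL_FEATURES ;;
      capability_access_all_ga) covered=$STABLE_FEATURES ;;
      # Admin-panel entitlements are not product features.
      permission_*) continue ;;
      # Assumption: any other action is an explicit per-feature grant.
      *) echo "$action"; continue ;;
    esac
    # Blanket modes never cover inference_hooks_inspection.
    for feature in $covered; do
      [ "$feature" = inference_hooks_inspection ] || echo "$feature"
    done
  done | sort -u
}

# Prints "feature_a".
printf '%s\n' capability_access_all_ga permission_example | effective_features
```

To feed it from a response, a filter such as `jq -r '.data[] | select(.resource.type == "organization") | .action'` selects the relevant rows. Because the stable subset is determined at permission-check time, a local catalog can only approximate it.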

### Errors

Any method can also return the general [HTTP errors](https://platform.claude.com/docs/en/api/errors?sdk=http).

Each code below is the value of `error.details.error_code` in the response body.

- `organization_type_not_supported` (HTTP status 400)

  The endpoint does not support the organization's type. Each endpoint's description says which organization types it supports.

- `parent_organization_required` (HTTP status 400)

  The endpoint serves only organizations that belong to a parent organization, and this organization belongs to none.

- `rbac_role_not_found` (HTTP status 404)

  No RBAC Role with this ID was found.
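
One way to branch on these codes is sketched here, assuming `curl` and `jq` are installed and `ANTHROPIC_API_KEY` is set. The helper names `explain_error` and `list_permissions` and the message wording are hypothetical.

```bash
# Hypothetical helper: maps an error_code to a short explanation.
explain_error() {
  case "$1" in
    organization_type_not_supported) echo "organization type is not supported" ;;
    parent_organization_required) echo "organization has no parent organization" ;;
    rbac_role_not_found) echo "no RBAC Role with this ID" ;;
    *) echo "general HTTP error" ;;
  esac
}

# Hypothetical helper: prints the body on 200, otherwise explains the failure.
list_permissions() {
  # -w appends the HTTP status code on its own line after the body.
  response=$(curl -sS -w '\n%{http_code}' \
    "https://api.anthropic.com/v1/organizations/rbac_roles/$1/permissions" \
    -H 'anthropic-version: 2026-10-21' \
    -H "Authorization: Bearer $ANTHROPIC_API_KEY") || return 1
  http_status=$(printf '%s\n' "$response" | tail -n 1)
  body=$(printf '%s\n' "$response" | sed '$d')

  if [ "$http_status" = 200 ]; then
    printf '%s\n' "$body"
    return 0
  fi

  # Fall back to an empty code if the field is missing or the body is not JSON.
  code=$(printf '%s' "$body" | jq -r '.error.details.error_code // empty' 2>/dev/null) || code=""
  echo "HTTP $http_status: $(explain_error "$code")" >&2
  return 1
}
```

Matching on `error_code` rather than on the status alone matters here because two of the codes share HTTP status 400.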

### Example

```bash
curl https://api.anthropic.com/v1/organizations/rbac_roles/$RBAC_ROLE_ID/permissions \
    -H 'anthropic-version: 2026-10-21' \
    -H "Authorization: Bearer $ANTHROPIC_API_KEY"
```

#### Response (200)

```json
{
  "data": [
    {
      "action": "use",
      "resource": {
        "organization_id": "3c4f5e6d-7a8b-49c0-9d1e-2f3a4b5c6d7e",
        "type": "organization"
      },
      "type": "rbac_role_permission"
    }
  ],
  "has_more": true,
  "next_page": "eyJjdXJzb3IiOiAicmJhY19yb2xlXzAxIn0"
}
```
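
When `has_more` is `true`, as in this response, the remaining permissions sit on later pages. A minimal sketch of following the cursor to the end, assuming `curl` and `jq` are installed and `ANTHROPIC_API_KEY` is set (`list_all_permissions` is a hypothetical helper name):

```bash
# Hypothetical helper: prints every permission of a role, one JSON object per line.
list_all_permissions() {
  role_id=$1
  page=""
  while :; do
    # -G sends the --data-urlencode values as query parameters on a GET request.
    # The page parameter is added only once a cursor is known.
    body=$(curl -sS --fail -G \
      "https://api.anthropic.com/v1/organizations/rbac_roles/$role_id/permissions" \
      -H 'anthropic-version: 2026-10-21' \
      -H "Authorization: Bearer $ANTHROPIC_API_KEY" \
      --data-urlencode "limit=1000" \
      ${page:+--data-urlencode "page=$page"}) || return 1

    printf '%s' "$body" | jq -c '.data[]'

    # Stop when has_more is false or no cursor is returned.
    page=$(printf '%s' "$body" | jq -r 'if .has_more then (.next_page // empty) else empty end')
    [ -n "$page" ] || break
  done
}
```

Call it as `list_all_permissions "$RBAC_ROLE_ID"`. Using the maximum `limit` keeps the number of requests low, and the cursor is passed back unchanged because it is opaque.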

## Domain types

### RBAC All Connectors Permission Resource

- `RBACAllConnectorsPermissionResource object`

  - `type: "all_connectors"`

    Kind of resource the permission applies to.

    default: all_connectors

### RBAC Connector Permission Resource

- `RBACConnectorPermissionResource object`

  - `type: "connector"`

    Kind of resource the permission applies to.

    default: connector

  - `connector_id: string`

    ID of the connector the permission applies to.

### RBAC Connector Scope Permission Resource

- `RBACConnectorScopePermissionResource object`

  - `type: "connector_scope"`

    Kind of resource the permission applies to.

    default: connector_scope

  - `connector_id: string`

    ID of the connector the permission applies to.

  - `scope: string`

    OAuth scope the permission names. The role may receive this scope when
    tokens are minted for the connector.

    Subject to the same encoding rule as `tool_name`: a scope containing
    characters outside `[a-zA-Z0-9_-]` (or colliding with a reserved form)
    appears server-encoded in a stable `{prefix}_{32-hex}` form. OAuth
    scopes routinely contain `:` and `/`, so most appear encoded.
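
Before comparing a known scope string against `scope`, it can help to check whether the character rule applies to it. This sketch covers only that rule: the reserved forms are not listed here, so a negative result does not guarantee the scope appears verbatim. The helper `triggers_encoding` and the scopes `files:read` and `files_read` are hypothetical.

```bash
# Hypothetical helper: succeeds if the name has a character outside [a-zA-Z0-9_-].
# It does not detect collisions with reserved forms.
triggers_encoding() {
  # LC_ALL=C keeps the ranges limited to ASCII letters and digits.
  printf '%s' "$1" | LC_ALL=C grep -q '[^a-zA-Z0-9_-]'
}

# Hypothetical scope names.
for scope in files:read files_read; do
  if triggers_encoding "$scope"; then
    echo "$scope: appears encoded"
  else
    echo "$scope: may appear verbatim"
  fi
done
```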

### RBAC Connector Tool Permission Resource

- `RBACConnectorToolPermissionResource object`

  - `type: "connector_tool"`

    Kind of resource the permission applies to.

    default: connector_tool

  - `connector_id: string`

    ID of the connector the permission applies to.

  - `tool_name: string`

    Published name of the connector tool the permission applies to.

    When the published name contains characters outside `[a-zA-Z0-9_-]` (or
    collides with a reserved form), the server encodes it into a stable
    `{prefix}_{32-hex}` form: a shortened, readable prefix of the name plus
    a hash. The published name cannot be recovered from the encoded form.
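
Since an encoded name cannot be decoded, a display layer can at most show its readable prefix. The sketch below is a heuristic based on the `{prefix}_{32-hex}` shape alone, and it assumes the hash may use either letter case. The helper `tool_label` and both sample names are hypothetical.

```bash
# Hypothetical helper: prints a display label for a tool_name value.
tool_label() {
  # Heuristic (assumption): a trailing underscore plus 32 hex digits means encoded.
  if printf '%s' "$1" | LC_ALL=C grep -Eq '_[0-9a-fA-F]{32}$'; then
    # Drop the final underscore and the hash, keeping the prefix.
    echo "${1%_*} (encoded)"
  else
    echo "$1"
  fi
}

# Hypothetical tool names.
tool_label search_0123456789abcdef0123456789abcdef   # prints "search (encoded)"
tool_label list_files                                # prints "list_files"
```

Use the label for display only. The prefix is shortened, so keep the full stable value when storing or comparing permissions.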

### RBAC Organization Permission Resource

- `RBACOrganizationPermissionResource object`

  - `type: "organization"`

    Kind of resource the permission applies to.

    default: organization

  - `organization_id: string`

    UUID of the organization the permission applies to.

### RBAC Role Permission

- `RBACRolePermission object`

  - `type: "rbac_role_permission"`

    Object type.

    For RBAC Role Permissions, this is always `"rbac_role_permission"`.

    default: rbac_role_permission

  - `action: string`

    Action the permission grants on the resource.

    The set of possible actions depends on the resource type.

    An `organization` grant carries a product-feature entitlement (for example
    `chat`), an admin-panel permission entitlement (`permission_*`), or a
    blanket capability-access mode.

    There are two blanket modes. `capability_access_all` grants every
    product-feature entitlement except `inference_hooks_inspection`, which a
    role holds only through its own row. `capability_access_all_ga` grants the
    subset of those entitlements that covers stable features, as that subset
    stands at permission-check time. Neither mode grants model-access
    entitlements. A consumer enumerating a role's per-feature grants should
    treat a blanket row as granting every product-feature entitlement it
    covers; otherwise it will under-report the role's effective access.

    A `connector_tool` grant carries a tool-access action (`use` or
    `always_allow`). A `connector_scope` grant carries the scope action `grant`
    (the role may receive the named OAuth scope when tokens are minted for the
    connector). `connector` and `all_connectors` grants carry a tool-access
    action, the scope action, or an authentication-method action (`interactive`
    or `managed`).

  - `resource: RBACOrganizationPermissionResource or RBACConnectorToolPermissionResource or RBACConnectorScopePermissionResource or 2 more`

    What the permission applies to.

    A tagged union: `type` names the kind of resource and determines which
    identifier fields are present.

    - `RBACOrganizationPermissionResource object`

      - `type: "organization"`

        Kind of resource the permission applies to.

        default: organization

      - `organization_id: string`

        UUID of the organization the permission applies to.

    - `RBACConnectorToolPermissionResource object`

      - `type: "connector_tool"`

        Kind of resource the permission applies to.

        default: connector_tool

      - `connector_id: string`

        ID of the connector the permission applies to.

      - `tool_name: string`

        Published name of the connector tool the permission applies to.

        When the published name contains characters outside `[a-zA-Z0-9_-]` (or
        collides with a reserved form), the server encodes it into a stable
        `{prefix}_{32-hex}` form: a shortened, readable prefix of the name plus
        a hash. The published name cannot be recovered from the encoded form.

    - `RBACConnectorScopePermissionResource object`

      - `type: "connector_scope"`

        Kind of resource the permission applies to.

        default: connector_scope

      - `connector_id: string`

        ID of the connector the permission applies to.

      - `scope: string`

        OAuth scope the permission names. The role may receive this scope when
        tokens are minted for the connector.

        Subject to the same encoding rule as `tool_name`: a scope containing
        characters outside `[a-zA-Z0-9_-]` (or colliding with a reserved form)
        appears server-encoded in a stable `{prefix}_{32-hex}` form. OAuth
        scopes routinely contain `:` and `/`, so most appear encoded.

    - `RBACConnectorPermissionResource object`

      - `type: "connector"`

        Kind of resource the permission applies to.

        default: connector

      - `connector_id: string`

        ID of the connector the permission applies to.

    - `RBACAllConnectorsPermissionResource object`

      - `type: "all_connectors"`

        Kind of resource the permission applies to.

        default: all_connectors
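
Because `resource` is a tagged union, a consumer should switch on `type` before reading any identifier field. A minimal sketch, assuming `jq` is installed and a list response arrives on stdin; the helper `describe_permissions` and its output format are hypothetical.

```bash
# Hypothetical helper: prints one "<action> on <resource>" line per permission.
describe_permissions() {
  jq -r '
    .data[]
    | .action as $action
    | .resource
    # Read only the identifier fields that belong to each variant.
    | if .type == "organization" then "organization \(.organization_id)"
      elif .type == "connector_tool" then "tool \(.tool_name) of connector \(.connector_id)"
      elif .type == "connector_scope" then "scope \(.scope) of connector \(.connector_id)"
      elif .type == "connector" then "connector \(.connector_id)"
      elif .type == "all_connectors" then "all connectors"
      # Defensive branch for any type not handled above.
      else "unrecognized resource type \(.type)"
      end
    | "\($action) on \(.)"
  '
}
```

The final `else` branch reports an unrecognized `type` instead of silently dropping the row, which avoids under-reporting a role's access.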