---
title: Plugin Marketplaces
url: https://platform.claude.com/docs/en/api/organization/plugin_marketplaces
---

# Plugin Marketplaces

## List Plugin Marketplaces

**GET** `/v1/organizations/plugin_marketplaces`

List plugin marketplaces, the containers that Plugins live in, newest first. The list
covers the organization's own marketplaces and its members' personal ones.

Plugin marketplaces are created, connected to a repository, and deleted in
claude.ai, not through this API. The organization's library marketplace is the
organization-owned `manual` marketplace that uploads go to when no marketplace is
named. It is created the first time something is put in it and is listed from then on.

**Accepted credentials:** an Admin API key with the `read:plugins` or `read:org_audit` scope, or a Compliance Access Key with the `read:compliance_org_data` scope. The `read:compliance_org_data` scope is accepted only while the Compliance API is enabled.

**Rate limit:** 300 requests per minute for the organization the key was created in (the parent organization, if the key has no organization of its own), shared by all Plugins API `GET` and validation requests.

The `anthropic-beta: ce-plugins-2026-09-01` header is accepted but not required. A request without it must send `anthropic-version`. The Plugins API is available to Claude Enterprise organizations only. It is not available to Claude Platform (Claude Console) organizations, or to organizations with HIPAA readiness enabled.
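
A minimal sketch of a request that follows these header and rate-limit rules. The helper name `plugins_get` and the retry count are hypothetical, and the sketch assumes that a request over the limit returns HTTP 429, which `curl --retry` treats as a transient error.

```bash
# Hypothetical helper: GET a path under /v1/organizations/.
plugins_get() {
  # anthropic-version is sent, so the anthropic-beta header can be left out.
  # Assumption: going over the rate limit returns 429, which --retry retries.
  curl --silent --show-error --fail --retry 3 \
      -H 'anthropic-version: 2026-10-21' \
      -H "Authorization: Bearer $ANTHROPIC_API_KEY" \
      "https://api.anthropic.com/v1/organizations/$1"
}
```

For example, `plugins_get plugin_marketplaces` fetches the first page of the list.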

### Query parameters

- `limit: optional number`

  Number of items to return per page.

  Defaults to `20`. Ranges from `1` to `1000`.

  default: 20, minimum: 1, maximum: 1000

- `organization_id: optional string`

  The organization to read. A `read:org_audit` or `read:compliance_org_data` key created for all of a parent organization's linked organizations can pass a child organization of that parent here, to read it instead of the organization the key was created in. Give the organization's UUID or its `org_`-prefixed ID; a value that is neither returns a 400. An organization that is not a child of the key's parent, or where the Plugins API is not available, returns a 404. Any other key may pass only its own organization's ID here; another organization returns a 404. A key with no organization of its own must always pass `organization_id`.

- `owner_type: optional PluginOwnerType`

  `organization` for the organization's plugin marketplaces, `user` for members' personal plugin marketplaces.

  - `"organization"`

  - `"user"`

- `page: optional string`

  Optionally set to the `next_page` token from the previous response.

  maxLength: 2048

- `source: optional PluginMarketplaceSource`

  Return only plugin marketplaces with this `source`: `manual` for those whose Plugins are uploaded; `github`, `gitlab`, or `public_git` for those synchronized from a Git repository. `directory` (Anthropic's catalog) is never listed here.

  - `"directory"`

  - `"github"`

  - `"gitlab"`

  - `"manual"`

  - `"public_git"`
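
These filters can be combined in one request. A minimal sketch, where the helper name `list_org_marketplaces`, its arguments, and the page size of 100 are hypothetical choices:

```bash
# Hypothetical helper: list_org_marketplaces SOURCE [ORGANIZATION_ID]
# Lists organization-owned marketplaces with the given source.
list_org_marketplaces() {
  local marketplace_source="$1" org_id="${2:-}"

  # --get sends the --data-urlencode pairs as the query string.
  # organization_id is added only when a second argument was given.
  curl --silent --show-error --fail --get \
      https://api.anthropic.com/v1/organizations/plugin_marketplaces \
      -H 'anthropic-version: 2026-10-21' \
      -H "Authorization: Bearer $ANTHROPIC_API_KEY" \
      --data-urlencode 'owner_type=organization' \
      --data-urlencode "source=$marketplace_source" \
      --data-urlencode 'limit=100' \
      ${org_id:+--data-urlencode "organization_id=$org_id"}
}
```

For example, `list_org_marketplaces github` reads the key's own organization, and `list_org_marketplaces github "$CHILD_ORG_ID"` (a hypothetical variable) reads a child organization with a key that is allowed to.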

### Headers

- `"anthropic-version": optional string`

  The version of the Claude API you want to use.

  Read more about versioning and our version history [here](https://platform.claude.com/docs/en/api/versioning?sdk=http).

### Returns

- `data: array of PluginMarketplace`

  - `type: "plugin_marketplace"`

    Always `plugin_marketplace`.

    default: plugin_marketplace

  - `id: string`

    The plugin marketplace's ID, prefixed `marketplace_`.

  - `created_at: string`

    When the plugin marketplace was created, in RFC 3339 format.

    format: date-time

  - `default_installation_preference: PluginInstallationPreference or null`

    For an organization plugin marketplace, the organization-wide installation setting applied to every Plugin in it that has no setting of its own. Null for a member's personal plugin marketplace. One of `required`, `auto_install`, `available`, `not_available`; a value this API does not yet name is returned as stored.

    - `"auto_install"`

    - `"available"`

    - `"not_available"`

    - `"required"`

  - `last_sync_ended_at: string or null`

    When the most recently completed synchronization attempt finished, whatever its outcome, in RFC 3339 format. For a repository plugin marketplace on which no synchronization has run yet, this is when the marketplace was created. Null for a plugin marketplace that is not synchronized from a repository.

    format: date-time

  - `last_sync_read_sha: string or null`

    The SHA of the commit read by the last synchronization attempt that reached the repository, whether or not its content was then accepted (see `sync_status`). An attempt that ends in `failed_auth` or `failed_transient` leaves it unchanged. Null until an attempt has first read the repository, and for a plugin marketplace that is not synchronized from a repository.

  - `name: string`

    The plugin marketplace's name, fixed for its lifetime.

  - `owner: PluginOwner`

    The organization, or the member whose personal plugin marketplace it is.

    - `PluginOwnerOrganization object`

      - `type: "organization"`

        The organization owns the plugin marketplace.

        default: organization

    - `PluginOwnerUser object`

      - `type: "user"`

        The plugin marketplace is one member's personal marketplace.

        default: user

      - `user_id: string`

        The member's User ID.

  - `source: PluginMarketplaceSource`

    Where the plugin marketplace's Plugins come from: `manual` when they are uploaded; `github`, `gitlab`, or `public_git` when they are synchronized from the Git repository the owner connected (nothing can be uploaded to such a marketplace). `directory` is Anthropic's own catalog, which this API does not list. A value this API does not yet name is returned as stored.

    - `"directory"`

    - `"github"`

    - `"gitlab"`

    - `"manual"`

    - `"public_git"`

  - `sync_status: "failed_auth" or "failed_content" or "failed_limits" or 3 more or null`

    Outcome of the plugin marketplace's most recent synchronization: one of `success`, `in_progress`, `failed_content`, `failed_transient`, `failed_auth`, `failed_limits`; a value this API does not yet name is returned as stored. Null until a synchronization is first attempted, and therefore always null for a `manual` plugin marketplace.

    - `"failed_auth"`

    - `"failed_content"`

    - `"failed_limits"`

    - `"failed_transient"`

    - `"in_progress"`

    - `"success"`

- `next_page: string or null`

  Token to provide as `page` in the subsequent request to retrieve the next page of data.
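
Paging through the full list can be sketched as a loop that feeds each `next_page` token back as `page`. The helper name `list_all_marketplace_ids` is hypothetical, and the sketch assumes that `next_page` is null on the last page. It extracts fields with `grep` and `sed` to stay dependency-free; a JSON parser such as `jq` is sturdier.

```bash
# Hypothetical helper: print the ID of every plugin marketplace, one per line.
list_all_marketplace_ids() {
  local page='' body
  while :; do
    # The page parameter is sent only once a token is available.
    body=$(curl --silent --show-error --fail --get \
        https://api.anthropic.com/v1/organizations/plugin_marketplaces \
        -H 'anthropic-version: 2026-10-21' \
        -H "Authorization: Bearer $ANTHROPIC_API_KEY" \
        --data-urlencode 'limit=1000' \
        ${page:+--data-urlencode "page=$page"}) || return 1

    # Print the value of each "id" field that starts with marketplace_.
    printf '%s\n' "$body" | grep -o '"id": *"marketplace_[^"]*"' | cut -d'"' -f4

    # Assumption: next_page is null on the last page, so this match is empty.
    page=$(printf '%s\n' "$body" | sed -n 's/.*"next_page": *"\([^"]*\)".*/\1/p')
    [ -n "$page" ] || return 0
  done
}
```

Using the maximum `limit` of 1000 keeps the number of requests counted against the rate limit low.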

### Example

```bash
curl https://api.anthropic.com/v1/organizations/plugin_marketplaces \
    -H 'anthropic-version: 2026-10-21' \
    -H "Authorization: Bearer $ANTHROPIC_API_KEY"
```

#### Response (200)

```json
{
  "data": [
    {
      "id": "marketplace_01HxQ3v9KpZ2mTn8RwLc4Ys7",
      "created_at": "2026-03-14T09:26:53.589793Z",
      "default_installation_preference": "auto_install",
      "last_sync_ended_at": "2026-03-14T09:26:53.589793Z",
      "last_sync_read_sha": "9fceb02d0ae598e95dc970b74767f19372d61af8",
      "name": "engineering-tools",
      "owner": {
        "type": "organization"
      },
      "source": "directory",
      "sync_status": "success",
      "type": "plugin_marketplace"
    }
  ],
  "next_page": "page_MjAyNi0wOS0xNlQxNDowNTowOVo"
}
```

## Get Plugin Marketplace

**GET** `/v1/organizations/plugin_marketplaces/{marketplace_id}`

Retrieve a plugin marketplace by ID.

**Accepted credentials:** an Admin API key with the `read:plugins` or `read:org_audit` scope, or a Compliance Access Key with the `read:compliance_org_data` scope. The `read:compliance_org_data` scope is accepted only while the Compliance API is enabled.

**Rate limit:** 300 requests per minute for the organization the key was created in (the parent organization, if the key has no organization of its own), shared by all Plugins API `GET` and validation requests.

The `anthropic-beta: ce-plugins-2026-09-01` header is accepted but not required. A request without it must send `anthropic-version`. The Plugins API is available to Claude Enterprise organizations only. It is not available to Claude Platform (Claude Console) organizations, or to organizations with HIPAA readiness enabled.

### Path parameters

- `marketplace_id: string`

  ID of the plugin marketplace (prefixed `marketplace_`).

### Query parameters

- `organization_id: optional string`

  The organization to read. A `read:org_audit` or `read:compliance_org_data` key created for all of a parent organization's linked organizations can pass a child organization of that parent here, to read it instead of the organization the key was created in. Give the organization's UUID or its `org_`-prefixed ID; a value that is neither returns a 400. An organization that is not a child of the key's parent, or where the Plugins API is not available, returns a 404. Any other key may pass only its own organization's ID here; another organization returns a 404. A key with no organization of its own must always pass `organization_id`.

### Headers

- `"anthropic-version": optional string`

  The version of the Claude API you want to use.

  Read more about versioning and our version history [here](https://platform.claude.com/docs/en/api/versioning?sdk=http).

### Returns

- `PluginMarketplace object`

  - `type: "plugin_marketplace"`

    Always `plugin_marketplace`.

    default: plugin_marketplace

  - `id: string`

    The plugin marketplace's ID, prefixed `marketplace_`.

  - `created_at: string`

    When the plugin marketplace was created, in RFC 3339 format.

    format: date-time

  - `default_installation_preference: PluginInstallationPreference or null`

    For an organization plugin marketplace, the organization-wide installation setting applied to every Plugin in it that has no setting of its own. Null for a member's personal plugin marketplace. One of `required`, `auto_install`, `available`, `not_available`; a value this API does not yet name is returned as stored.

    - `"auto_install"`

    - `"available"`

    - `"not_available"`

    - `"required"`

  - `last_sync_ended_at: string or null`

    When the most recently completed synchronization attempt finished, whatever its outcome, in RFC 3339 format. For a repository plugin marketplace on which no synchronization has run yet, this is when the marketplace was created. Null for a plugin marketplace that is not synchronized from a repository.

    format: date-time

  - `last_sync_read_sha: string or null`

    The SHA of the commit read by the last synchronization attempt that reached the repository, whether or not its content was then accepted (see `sync_status`). An attempt that ends in `failed_auth` or `failed_transient` leaves it unchanged. Null until an attempt has first read the repository, and for a plugin marketplace that is not synchronized from a repository.

  - `name: string`

    The plugin marketplace's name, fixed for its lifetime.

  - `owner: PluginOwner`

    The organization, or the member whose personal plugin marketplace it is.

    - `PluginOwnerOrganization object`

      - `type: "organization"`

        The organization owns the plugin marketplace.

        default: organization

    - `PluginOwnerUser object`

      - `type: "user"`

        The plugin marketplace is one member's personal marketplace.

        default: user

      - `user_id: string`

        The member's User ID.

  - `source: PluginMarketplaceSource`

    Where the plugin marketplace's Plugins come from: `manual` when they are uploaded; `github`, `gitlab`, or `public_git` when they are synchronized from the Git repository the owner connected (nothing can be uploaded to such a marketplace). `directory` is Anthropic's own catalog, which this API does not list. A value this API does not yet name is returned as stored.

    - `"directory"`

    - `"github"`

    - `"gitlab"`

    - `"manual"`

    - `"public_git"`

  - `sync_status: "failed_auth" or "failed_content" or "failed_limits" or 3 more or null`

    Outcome of the plugin marketplace's most recent synchronization: one of `success`, `in_progress`, `failed_content`, `failed_transient`, `failed_auth`, `failed_limits`; a value this API does not yet name is returned as stored. Null until a synchronization is first attempted, and therefore always null for a `manual` plugin marketplace.

    - `"failed_auth"`

    - `"failed_content"`

    - `"failed_limits"`

    - `"failed_transient"`

    - `"in_progress"`

    - `"success"`
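
One way to read `sync_status` together with `last_sync_read_sha` is sketched here. The helper name `describe_sync_status` and its messages are hypothetical, and the sketch assumes that a JSON null is passed as the string `null`.

```bash
# Hypothetical helper: summarize a marketplace's sync_status value.
# Assumption: a JSON null arrives as the literal string "null".
describe_sync_status() {
  case "$1" in
    null) echo 'no synchronization attempted' ;;
    success) echo 'synchronized' ;;
    in_progress) echo 'synchronization running' ;;
    # These outcomes leave last_sync_read_sha as it was.
    failed_auth|failed_transient) echo 'failed; last_sync_read_sha unchanged' ;;
    # The SHA is recorded whether or not the content was accepted.
    failed_content|failed_limits) echo 'failed; last_sync_read_sha may be a rejected commit' ;;
    # Values the API does not yet name are returned as stored.
    *) echo "unrecognized status: $1" ;;
  esac
}

describe_sync_status failed_auth   # prints "failed; last_sync_read_sha unchanged"
```

The final arm matters because the set of values is open: a client that rejects unknown statuses could break when a new one appears.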

### Example

```bash
curl "https://api.anthropic.com/v1/organizations/plugin_marketplaces/$MARKETPLACE_ID" \
    -H 'anthropic-version: 2026-10-21' \
    -H "Authorization: Bearer $ANTHROPIC_API_KEY"
```

#### Response (200)

```json
{
  "id": "marketplace_01HxQ3v9KpZ2mTn8RwLc4Ys7",
  "created_at": "2026-03-14T09:26:53.589793Z",
  "default_installation_preference": "auto_install",
  "last_sync_ended_at": "2026-03-14T09:26:53.589793Z",
  "last_sync_read_sha": "9fceb02d0ae598e95dc970b74767f19372d61af8",
  "name": "engineering-tools",
  "owner": {
    "type": "organization"
  },
  "source": "directory",
  "sync_status": "success",
  "type": "plugin_marketplace"
}
```

## Update Plugin Marketplace

**POST** `/v1/organizations/plugin_marketplaces/{marketplace_id}`

Set the default installation setting of one of the organization's own plugin
marketplaces. Every Plugin in the marketplace that has no setting of its own gets this
default as its organization-wide setting, including Plugins added later.

Pass the new default as `default_installation_preference`. A member's personal
marketplace cannot be updated here; the request returns a 403.
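
The fallback rule can be sketched as a small function. The helper name `effective_preference` is hypothetical, and the sketch assumes that an empty first argument stands for a Plugin with no setting of its own.

```bash
# Hypothetical helper: effective_preference PLUGIN_SETTING MARKETPLACE_DEFAULT
# Assumption: an empty PLUGIN_SETTING means the Plugin has no setting of its own.
effective_preference() {
  # The Plugin's own setting wins; otherwise the marketplace default applies.
  printf '%s\n' "${1:-$2}"
}

effective_preference required available   # prints "required"
effective_preference '' available         # prints "available"
```

Changing the marketplace default therefore affects only Plugins in the second case.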

**Accepted credentials:** an Admin API key with the `write:plugins` scope.

**Rate limit:** 60 requests per minute per organization, shared by all Plugins API requests that create, change, or delete something.

The `anthropic-beta: ce-plugins-2026-09-01` header is accepted but not required. A request without it must send `anthropic-version`. The Plugins API is available to Claude Enterprise organizations only. It is not available to Claude Platform (Claude Console) organizations, or to organizations with HIPAA readiness enabled.

### Path parameters

- `marketplace_id: string`

  ID of the plugin marketplace (prefixed `marketplace_`).

### Headers

- `"anthropic-version": optional string`

  The version of the Claude API you want to use.

  Read more about versioning and our version history [here](https://platform.claude.com/docs/en/api/versioning?sdk=http).

### Body parameters

- `default_installation_preference: PluginInstallationPreference`

  The organization-wide installation setting applied to every Plugin in the marketplace that has no setting of its own: one of `required`, `auto_install`, `available`, `not_available`. Once set, it can be changed but not removed.

  - `"auto_install"`

  - `"available"`

  - `"not_available"`

  - `"required"`
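
Because the setting cannot be removed once set, it can be worth checking the value before sending it. A minimal sketch, where the helper name `set_default_preference` and its exit code for a bad value are hypothetical:

```bash
# Hypothetical helper: set_default_preference MARKETPLACE_ID PREFERENCE
set_default_preference() {
  # Refuse anything other than the four documented values, without a request.
  case "$2" in
    required|auto_install|available|not_available) ;;
    *) echo "unknown preference: $2" >&2; return 2 ;;
  esac

  # -d makes curl send a POST with this JSON body.
  curl --silent --show-error --fail \
      "https://api.anthropic.com/v1/organizations/plugin_marketplaces/$1" \
      -H 'Content-Type: application/json' \
      -H 'anthropic-version: 2026-10-21' \
      -H "Authorization: Bearer $ANTHROPIC_API_KEY" \
      -d "{\"default_installation_preference\": \"$2\"}"
}
```

For example, `set_default_preference "$MARKETPLACE_ID" available`.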

### Returns

- `PluginMarketplace object`

  - `type: "plugin_marketplace"`

    Always `plugin_marketplace`.

    default: plugin_marketplace

  - `id: string`

    The plugin marketplace's ID, prefixed `marketplace_`.

  - `created_at: string`

    When the plugin marketplace was created, in RFC 3339 format.

    format: date-time

  - `default_installation_preference: PluginInstallationPreference or null`

    For an organization plugin marketplace, the organization-wide installation setting applied to every Plugin in it that has no setting of its own. Null for a member's personal plugin marketplace. One of `required`, `auto_install`, `available`, `not_available`; a value this API does not yet name is returned as stored.

    - `"auto_install"`

    - `"available"`

    - `"not_available"`

    - `"required"`

  - `last_sync_ended_at: string or null`

    When the most recently completed synchronization attempt finished, whatever its outcome, in RFC 3339 format. For a repository plugin marketplace on which no synchronization has run yet, this is when the marketplace was created. Null for a plugin marketplace that is not synchronized from a repository.

    format: date-time

  - `last_sync_read_sha: string or null`

    The SHA of the commit read by the last synchronization attempt that reached the repository, whether or not its content was then accepted (see `sync_status`). An attempt that ends in `failed_auth` or `failed_transient` leaves it unchanged. Null until an attempt has first read the repository, and for a plugin marketplace that is not synchronized from a repository.

  - `name: string`

    The plugin marketplace's name, fixed for its lifetime.

  - `owner: PluginOwner`

    The organization, or the member whose personal plugin marketplace it is.

    - `PluginOwnerOrganization object`

      - `type: "organization"`

        The organization owns the plugin marketplace.

        default: organization

    - `PluginOwnerUser object`

      - `type: "user"`

        The plugin marketplace is one member's personal marketplace.

        default: user

      - `user_id: string`

        The member's User ID.

  - `source: PluginMarketplaceSource`

    Where the plugin marketplace's Plugins come from: `manual` when they are uploaded; `github`, `gitlab`, or `public_git` when they are synchronized from the Git repository the owner connected (nothing can be uploaded to such a marketplace). `directory` is Anthropic's own catalog, which this API does not list. A value this API does not yet name is returned as stored.

    - `"directory"`

    - `"github"`

    - `"gitlab"`

    - `"manual"`

    - `"public_git"`

  - `sync_status: "failed_auth" or "failed_content" or "failed_limits" or 3 more or null`

    Outcome of the plugin marketplace's most recent synchronization: one of `success`, `in_progress`, `failed_content`, `failed_transient`, `failed_auth`, `failed_limits`; a value this API does not yet name is returned as stored. Null until a synchronization is first attempted, and therefore always null for a `manual` plugin marketplace.

    - `"failed_auth"`

    - `"failed_content"`

    - `"failed_limits"`

    - `"failed_transient"`

    - `"in_progress"`

    - `"success"`

### Errors

Any method can also return the general [HTTP errors](https://platform.claude.com/docs/en/api/errors?sdk=http).

Each code below is the value of `error.details.error_code` in the response body.

- `sandbox_egress_restricted` (HTTP status 403)

  The request came from a Claude sandbox with restricted network access, which is not allowed to make this request. Send it from outside the sandbox, or from a sandbox with unrestricted network access.
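
A script can branch on this code rather than on the HTTP status alone, since a 403 here can also mean the marketplace is a member's personal one. A minimal sketch, where the helper name `explain_update_error` and its messages are hypothetical, and which assumes the error body holds at most one `error_code` key:

```bash
# Hypothetical helper: read an error response body on stdin and explain it.
# Assumption: error.details.error_code is the only "error_code" key in the body.
explain_update_error() {
  local code
  code=$(sed -n 's/.*"error_code": *"\([^"]*\)".*/\1/p')
  case "$code" in
    sandbox_egress_restricted) echo 'send the request from outside the restricted sandbox' ;;
    '') echo 'no error_code; check the general HTTP errors' ;;
    *) echo "unrecognized error_code: $code" ;;
  esac
}
```

Pipe in a body fetched without `curl --fail`, because that flag discards the body of an error response.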

### Example

```bash
curl "https://api.anthropic.com/v1/organizations/plugin_marketplaces/$MARKETPLACE_ID" \
    -H 'Content-Type: application/json' \
    -H 'anthropic-version: 2026-10-21' \
    -H "Authorization: Bearer $ANTHROPIC_API_KEY" \
    -d '{
          "default_installation_preference": "available"
        }'
```

#### Response (200)

```json
{
  "id": "marketplace_01HxQ3v9KpZ2mTn8RwLc4Ys7",
  "created_at": "2026-03-14T09:26:53.589793Z",
  "default_installation_preference": "auto_install",
  "last_sync_ended_at": "2026-03-14T09:26:53.589793Z",
  "last_sync_read_sha": "9fceb02d0ae598e95dc970b74767f19372d61af8",
  "name": "engineering-tools",
  "owner": {
    "type": "organization"
  },
  "source": "directory",
  "sync_status": "success",
  "type": "plugin_marketplace"
}
```

## Validate Plugin Marketplace Repository

**POST** `/v1/organizations/plugin_marketplaces/validate_repository`

Check whether a plugin marketplace held in a public GitHub repository would
synchronize into claude.ai, without connecting or storing it.

To check a `.zip` of the marketplace directory instead, use Validate Plugin Marketplace Archive.

The report says whether `marketplace.json` is well-formed, which plugins a
synchronization would skip and why, and which plugins have warnings. A repository
that is missing or private, or that has no such branch or commit, is reported, not
refused: the response is a report with `valid: false`.

Plugin sources outside the marketplace are fetched anonymously from GitHub, so a
private one is reported as not found or as needing a GitHub sign-in. A source on any
other host is not fetched here, and the report notes that it will be checked when the
marketplace actually synchronizes.

Nothing is recorded on the Compliance API activity feed.

For a worked example, see [Validate marketplace content](https://platform.claude.com/docs/en/manage-claude/plugins-api?sdk=http#validate-marketplace-content)
in the Plugins API guide.

**Accepted credentials:** an Admin API key with the `read:plugins` or `write:plugins` scope; `read:org_audit` and `read:compliance_org_data` do not grant it.

**Rate limit:** 10 requests per minute per organization, shared by both validation endpoints. Each request also counts toward the 300 per minute that Plugins API `GET` requests share.

The `anthropic-beta: ce-plugins-2026-09-01` header is accepted but not required. A request without it must send `anthropic-version`. The Plugins API is available to Claude Enterprise organizations only. It is not available to Claude Platform (Claude Console) organizations, or to organizations with HIPAA readiness enabled.
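
At 10 requests per minute, spacing validations 60 / 10 = 6 seconds apart keeps a batch within the limit. A minimal sketch of pacing a batch this way; the helper name `validate_repositories` is hypothetical, and it assumes that nothing else in the organization is validating at the same time and that the URLs contain no characters that need JSON escaping.

```bash
# Hypothetical helper: validate each repository URL given as an argument.
# Assumption: no other validation requests share the limit while this runs.
# Assumption: the URLs need no JSON escaping.
validate_repositories() {
  local url first=1
  for url in "$@"; do
    # Wait 6 seconds before every request except the first.
    [ "$first" -eq 1 ] || sleep 6
    first=0
    curl --silent --show-error --fail \
        https://api.anthropic.com/v1/organizations/plugin_marketplaces/validate_repository \
        -H 'Content-Type: application/json' \
        -H 'anthropic-version: 2026-10-21' \
        -H "Authorization: Bearer $ANTHROPIC_API_KEY" \
        -d "{\"repository_url\": \"$url\"}" || return 1
    echo   # end each report with a newline
  done
}
```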

### Headers

- `"anthropic-version": optional string`

  The version of the Claude API you want to use.

  Read more about versioning and our version history [here](https://platform.claude.com/docs/en/api/versioning?sdk=http).

### Body parameters

- `repository_url: string`

  The `https://` URL of a public repository on github.com that holds the marketplace. The request returns a 400 if the URL is longer than 2,048 characters, uses any other host or scheme, has a port other than 443 or 80, contains credentials, or does not name exactly `owner/repo` (a trailing `.git` or `/` is accepted). A private or missing repository is reported in the response, not refused.

  minLength: 1

- `ref: optional string or null`

  The branch whose tip to validate, or the full 40-character SHA of the commit to validate. When omitted, defaults to the branch a synchronization would read (usually the repository's default branch); if that is not the default branch, the report's `ref` says which branch was read. The request returns a 400 if the value is an empty string, is longer than 255 characters, contains `..`, or contains a character other than ASCII letters, digits, `.`, `_`, `-`, `+`, and `/`. Any other value that is not a 40-character SHA is read as a branch name; if the repository has no such branch, the response is a report with `valid: false`, not a 400.

  minLength: 1
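
These rules can be approximated locally to avoid spending a rate-limited request on a 400. The helper names `is_acceptable_repository_url` and `classify_ref` are hypothetical. The sketch assumes a lowercase `github.com` host, no query string or fragment, and a hexadecimal SHA; the server's own checks remain the authority.

```bash
# Hypothetical helper: succeed if the URL looks like https://github.com/owner/repo.
# Assumption: lowercase host, and no query string or fragment.
is_acceptable_repository_url() {
  [ "${#1}" -le 2048 ] || return 1
  printf '%s\n' "$1" | grep -Eqx 'https://github\.com(:443|:80)?/[^/?#]+/[^/?#]+/?'
}

# Hypothetical helper: print "rejected", "commit", or "branch" for a ref value.
classify_ref() {
  local LC_ALL=C   # keep the character ranges ASCII-only
  if [ -z "$1" ] || [ "${#1}" -gt 255 ]; then
    echo rejected
    return
  fi
  case "$1" in
    *..*|*[!A-Za-z0-9._+/-]*) echo rejected ;;
    # Any non-hexadecimal character rules out a SHA.
    *[!0-9a-fA-F]*) echo branch ;;
    # Assumption: all-hexadecimal and exactly 40 characters means a commit SHA.
    *) if [ "${#1}" -eq 40 ]; then echo commit; else echo branch; fi ;;
  esac
}

classify_ref main      # prints "branch"
classify_ref 9fceb02   # prints "branch"
classify_ref 'a..b'    # prints "rejected"
```

An abbreviated SHA such as `9fceb02` is read as a branch name, so pass the full SHA to validate a specific commit.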

### Returns

- `PluginMarketplaceValidationReport object`

  The outcome of validating plugin marketplace content: a report, not a
  stored object, so nothing in it can be retrieved afterwards.

  - `type: "plugin_marketplace_validation_report"`

    Always `plugin_marketplace_validation_report`.

    default: plugin_marketplace_validation_report

  - `commit_sha: string or null`

    The full SHA of the commit that was validated. For a repository, the commit that was read; for an uploaded archive, the commit recorded in the archive's comment (as a Git host's download writes it; not verified). Null otherwise.

  - `manifest_error: string or null`

    Set when nothing could be validated: the repository or archive could not be read, or `marketplace.json` is missing, malformed, or over a limit. Null otherwise.

  - `manifest_error_code: string or null`

    A stable identifier for `manifest_error`; null when `manifest_error` is null. For these codes, try the same request again later: `marketplace_host_rate_limited`, `marketplace_host_server_error`, `marketplace_host_timeout`, `marketplace_host_unreachable`, `marketplace_repo_access_denied`, `marketplace_validate_deadline_exceeded`, `marketplace_validate_network_error`. Any other code usually means there is something to fix, which `manifest_error` describes. More codes may be added. `marketplace_validate_deadline_exceeded` can recur when plugin sources outside the marketplace are too many or too large.

  - `plugin_errors: array of PluginMarketplaceValidationPluginErrorObject`

    One entry per plugin a synchronization would skip entirely, identified by the plugin's name in `marketplace.json`.

    - `error: string`

      Why the plugin would be skipped by a synchronization.

    - `error_code: string`

      A stable identifier for the reason; this is the value to branch on. For these codes, try the same request again later: `marketplace_host_rate_limited`, `marketplace_host_server_error`, `marketplace_host_timeout`, `marketplace_host_unreachable`, `marketplace_repo_access_denied`, `marketplace_sync_transient_fetch_budget_exhausted`. Any other code usually means there is something to fix, which `error` describes. More codes may be added.

    - `name: string`

      The plugin's name, as its entry in `marketplace.json` declares it.

  - `plugin_warnings: array of PluginMarketplaceValidationPluginWarnings`

    One entry per plugin that has warnings, identified by the plugin's name in `marketplace.json`.

    - `name: string`

      The plugin's name, as its entry in `marketplace.json` declares it.

    - `warnings: array of PluginMarketplaceValidationPluginWarning`

      The plugin's warnings.

      - `error_code: string`

        A stable identifier for the kind of warning. `message` says what to do, if anything. More codes may be added.

      - `message: string`

        What the warning is about, such as what would be left out and why.

  - `ref: string or null`

    For a repository, the branch that was read by name: the one requested, or else the branch a synchronization of this repository is set to read. Null in three cases: no branch is named or set and the repository's default branch was read; the request named a commit SHA; or the content was an uploaded archive.

  - `total_plugin_count: number`

    How many plugins `marketplace.json` declares; 0 when it could not be read.

  - `valid: boolean`

    True when `marketplace.json` is well-formed and no plugin would be skipped; warnings never make it false.
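
Deciding between retrying and fixing comes down to the error code. A minimal sketch, where the helper name `action_for_code` is hypothetical and which assumes that the retry lists for `manifest_error_code` and `plugin_errors[].error_code` can be merged into one check:

```bash
# Hypothetical helper: print "retry" or "fix" for a report's error code.
# Assumption: the manifest and per-plugin retry lists can share one check.
action_for_code() {
  case "$1" in
    # Listed as retryable for both manifest and plugin errors.
    marketplace_host_rate_limited|marketplace_host_server_error) echo retry ;;
    marketplace_host_timeout|marketplace_host_unreachable) echo retry ;;
    marketplace_repo_access_denied) echo retry ;;
    # Listed for manifest_error_code only.
    marketplace_validate_deadline_exceeded|marketplace_validate_network_error) echo retry ;;
    # Listed for plugin_errors only.
    marketplace_sync_transient_fetch_budget_exhausted) echo retry ;;
    # Any other code, including ones added later.
    *) echo fix ;;
  esac
}

action_for_code marketplace_host_timeout              # prints "retry"
action_for_code marketplace_sync_manifest_not_found   # prints "fix"
```

A caller should cap its retries, since `marketplace_validate_deadline_exceeded` can recur.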

### Errors

Any method can also return the general [HTTP errors](https://platform.claude.com/docs/en/api/errors?sdk=http).

Each code below is the value of `error.details.error_code` in the response body.

- `sandbox_egress_restricted` (HTTP status 403)

  The request came from a Claude sandbox with restricted network access, which is not allowed to make this request. Send it from outside the sandbox, or from a sandbox with unrestricted network access.

### Example

```bash
curl https://api.anthropic.com/v1/organizations/plugin_marketplaces/validate_repository \
    -H 'Content-Type: application/json' \
    -H 'anthropic-version: 2026-10-21' \
    -H "Authorization: Bearer $ANTHROPIC_API_KEY" \
    -d '{
          "repository_url": "https://github.com/example-org/example-marketplace",
          "ref": "main"
        }'
```

#### Response (200)

```json
{
  "commit_sha": "9fceb02d0ae598e95dc970b74767f19372d61af8",
  "manifest_error": "manifest_error",
  "manifest_error_code": "marketplace_sync_manifest_not_found",
  "plugin_errors": [
    {
      "error": "error",
      "error_code": "marketplace_sync_plugin_missing_manifest",
      "name": "name"
    }
  ],
  "plugin_warnings": [
    {
      "name": "name",
      "warnings": [
        {
          "error_code": "marketplace_sync_zipball_symlink_dangling",
          "message": "message"
        }
      ]
    }
  ],
  "ref": "main",
  "total_plugin_count": 0,
  "type": "plugin_marketplace_validation_report",
  "valid": false
}
```

## Validate Plugin Marketplace Archive

**POST** `/v1/organizations/plugin_marketplaces/validate_archive`

Check whether a plugin marketplace, uploaded as a `.zip` of the marketplace
directory, would synchronize into claude.ai, without connecting or storing it.

To check a public GitHub repository instead, use Validate Plugin Marketplace Repository.

The report says whether `marketplace.json` is well-formed, which plugins a
synchronization would skip and why, and which plugins have warnings. An archive that
cannot be read as a marketplace is reported, not refused: the response is a report
with `valid: false`.

Plugin sources outside the marketplace are fetched anonymously from GitHub, so a
private one is reported as not found or as needing a GitHub sign-in. A source on any
other host is not fetched here, and the report notes that it will be checked when the
marketplace actually synchronizes.

Nothing is recorded on the Compliance API activity feed.

For a worked example, see [Validate marketplace content](https://platform.claude.com/docs/en/manage-claude/plugins-api?sdk=http#validate-marketplace-content)
in the Plugins API guide.

**Accepted credentials:** an Admin API key with the `read:plugins` or `write:plugins` scope; `read:org_audit` and `read:compliance_org_data` do not grant it.

**Rate limit:** 10 requests per minute per organization, shared by both validation endpoints. Each request also counts toward the 300 per minute that Plugins API `GET` requests share.

The `anthropic-beta: ce-plugins-2026-09-01` header is accepted but not required. A request without it must send `anthropic-version`. The Plugins API is available to Claude Enterprise organizations only. It is not available to Claude Platform (Claude Console) organizations, or to organizations with HIPAA readiness enabled.

### Headers

- `"anthropic-version": optional string`

  The version of the Claude API you want to use.

  Read more about versioning and our version history [here](https://platform.claude.com/docs/en/api/versioning?sdk=http).

### Body parameters (form-data)

- `archive: file`

  A `.zip` of the marketplace directory (its contents at the root, or wrapped in one folder as a Git host's download produces), sent as a file part with a filename. It must be DEFLATE- or STORE-compressed and at most 32 MB. A part sent without a filename, a second archive part, or any other form field returns a 400; a larger archive returns a 413.

  format: binary
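
One way to produce such an archive is `git archive`, sketched here with a size check before the upload. The helper name `validate_head_archive` is hypothetical. The sketch assumes that the marketplace directory is the root of the current Git repository, and it reads 32 MB conservatively as 32,000,000 bytes.

```bash
# Hypothetical helper: zip the current commit and submit it for validation.
# Assumption: run from a Git repository whose root is the marketplace directory.
# The parentheses run the body in a subshell, so the trap cleans up on exit.
validate_head_archive() (
  dir=$(mktemp -d) || exit 1
  trap 'rm -rf "$dir"' EXIT
  zip="$dir/marketplace.zip"

  git archive --format=zip --output="$zip" HEAD || exit 1

  # Assumption: 32 MB is taken as 32,000,000 bytes.
  if [ "$(wc -c < "$zip")" -gt 32000000 ]; then
    echo 'archive is larger than 32 MB' >&2
    exit 1
  fi

  # -F with @ sends a multipart file part that includes the filename.
  curl --silent --show-error --fail \
      https://api.anthropic.com/v1/organizations/plugin_marketplaces/validate_archive \
      -H 'anthropic-version: 2026-10-21' \
      -H "Authorization: Bearer $ANTHROPIC_API_KEY" \
      -F "archive=@$zip"
)
```

When given a commit, `git archive` stores the commit ID as the zip file's comment, so the report's `commit_sha` may be populated. Uncommitted changes are not included in the archive.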

### Returns

- `PluginMarketplaceValidationReport object`

  The outcome of validating plugin marketplace content: a report, not a
  stored object, so nothing in it can be retrieved afterwards.

  - `type: "plugin_marketplace_validation_report"`

    Always `plugin_marketplace_validation_report`.

    default: plugin_marketplace_validation_report

  - `commit_sha: string or null`

    The full SHA of the commit that was validated. For a repository, the commit that was read; for an uploaded archive, the commit recorded in the archive's comment (as a Git host's download writes it; not verified). Null otherwise.

  - `manifest_error: string or null`

    Set when nothing could be validated: the repository or archive could not be read, or `marketplace.json` is missing, malformed, or over a limit. Null otherwise.

  - `manifest_error_code: string or null`

    A stable identifier for `manifest_error`; null when `manifest_error` is null. For these codes, try the same request again later: `marketplace_host_rate_limited`, `marketplace_host_server_error`, `marketplace_host_timeout`, `marketplace_host_unreachable`, `marketplace_repo_access_denied`, `marketplace_validate_deadline_exceeded`, `marketplace_validate_network_error`. Any other code usually means there is something to fix, which `manifest_error` describes. More codes may be added. `marketplace_validate_deadline_exceeded` can recur when plugin sources outside the marketplace are too many or too large.

  - `plugin_errors: array of PluginMarketplaceValidationPluginErrorObject`

    One entry per plugin a synchronization would skip entirely, identified by the plugin's name in `marketplace.json`.

    - `error: string`

      Why the plugin would be skipped by a synchronization.

    - `error_code: string`

      A stable identifier for the reason; this is the value to branch on. For these codes, try the same request again later: `marketplace_host_rate_limited`, `marketplace_host_server_error`, `marketplace_host_timeout`, `marketplace_host_unreachable`, `marketplace_repo_access_denied`, `marketplace_sync_transient_fetch_budget_exhausted`. Any other code usually means there is something to fix, which `error` describes. More codes may be added.

    - `name: string`

      The plugin's name, as its entry in `marketplace.json` declares it.

  - `plugin_warnings: array of PluginMarketplaceValidationPluginWarnings`

    One entry per plugin that has warnings, identified by the plugin's name in `marketplace.json`.

    - `name: string`

      The plugin's name, as its entry in `marketplace.json` declares it.

    - `warnings: array of PluginMarketplaceValidationPluginWarning`

      The plugin's warnings.

      - `error_code: string`

        A stable identifier for the kind of warning. `message` says what to do, if anything. More codes may be added.

      - `message: string`

        What the warning is about, such as what would be left out and why.

  - `ref: string or null`

    For a repository, the name of the branch that was read: the requested branch or, if none was requested, the branch a synchronization of this repository is set to read. Null in three cases: no branch was named or set, so the repository's default branch was read; the request was by commit SHA; or the content was an uploaded archive.

  - `total_plugin_count: number`

    How many plugins marketplace.json declares; 0 when it could not be read.

  - `valid: boolean`

    True when marketplace.json is well-formed and no plugin would be skipped; warnings never make it false.
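
A minimal sketch of retrying on the transient `manifest_error_code` values listed above. The function names, the `MAX_ATTEMPTS` and `RETRY_DELAY` variables, and the linear backoff are hypothetical choices, not part of the API. The wrapped command is assumed to send the validation request and print only the report's `manifest_error_code` (or `null`).

```bash
# Hypothetical helper: succeeds when the code is one the API says to retry.
is_transient_manifest_code() {
  case "$1" in
    marketplace_host_rate_limited | marketplace_host_server_error | \
    marketplace_host_timeout | marketplace_host_unreachable | \
    marketplace_repo_access_denied | marketplace_validate_deadline_exceeded | \
    marketplace_validate_network_error) return 0 ;;
    *) return 1 ;; # includes null and any code added later
  esac
}

# Hypothetical helper: runs "$@" until it prints a non-transient code or the
# attempts run out, then prints the last code seen.
validate_with_retry() {
  attempt=1
  while :; do
    code=$("$@") || return 1
    if ! is_transient_manifest_code "$code" || [ "$attempt" -ge "${MAX_ATTEMPTS:-3}" ]; then
      echo "$code"
      return 0
    fi
    # Assumed backoff: wait longer after each failed attempt.
    sleep $((attempt * ${RETRY_DELAY:-5}))
    attempt=$((attempt + 1))
  done
}
```

The attempt cap matters because `marketplace_validate_deadline_exceeded` can recur, so an unbounded loop might never finish.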

### Errors

Any method can also return the general [HTTP errors](https://platform.claude.com/docs/en/api/errors?sdk=http).

Each code below is the value of `error.details.error_code` in the response body.

- `unsupported_charset` (HTTP status 400)

  The request's `Content-Type` header names a charset other than UTF-8, ISO-8859-1 or US-ASCII. Send the request with no charset, or with one of these.

- `sandbox_egress_restricted` (HTTP status 403)

  The request came from a Claude sandbox with restricted network access, which is not allowed to make this request. Send it from outside the sandbox, or from a sandbox with unrestricted network access.
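
One way to act on these errors is to branch on the HTTP status and `error.details.error_code` together. This is a sketch: `explain_error` and its messages are hypothetical, and the caller is assumed to have already extracted the code from the response body.

```bash
# Hypothetical helper. $1 = HTTP status, $2 = error.details.error_code (may be empty).
explain_error() {
  case "$1:$2" in
    400:unsupported_charset)
      echo "resend with no charset, or with UTF-8, ISO-8859-1 or US-ASCII" ;;
    403:sandbox_egress_restricted)
      echo "resend from outside the sandbox, or from one with unrestricted network access" ;;
    *)
      # Anything else is treated as one of the general HTTP errors.
      echo "general HTTP error $1" ;;
  esac
}
```

Assuming `jq` is installed and the body was saved to a hypothetical `error.json`, `jq -r '.error.details.error_code // empty' error.json` yields the second argument.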

### Example

```bash
curl https://api.anthropic.com/v1/organizations/plugin_marketplaces/validate_archive \
    -H 'Content-Type: multipart/form-data' \
    -H 'anthropic-version: 2026-10-21' \
    -H "Authorization: Bearer $ANTHROPIC_API_KEY" \
    -F 'archive=@/path/to/archive'
```

#### Response (200)

```json
{
  "commit_sha": "9fceb02d0ae598e95dc970b74767f19372d61af8",
  "manifest_error": "manifest_error",
  "manifest_error_code": "marketplace_sync_manifest_not_found",
  "plugin_errors": [
    {
      "error": "error",
      "error_code": "marketplace_sync_plugin_missing_manifest",
      "name": "name"
    }
  ],
  "plugin_warnings": [
    {
      "name": "name",
      "warnings": [
        {
          "error_code": "marketplace_sync_zipball_symlink_dangling",
          "message": "message"
        }
      ]
    }
  ],
  "ref": "main",
  "total_plugin_count": 0,
  "type": "plugin_marketplace_validation_report",
  "valid": false
}
```
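
As the sample shows, content that fails validation can still come back with status 200, so a script has to read `valid` rather than rely on the status alone. A minimal sketch of a pre-publish check follows; the three function names and the exit codes are hypothetical, and the request mirrors the example above.

```bash
# Hypothetical wrapper around the request above; curl sets the multipart header for -F.
validate_archive() {
  curl -sS --fail https://api.anthropic.com/v1/organizations/plugin_marketplaces/validate_archive \
    -H 'anthropic-version: 2026-10-21' \
    -H "Authorization: Bearer $ANTHROPIC_API_KEY" \
    -F "archive=@$1"
}

# Succeeds when the report on stdin has "valid": true.
# Assumption: the top-level field is the only key named "valid".
report_is_valid() {
  grep -Eq '"valid"[[:space:]]*:[[:space:]]*true'
}

# Prints the report, then returns 0 (valid), 1 (not valid) or 2 (request failed).
check_archive() {
  report=$(validate_archive "$1") || return 2
  printf '%s\n' "$report"
  printf '%s\n' "$report" | report_is_valid
}
```

For example, `check_archive /path/to/archive > report.json` keeps a copy of the report, which cannot be retrieved from the API afterwards.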

## Domain types

### Plugin Marketplace

- `PluginMarketplace object`

  - `type: "plugin_marketplace"`

    Always `plugin_marketplace`.

    default: plugin_marketplace

  - `id: string`

    The plugin marketplace's ID, prefixed `marketplace_`.

  - `created_at: string`

    When the plugin marketplace was created, as an RFC 3339 timestamp.

    format: date-time

  - `default_installation_preference: PluginInstallationPreference or null`

    For an organization plugin marketplace, the organization-wide setting applied to every Plugin in it that has no setting of its own. Null for a member's personal plugin marketplace. One of `required`, `auto_install`, `available`, `not_available`; a value this API does not yet name is returned as stored.

    - `"auto_install"`

    - `"available"`

    - `"not_available"`

    - `"required"`

  - `last_sync_ended_at: string or null`

    When the most recently finished synchronization attempt ended, whatever its outcome, as an RFC 3339 timestamp. For a repository plugin marketplace on which no synchronization has run yet, the time it was created. Null for a plugin marketplace that is not synchronized from a repository.

    format: date-time

  - `last_sync_read_sha: string or null`

    The commit read by the last synchronization attempt that reached the repository, whether or not its content was then accepted (see `sync_status`). An attempt that ends in `failed_auth` or `failed_transient` leaves it unchanged. Null until an attempt has first read the repository, and for a plugin marketplace that is not synchronized from a repository.

  - `name: string`

    The plugin marketplace's name, fixed for its lifetime.

  - `owner: PluginOwner`

    The organization, or the member whose personal plugin marketplace it is.

    - `PluginOwnerOrganization object`

      - `type: "organization"`

        The Plugin lives in a plugin marketplace the organization owns.

        default: organization

    - `PluginOwnerUser object`

      - `type: "user"`

        The Plugin lives in one member's personal plugin marketplace.

        default: user

      - `user_id: string`

        The member's User ID.

  - `source: PluginMarketplaceSource`

    Where the plugin marketplace's Plugins come from: `manual` when they are uploaded; `github`, `gitlab` or `public_git` when they are synchronized from the Git repository the owner connected (nothing can be uploaded in that case); `directory` for Anthropic's own catalog, which this API does not list. A value this API does not yet name is returned as stored.

    - `"directory"`

    - `"github"`

    - `"gitlab"`

    - `"manual"`

    - `"public_git"`

  - `sync_status: "failed_auth" or "failed_content" or "failed_limits" or 3 more or null`

    Outcome of the plugin marketplace's most recent synchronization: one of `success`, `in_progress`, `failed_content`, `failed_transient`, `failed_auth`, `failed_limits`; a value this API does not yet name is returned as stored. Null until a synchronization is first attempted, and therefore always null for a `manual` plugin marketplace.

    - `"failed_auth"`

    - `"failed_content"`

    - `"failed_limits"`

    - `"failed_transient"`

    - `"in_progress"`

    - `"success"`
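
Because `last_sync_read_sha` is set whether or not the content was accepted, it is only meaningful alongside `sync_status`. The sketch below reads the two fields together. `describe_sync_sha` and its wording are hypothetical.

```bash
# Hypothetical helper. $1 = sync_status, $2 = last_sync_read_sha ("null" when null).
describe_sync_sha() {
  sync_status=$1
  sha=$2
  if [ "$sha" = null ]; then
    echo "no commit read"
    return 0
  fi
  case "$sync_status" in
    success) echo "accepted: $sha" ;;
    # These outcomes leave the SHA unchanged, so it predates the latest attempt.
    failed_auth | failed_transient) echo "from an earlier attempt: $sha" ;;
    # Any other status, including one this API does not yet name.
    *) echo "unconfirmed: $sha" ;;
  esac
}
```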

### Plugin Marketplace Source

- `PluginMarketplaceSource = "directory" or "github" or "gitlab" or 2 more`

  - `"directory"`

  - `"github"`

  - `"gitlab"`

  - `"manual"`

  - `"public_git"`
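
A client choosing where to put a Plugin might group these values by how content reaches the marketplace. This is a sketch: `content_path` and its labels are hypothetical, and sending unrecognized values to a separate branch is an assumed precaution, since a value this API does not yet name is returned as stored.

```bash
# Hypothetical helper. $1 = the marketplace's source value.
content_path() {
  case "$1" in
    manual) echo "upload" ;;
    github | gitlab | public_git) echo "repository" ;; # synchronized, no uploads
    directory) echo "catalog" ;;                       # Anthropic's own catalog
    *) echo "unknown" ;;                               # assumption: do not upload
  esac
}
```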

### Plugin Marketplace Validation Plugin Error Object

- `PluginMarketplaceValidationPluginErrorObject object`

  - `error: string`

    Why a synchronization would skip the plugin.

  - `error_code: string`

    A stable identifier for the reason, and the value to branch on. For these codes, try the same request again later: `marketplace_host_rate_limited`, `marketplace_host_server_error`, `marketplace_host_timeout`, `marketplace_host_unreachable`, `marketplace_repo_access_denied`, `marketplace_sync_transient_fetch_budget_exhausted`. Any other code usually means there is something to fix, which `error` describes. More codes may be added.

  - `name: string`

    The plugin's name, as its entry in marketplace.json declares it.
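
A report can hold several of these objects, so a caller needs one decision for the whole set. A minimal sketch, assuming one `error_code` per input line: `triage_plugin_errors` and its `clean`, `retry` and `fix` labels are hypothetical, as is the rule that a single non-transient code outweighs any number of transient ones.

```bash
# Hypothetical helper: reads error_code values from stdin, prints one verdict.
triage_plugin_errors() {
  verdict=clean
  # The second test keeps a final line that has no trailing newline.
  while IFS= read -r code || [ -n "$code" ]; do
    case "$code" in
      '') ;; # ignore blank lines
      marketplace_host_rate_limited | marketplace_host_server_error | \
      marketplace_host_timeout | marketplace_host_unreachable | \
      marketplace_repo_access_denied | \
      marketplace_sync_transient_fetch_budget_exhausted)
        # Assumption: never downgrade "fix" to "retry".
        [ "$verdict" = fix ] || verdict=retry ;;
      *) verdict=fix ;; # includes any code added later
    esac
  done
  echo "$verdict"
}
```

Assuming `jq` and a hypothetical saved `report.json`: `jq -r '.plugin_errors[].error_code' report.json | triage_plugin_errors`.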

### Plugin Marketplace Validation Plugin Warning

- `PluginMarketplaceValidationPluginWarning object`

  - `error_code: string`

    A stable identifier for the kind of warning. `message` says what to do, if anything. More codes may be added.

  - `message: string`

    What the warning is about, such as what would be left out and why.

### Plugin Marketplace Validation Plugin Warnings

- `PluginMarketplaceValidationPluginWarnings object`

  - `name: string`

    The plugin's name, as its entry in marketplace.json declares it.

  - `warnings: array of PluginMarketplaceValidationPluginWarning`

    The plugin's warnings.

    - `error_code: string`

      A stable identifier for the kind of warning. `message` says what to do, if anything. More codes may be added.

    - `message: string`

      What the warning is about, such as what would be left out and why.

### Plugin Marketplace Validation Report

- `PluginMarketplaceValidationReport object`

  The outcome of validating plugin marketplace content: a report, not a
  stored object, so nothing in it can be retrieved afterwards.

  - `type: "plugin_marketplace_validation_report"`

    Always `plugin_marketplace_validation_report`.

    default: plugin_marketplace_validation_report

  - `commit_sha: string or null`

    The full SHA of the commit that was validated. For a repository, the commit that was read. For an uploaded archive, the commit recorded in the archive's comment (as a Git host's download writes it; not verified), or null if none is recorded.

  - `manifest_error: string or null`

    Set when nothing could be validated: the repository or archive could not be read, or marketplace.json is missing, malformed or over a limit. Null otherwise.

  - `manifest_error_code: string or null`

    A stable identifier for `manifest_error`; null when `manifest_error` is null. For these codes, try the same request again later: `marketplace_host_rate_limited`, `marketplace_host_server_error`, `marketplace_host_timeout`, `marketplace_host_unreachable`, `marketplace_repo_access_denied`, `marketplace_validate_deadline_exceeded`, `marketplace_validate_network_error`. Of these, `marketplace_validate_deadline_exceeded` can recur when the plugin sources outside the marketplace are too many or too large. Any other code usually means there is something to fix, which `manifest_error` describes. More codes may be added.

  - `plugin_errors: array of PluginMarketplaceValidationPluginErrorObject`

    One entry per plugin that a synchronization would skip entirely, identified by the plugin's name in marketplace.json.

    - `error: string`

      Why a synchronization would skip the plugin.

    - `error_code: string`

      A stable identifier for the reason, and the value to branch on. For these codes, try the same request again later: `marketplace_host_rate_limited`, `marketplace_host_server_error`, `marketplace_host_timeout`, `marketplace_host_unreachable`, `marketplace_repo_access_denied`, `marketplace_sync_transient_fetch_budget_exhausted`. Any other code usually means there is something to fix, which `error` describes. More codes may be added.

    - `name: string`

      The plugin's name, as its entry in marketplace.json declares it.

  - `plugin_warnings: array of PluginMarketplaceValidationPluginWarnings`

    One entry per plugin that has warnings, identified by the plugin's name in marketplace.json.

    - `name: string`

      The plugin's name, as its entry in marketplace.json declares it.

    - `warnings: array of PluginMarketplaceValidationPluginWarning`

      The plugin's warnings.

      - `error_code: string`

        A stable identifier for the kind of warning. `message` says what to do, if anything. More codes may be added.

      - `message: string`

        What the warning is about, such as what would be left out and why.

  - `ref: string or null`

    For a repository, the name of the branch that was read: the requested branch or, if none was requested, the branch a synchronization of this repository is set to read. Null in three cases: no branch was named or set, so the repository's default branch was read; the request was by commit SHA; or the content was an uploaded archive.

  - `total_plugin_count: number`

    How many plugins marketplace.json declares; 0 when it could not be read.

  - `valid: boolean`

    True when marketplace.json is well-formed and no plugin would be skipped; warnings never make it false.
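
The report's fields are easiest to read in order: a manifest error means nothing was validated, so the per-plugin counts only matter when it is null. The sketch below condenses a report into one line. `summarize_report` is hypothetical.

```bash
# Hypothetical helper.
# $1 = manifest_error_code ("null" when null), $2 = total_plugin_count,
# $3 = number of plugin_errors entries, $4 = number of plugin_warnings entries.
summarize_report() {
  if [ "$1" != null ]; then
    echo "not validated: $1"
    return 0
  fi
  # Warnings are listed separately because they never make the report invalid.
  echo "$2 plugins declared; $3 would be skipped, $4 with warnings"
}
```

Assuming `jq` and a hypothetical saved `report.json`, the arguments can come from `jq -r '[.manifest_error_code, .total_plugin_count, (.plugin_errors | length), (.plugin_warnings | length)] | map(tostring) | join(" ")' report.json`.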