---
title: Plugins
url: https://platform.claude.com/docs/en/api/organization/analytics/plugins
---

# Plugins

## Get Plugin Usage

**GET** `/v1/organizations/analytics/plugins`

Get paginated per-plugin install and invocation usage for a given day or date range.

Returns plugin usage metrics for the organization across Claude Code,
Cowork, and Chat and Cowork unified (Cowork's features inside claude.ai
chat), sorted by plugin name. The `plugin_name` value `third-party` is an
aggregate bucket, not a plugin: it collects plugin activity, from any
surface, for which the reporting client did not provide a plugin name. An
organization's own plugins can therefore contribute both to their own named
rows and to this bucket.
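
One way to gauge how much activity the named rows may be missing is to
measure the bucket's share of all invocations. The following is a minimal
sketch, assuming `jq` is installed and that standard input holds a single
ungrouped response containing every row; `third_party_share` is a
hypothetical helper name.

```bash
# Hypothetical helper: print the whole-number percentage (rounded down) of
# invocations that landed in the `third-party` bucket.
# Assumes jq is installed and stdin is one complete, ungrouped response.
third_party_share() {
  jq -r '
    ([.data[].invocation_count] | add // 0) as $total
    | ([.data[] | select(.plugin_name == "third-party") | .invocation_count]
        | add // 0) as $bucket
    | if $total == 0 then 0 else ($bucket * 100 / $total | floor) end
  '
}
```

Pipe a response body into `third_party_share`. A high share suggests that
the named rows may undercount some plugins.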

The `plugin_name` value `anthropic-skills` is usually not a plugin that
members installed. It collects use of skills that the Claude desktop app
adds to some of the Cowork and Claude Code sessions it runs, such as
Anthropic's built-in skills and skills enabled on a member's account.
Skills used in chat or in cloud sessions almost never add to this row, so
its counts can fall even when skill use does not, for example when work
moves to chat or cloud sessions after Chat and Cowork unified is turned on.

Skill use recorded without any plugin does not appear in any `/plugins` row.
`third-party` does not collect it, because that row covers only plugins
whose name was not provided. Outside those desktop sessions, such skill use
can include skills enabled on a member's account. Use `/skills` to track
skill use.
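
A report on individual plugins may want to set both special rows aside. A
minimal sketch, assuming `jq` is installed and standard input is a response
body; `named_plugin_rows` is a hypothetical helper name.

```bash
# Hypothetical helper: print a JSON array of the rows in `data`, leaving out
# the `third-party` and `anthropic-skills` rows.
# Assumes jq is installed and stdin is a response body.
named_plugin_rows() {
  jq -c '[
    .data[]
    | select(.plugin_name != "third-party"
             and .plugin_name != "anthropic-skills")
  ]'
}
```

Because `anthropic-skills` is only *usually* not a member-installed plugin,
consider reporting that row separately instead of discarding it.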

Use `group_by[]` to break usage out per member, per RBAC group, or per
product surface, and `filter[]` to scope results; the parameter
descriptions list the supported dimensions. Requires an API key with the
`read:analytics` scope. Set `starting_date` (and optionally `ending_date`)
to select range-rollup mode, as on `/skills`.
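
Grouping and filtering can be combined in one request, for example to get
per-member usage within one RBAC group. A minimal sketch, assuming
`ANTHROPIC_API_KEY` holds a key with the `read:analytics` scope;
`plugins_by_member` and its arguments are hypothetical.

```bash
# Hypothetical helper: per-member plugin usage for one day and one RBAC group.
# Usage: plugins_by_member YYYY-MM-DD GROUP_ID
# Assumes ANTHROPIC_API_KEY has the read:analytics scope.
plugins_by_member() {
  local day="$1" group_id="$2"
  # -G sends the --data-urlencode pairs as the query string of a GET request.
  curl -sS -G https://api.anthropic.com/v1/organizations/analytics/plugins \
      -H 'anthropic-version: 2026-10-21' \
      -H "Authorization: Bearer $ANTHROPIC_API_KEY" \
      --data-urlencode "date=$day" \
      --data-urlencode 'group_by[]=user_id' \
      --data-urlencode "filter[]=rbac_group_id:$group_id"
}
```

Each returned row then carries a `user_id` field alongside the plugin
metrics.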

### Query parameters

- `date: optional string`

  UTC date in YYYY-MM-DD format. The day to get plugin usage for. Data is typically available with a 1-day lag (varies by query; the error for a too-recent date names the latest available day) and may be revised by a few percent over the following days. No earlier than 2026-01-01.

  format: date

- `ending_date: optional string`

  UTC date in YYYY-MM-DD format. End of the date range (exclusive); only valid with `starting_date`. Data is typically available with a 1-day lag (varies by query; the error for a too-recent date names the latest available day), so this can be at most today. Defaults to today when omitted; the default is resolved once when the first page is served and reused for the rest of the pagination sequence. At most 366 days after `starting_date`.

  format: date

- `"filter[]": optional array of string`

  Filters as `dimension:value`, e.g. `filter[]=rbac_group_id:{id}`. Repeat the parameter to combine filters: values within one dimension are combined with OR, and different dimensions are combined with AND. Supported dimensions on this endpoint: `plugin_name`, `product`, `rbac_group_id`, `user_id`. An unsupported dimension returns 400. At most 100 entries.

  Value forms: `plugin_name` matches case-insensitively. `product` is `chat_cowork_unified`, `claude_code`, or `cowork` (the only surfaces with plugin attribution); `chat_cowork_unified` is accepted only where Chat and Cowork unified is available. `rbac_group_id` takes the tagged id (`rbac_group_...`, as emitted in responses and by the spend-limits API) or a bare group UUID, and matches users who held the group at any point during each covered UTC day (time-of-usage attribution). `user_id` takes a tagged user id (`user_...`), as emitted in responses.

  maxItems: 100

- `"group_by[]": optional array of AnalyticsPluginGroupBy`

  Dimensions to break results out by (e.g. `group_by[]=user_id`). Supported on this endpoint: `product`, `rbac_group_id`, `user_id`. An unsupported dimension returns 400. On this endpoint, `product` is always one of `chat_cowork_unified`, `claude_code`, or `cowork` (the surfaces with plugin attribution). Grouped rows carry the requested dimension values as additional fields and paginate like ungrouped responses via `next_page`. `rbac_group_id` attributes a user to every group they held at any point during each covered UTC day, so grouped rows are not an exclusive partition and can sum above org-level totals. At most 100 entries.

  maxItems: 100

  - `"product"`

  - `"rbac_group_id"`

  - `"user_id"`

- `limit: optional number`

  Number of results per page (1-1000, default 100).

  minimum: 1, maximum: 1000

- `order: optional AnalyticsOrder`

  Sort direction: `asc` or `desc`. Applies to `order_by`, or to the endpoint's default sort field when `order_by` is omitted. Defaults to `asc` for the default sort field and to `desc` when `order_by` names a metric (a top-N ranking).

  - `"asc"`

  - `"desc"`

- `order_by: optional string`

  Sort field. Supported on this endpoint: `plugin_name`, `distinct_user_count`, `install_count`, `invocation_count`. An unsupported value returns 400. The default is `plugin_name`. Sending it, or `order` without `order_by`, returns 400 if the request also has `group_by[]` or a filter on `product`, `rbac_group_id`, or `user_id`.

- `page: optional string`

  Opaque cursor from a previous response's `next_page` field.

- `starting_date: optional string`

  UTC date in YYYY-MM-DD format. Start of a date range (inclusive). Enables rollup mode: one row per entity, aggregated over the whole range. Addable counters are summed across days. A distinct count is never summed where summing could double-count; its range value is instead recomputed exactly over the window, approximated (typical error under 2%), or null. For creation-event counts, whose per-day values cannot overlap, the range value is a per-day sum that is itself exact. Each field's own description says which method applies. Use either `date` or `starting_date`, not both. Data is typically available with a 1-day lag (varies by query; the error for a too-recent date names the latest available day) and may be revised by a few percent over the following days. No earlier than 2026-01-01.

  format: date
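
These parameters can be combined into two common request shapes: a top-N ranking over a date range, and a filtered single-day query that mixes OR and AND. A minimal sketch, assuming `ANTHROPIC_API_KEY` holds a key with the `read:analytics` scope; the three function names and their arguments are hypothetical.

```bash
# Hypothetical wrapper: GET the endpoint, passing extra curl arguments through.
# Assumes ANTHROPIC_API_KEY has the read:analytics scope.
get_plugins() {
  curl -sS -G https://api.anthropic.com/v1/organizations/analytics/plugins \
      -H 'anthropic-version: 2026-10-21' \
      -H "Authorization: Bearer $ANTHROPIC_API_KEY" \
      "$@"
}

# Hypothetical helper: top N plugins by invocations over [START, END).
# Usage: top_plugins START END N
# `order` is omitted because it defaults to desc when order_by names a metric.
top_plugins() {
  get_plugins \
      --data-urlencode "starting_date=$1" \
      --data-urlencode "ending_date=$2" \
      --data-urlencode 'order_by=invocation_count' \
      --data-urlencode "limit=$3"
}

# Hypothetical helper: (product is claude_code OR cowork) AND user_id matches.
# Usage: member_usage YYYY-MM-DD USER_ID
# No order_by or order here: with these filters, order_by=plugin_name, or
# order without order_by, returns 400.
member_usage() {
  get_plugins \
      --data-urlencode "date=$1" \
      --data-urlencode 'filter[]=product:claude_code' \
      --data-urlencode 'filter[]=product:cowork' \
      --data-urlencode "filter[]=user_id:$2"
}
```

Because `ending_date` is exclusive, `top_plugins 2026-03-01 2026-04-01 10` covers all of March.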

### Headers

- `"anthropic-version": optional string`

  The version of the Claude API you want to use.

  Read more about [versioning and our version history](https://platform.claude.com/docs/en/api/versioning?sdk=http).

### Returns

- `data: array of AnalyticsPluginActivity`

  - `claude_code_metrics: AnalyticsPluginClaudeCodeMetrics`

    Claude Code activity metrics for a single plugin on a given day.

    - `distinct_session_plugin_used_count: number or null`

      Number of distinct Claude Code sessions in which the plugin was invoked. Null on aggregated rows where a distinct count cannot be computed.

  - `cowork_metrics: AnalyticsPluginCoworkMetrics`

    Cowork activity metrics for a single plugin on a given day.

    - `distinct_session_plugin_used_count: number or null`

      Number of distinct Cowork sessions in which the plugin was invoked. Null on aggregated rows where a distinct count cannot be computed.

  - `distinct_user_count: number`

    Number of distinct users with recorded install or invocation activity for the plugin on the requested day (install-only users count). In date-range mode, recomputed as an exact distinct count over the requested window, never a sum of per-day values.

  - `install_count: number or null`

    Number of distinct users who installed the plugin on the requested day. In date-range mode, recomputed as an exact distinct count over the requested window, never a sum of per-day values.

  - `invocation_count: number`

    Number of plugin invocations on the requested day. In date-range mode, summed across the days in the requested window.

  - `organization_plugin_id: string or null`

    ID of the organization's own plugin that matches this row, or null if there's no match or the ID is unknown. The Plugins API uses the same ID. Usage reported for this ID may include other plugins with the same name. A future API version will move this ID to `plugin_id`.

  - `plugin_id: string or null`

    Same as `qualified_plugin_name`. A future API version will return the plugin's ID here instead.

  - `plugin_name: string`

    Name of the plugin.

  - `qualified_plugin_name: string or null`

    Plugin and marketplace name (e.g. `serena@claude-plugins-official`). Null if it isn't known.

  - `chat_cowork_unified_metrics: optional AnalyticsPluginChatCoworkUnifiedMetrics or null`

    Plugin use recorded while members had Chat and Cowork unified (Cowork's features inside claude.ai chat) turned on. A count is null in date-range mode where it cannot be computed. Omitted from the response where Chat and Cowork unified is not available.

    - `distinct_session_plugin_used_count: number or null`

      Same measure as `cowork_metrics.distinct_session_plugin_used_count`, for activity recorded while members had Chat and Cowork unified turned on. Null on aggregated rows where a distinct count cannot be computed.

  - `product: optional string or null`

    Product that produced this row's activity: one of `chat`, `claude_code`, `cowork`, `office_agent`, or `chat_cowork_unified` (Chat and Cowork unified). These are the canonical Cost & Usage product names; an `office_agent` row's per-surface breakdown is in its `office_metrics`. On `/plugins`, only `cowork`, `claude_code`, and `chat_cowork_unified` occur (the only surfaces with plugin attribution). On `/artifacts`, only `chat`, `claude_code`, `cowork`, and `chat_cowork_unified` occur (the surfaces that create artifacts). `/apps/chat/projects` does not support the product dimension (a `product` entry in `group_by[]` or `filter[]` there is rejected). Present only when the request grouped by `product`.

  - `rbac_group_id: optional string or null`

    Tagged RBAC group identifier (`rbac_group_...`), matching the spend-limits API spelling. Present only when the request grouped by `rbac_group_id`.

  - `rbac_group_name: optional string or null`

    Resolved RBAC group display name, alongside `rbac_group_id` when name resolution is available. Null if the group has been deleted or its name could not be resolved; `rbac_group_id` remains the stable key.

  - `user_id: optional string or null`

    Tagged user identifier (e.g. `user_...`). Present only when the request grouped by `user_id`.

- `next_page: string or null`

  Opaque cursor for the next page, or null if there are no more results.
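
To read every row, a client can pass each response's `next_page` back as `page` until it is null. A minimal sketch, assuming `jq` is installed, `ANTHROPIC_API_KEY` is set, and the original query parameters are repeated on each follow-up request; `fetch_all_plugins` is a hypothetical helper name.

```bash
# Hypothetical helper: print every row for one day, one JSON object per line.
# Usage: fetch_all_plugins YYYY-MM-DD
# Assumes jq is installed and ANTHROPIC_API_KEY has the read:analytics scope.
fetch_all_plugins() {
  local day="$1" page="" body
  while :; do
    # Assumption: date and limit are resent with the cursor on every page.
    # The page parameter is added only once a cursor is available.
    body=$(curl -fsS -G https://api.anthropic.com/v1/organizations/analytics/plugins \
        -H 'anthropic-version: 2026-10-21' \
        -H "Authorization: Bearer $ANTHROPIC_API_KEY" \
        --data-urlencode "date=$day" \
        --data-urlencode 'limit=1000' \
        ${page:+--data-urlencode "page=$page"}) || return 1
    printf '%s' "$body" | jq -c '.data[]'
    # A null next_page becomes an empty string, which ends the loop.
    page=$(printf '%s' "$body" | jq -r '.next_page // empty')
    [ -n "$page" ] || break
  done
}
```

The cursor is opaque, so the sketch passes it through unchanged apart from URL encoding.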

### Example

```bash
curl https://api.anthropic.com/v1/organizations/analytics/plugins \
    -H 'anthropic-version: 2026-10-21' \
    -H "Authorization: Bearer $ANTHROPIC_API_KEY"
```
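
The request above sends no query parameters. A variant that asks for a specific day might look like the following sketch, assuming curl 7.76.0 or later (for `--fail-with-body`); `plugins_for_day` is a hypothetical helper name.

```bash
# Hypothetical helper: plugin usage for one UTC day.
# Usage: plugins_for_day YYYY-MM-DD
# Assumes curl 7.76.0+. --fail-with-body exits non-zero on HTTP errors but
# still prints the response body.
plugins_for_day() {
  curl -sS --fail-with-body -G https://api.anthropic.com/v1/organizations/analytics/plugins \
      -H 'anthropic-version: 2026-10-21' \
      -H "Authorization: Bearer $ANTHROPIC_API_KEY" \
      --data-urlencode "date=$1"
}
```

Keeping the error body is useful here because the error for a too-recent date names the latest available day.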

#### Response (200)

```json
{
  "data": [
    {
      "claude_code_metrics": {
        "distinct_session_plugin_used_count": 0
      },
      "cowork_metrics": {
        "distinct_session_plugin_used_count": 0
      },
      "distinct_user_count": 0,
      "install_count": 0,
      "invocation_count": 0,
      "organization_plugin_id": "organization_plugin_id",
      "plugin_id": "plugin_id",
      "plugin_name": "plugin_name",
      "qualified_plugin_name": "qualified_plugin_name",
      "chat_cowork_unified_metrics": {
        "distinct_session_plugin_used_count": 0
      },
      "product": "product",
      "rbac_group_id": "rbac_group_id",
      "rbac_group_name": "rbac_group_name",
      "user_id": "user_id"
    }
  ],
  "next_page": "next_page"
}
```
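
Several counts in this response can be null, and `chat_cowork_unified_metrics` can be missing entirely, so a client may want to keep "not available" distinct from zero. A minimal sketch, assuming `jq` is installed; `plugins_tsv`, the column order, and the `n/a` placeholder are illustrative choices, not part of the API.

```bash
# Hypothetical helper: flatten a response body on stdin into tab-separated rows.
# Columns: name, invocations, installs, then distinct sessions for Claude Code,
# Cowork, and Chat and Cowork unified.
# jq's // operator replaces null (including a missing field) but keeps 0.
plugins_tsv() {
  jq -r '.data[] | [
      .plugin_name,
      .invocation_count,
      (.install_count // "n/a"),
      (.claude_code_metrics.distinct_session_plugin_used_count // "n/a"),
      (.cowork_metrics.distinct_session_plugin_used_count // "n/a"),
      (.chat_cowork_unified_metrics.distinct_session_plugin_used_count // "n/a")
    ] | @tsv'
}
```

Defaulting null to `0` instead would make an uncomputable count look like no usage.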