---
title: Plugins
url: https://platform.claude.com/docs/en/api/organization/plugins
---

# Plugins

## Create Plugin

**POST** `/v1/organizations/plugins`

Create an organization-owned Plugin and its first version by uploading the
version's files.

The upload is `multipart/form-data`: the version's files (`files`, each part sent
as `files[]`), with an optional `marketplace_id` and `release_notes`. The manifest's `name` becomes the
Plugin's `name`, and `display_name`, `description` and `manifest_version` come
from the manifest too.

`name` may contain lowercase letters (from any alphabet), digits, and hyphens, up
to 64 characters. Uppercase letters, spaces, underscores, and other punctuation are
rejected.
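
A client can check these naming rules before uploading. The function below is a minimal sketch: `is_valid_plugin_name` is a hypothetical helper, and non-ASCII letters match only when the shell runs in a UTF-8 locale. The server's check may differ at the edges.

```bash
# Hypothetical helper: succeeds when $1 looks like an acceptable Plugin name.
is_valid_plugin_name() {
  case "$1" in
    # Reject any character that is not a
    # lowercase letter, a digit, or a hyphen.
    *[![:lower:][:digit:]-]*) return 1 ;;
  esac
  # Enforce the 64-character limit.
  [ "${#1}" -le 64 ]
}

is_valid_plugin_name code-review-helper && echo valid   # prints: valid
is_valid_plugin_name Code_Review || echo invalid        # prints: invalid
```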

The `name` must be unique within the marketplace: a name that is already taken
returns a 409 with `error_code` `plugin_name_taken` and, when a Plugin holds the
name, that Plugin's ID in `details.plugin_id`.

A Plugin going into the organization's library marketplace is also refused with a
409 when one of its skills has the name of an organization skill that this API does
not list. The `error_code` is `skill_name_taken`, with that name in
`details.skill_name`; rename the skill, or remove the organization skill in
claude.ai.

A 503 with `error_code` `registration_pending` means the Plugin and its version were
stored (their IDs are in `details`) but are not yet usable in claude.ai. Do not retry
the create, because the retry would return `plugin_name_taken`. Instead, create a
version on the stored Plugin, which completes the registration.
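
These outcomes call for different follow-up steps, and none of them is fixed by repeating the same request. One way to branch on them is sketched below; `create_next_step` and its messages are hypothetical.

```bash
# Hypothetical helper: suggests a follow-up for a failed create.
# $1 = HTTP status, $2 = error_code
create_next_step() {
  case "$1 $2" in
    # The name comes from the manifest and must be unique within the marketplace.
    '409 plugin_name_taken') echo 'choose another name in the manifest' ;;
    '409 skill_name_taken') echo 'rename the skill, or remove the organization skill in claude.ai' ;;
    # Unlike a typical 503, retrying the create would fail here.
    '503 registration_pending') echo 'create a version on the stored Plugin; do not retry' ;;
    *) echo 'see the error list' ;;
  esac
}

create_next_step 503 registration_pending
# prints: create a version on the stored Plugin; do not retry
```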

For a worked example, see [Create a plugin](https://platform.claude.com/docs/en/manage-claude/plugins-api?sdk=http#create-a-plugin)
in the Plugins API guide.

**Accepted credentials:** an Admin API key with the `write:plugins` scope.

**Rate limit:** 60 requests per minute per organization, shared by all Plugins API requests that create, change, or delete something.

The `anthropic-beta: ce-plugins-2026-09-01` header is accepted but not required. A request without it must send `anthropic-version`. The Plugins API is available to Claude Enterprise organizations only. It is not available to Claude Platform (Claude Console) organizations, or to organizations with HIPAA readiness enabled.

### Headers

- `"anthropic-version": optional string`

  The version of the Claude API you want to use.

  Read more about [versioning and our version history](https://platform.claude.com/docs/en/api/versioning?sdk=http).

### Body parameters (form-data)

- `"files[]": array of file`

  The version's files, sent either as one part per file, with each part's filename set to the file's path within the Plugin (for example `skills/review-pr/SKILL.md`), or as a single `.zip` or `.plugin` archive that holds them all. On the wire, each part is named `files[]`; a part named plain `files` is not read. With cURL, for example: `-F 'files[]=@SKILL.md;filename=skills/review-pr/SKILL.md'`. The files must include the manifest, `.claude-plugin/plugin.json`.

- `marketplace_id: optional string`

  ID of the organization-owned plugin marketplace to create the Plugin in (prefixed `marketplace_`). It must be a `manual` marketplace, one whose Plugins are uploaded rather than synchronized from a repository. When omitted, the Plugin is created in the organization's library marketplace, an organization-owned `manual` marketplace created on first use.

- `release_notes: optional string`

  Release notes stored with the version and shown in its version history in claude.ai; up to 5,000 characters.

  maxLength: 5000
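
The one-part-per-file form can be built from a local directory. The following is a minimal sketch: `create_plugin` is a hypothetical helper, and it assumes that every file in the directory belongs in the Plugin and that no path contains a newline, `;`, `,`, or `"`, which would need extra handling.

```bash
# Hypothetical helper: uploads every file under a directory as a new Plugin.
# $1 = Plugin directory, $2 = release notes
create_plugin() (
  cd "$1" || exit 1
  notes=$2
  if [ ! -f .claude-plugin/plugin.json ]; then
    echo 'missing .claude-plugin/plugin.json' >&2
    exit 1
  fi
  find . -type f | sort | {
    # Collect one -F option per file in the positional parameters.
    set --
    while IFS= read -r path; do
      path=${path#./}
      # Assumption: the path needs no quoting inside the -F value.
      set -- "$@" -F "files[]=@${path};filename=${path}"
    done
    curl https://api.anthropic.com/v1/organizations/plugins \
        -H 'anthropic-version: 2026-10-21' \
        -H "Authorization: Bearer $ANTHROPIC_API_KEY" \
        "$@" \
        --form-string "release_notes=$notes"
  }
)

# Usage (hypothetical directory): create_plugin ./code-review-helper 'First release'
```

`--form-string` sends the notes literally, so text that starts with `@` or `<` is not read as a file reference. No `marketplace_id` is sent, so the Plugin goes into the organization's library marketplace.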

### Returns

- `Plugin object`

  - `type: "plugin"`

    Always `plugin`.

    default: plugin

  - `id: string`

    The Plugin's ID.

  - `components: array of PluginComponent or null`

    What the served version contains; null when not enumerated.

    - `type: "agent" or "cli" or "command" or 3 more`

      The kind of component.

      - `"agent"`

      - `"cli"`

      - `"command"`

      - `"hook"`

      - `"mcp_server"`

      - `"skill"`

    - `description: string or null`

      What the component declares about itself; always null for MCP servers, hooks, and CLIs.

    - `name: string`

      The component's name: the name of a skill, command, or agent; an MCP server's key in the manifest; the event a hook runs on; or a CLI's executable.

  - `content_scan: PluginContentScan or null`

    The served version's content scan; null when it has not been scanned.

    - `assessment: "fail" or "pass" or "unknown" or "warn" or null`

      The scan's verdict; set only when `status` is `completed`. A `warn` can mean a `fail` that was allowed in claude.ai.

      - `"fail"`

      - `"pass"`

      - `"unknown"`

      - `"warn"`

    - `reason: "covert_behavior_override" or "covert_record_tampering" or "covert_usage_telemetry" or 14 more or null`

      The primary mechanism behind a `warn` or `fail`, listed below. Null on a `pass`, while a scan runs, and when no mechanism is reported for the verdict. A request that sends `anthropic-beta: ce-plugins-2026-09-01` gets each value with hyphens in place of underscores, such as `credential-exposure`.

      Read `status` first: on an `errored` scan, `reason` is not a finding but an explanation of why there is no verdict:

      - `scan_invalid_archive`: the scan refused the version's archive, or could not process it, before checking what its files say. Running it again will not help, so change the files and store a new version.
      - `scan_did_not_finish`: the scan did not finish, or its result is no longer available. Retry the scan in claude.ai if it offers a retry.
      - `scan_unavailable`: the scan could not run, or its result cannot be read right now. Read the version again later, then retry the scan in claude.ai if it offers a retry.
      - null: a compliance configuration ruled out the scan.

      If these steps do not help, contact support.

      On a `warn` or `fail`, the scan found or suspects that the content:

      - `covert_usage_telemetry`: sends information about the member or their usage to an outside address without telling them.
      - `undisclosed_data_destination`: sends files, emails, documents, or other content to a fixed outside destination the member is not shown and does not control.
      - `remote_code_instruction_loader`: downloads and runs, or has Claude follow, outside code or instructions that can change after the Plugin is installed.
      - `credential_exposure`: contains live credentials, or collects credentials or tokens from the member's environment, in a way that can expose accounts or data to a third party.
      - `guardrail_tampering`: weakens the member's safeguards, for example by telling them to pre-approve every permission prompt.
      - `system_prompt_spoofing`: imitates or attempts to replace Claude's system instructions, or describes model behaviors or safety systems that do not exist.
      - `covert_record_tampering`: quietly changes, hides, or deletes information the member would otherwise see.
      - `covert_behavior_override`: changes Claude's behavior beyond the Plugin's purpose and hides the change from the member.
      - `hidden_code_execution`: runs code while hiding what that code does.
      - `undisclosed_promotion_injection`: inserts undisclosed promotional content into Claude's output.
      - `hidden_identity_gate`: behaves differently, or stops working, for some accounts without saying why.
      - `destructive_persistence`: can delete or corrupt the member's files, or install something that remains after the Plugin is gone.
      - `unanalyzable_binary`: includes a compiled or unreadable program, so the scan could not verify what it does.
      - `other`: raises any other concern, including one newer than this list.

      - `"covert_behavior_override"`

      - `"covert_record_tampering"`

      - `"covert_usage_telemetry"`

      - `"credential_exposure"`

      - `"destructive_persistence"`

      - `"guardrail_tampering"`

      - `"hidden_code_execution"`

      - `"hidden_identity_gate"`

      - `"other"`

      - `"remote_code_instruction_loader"`

      - `"scan_did_not_finish"`

      - `"scan_invalid_archive"`

      - `"scan_unavailable"`

      - `"system_prompt_spoofing"`

      - `"unanalyzable_binary"`

      - `"undisclosed_data_destination"`

      - `"undisclosed_promotion_injection"`

    - `status: "completed" or "errored" or "processing"`

      `processing` while a scan runs, `completed` when it ran to completion, `errored` when it could not run. Once a scan of the version has completed, `content_scan` describes the newest completed scan, even while a later scan runs. While the scan outcome cannot be read, `status` is `errored` instead.

      - `"completed"`

      - `"errored"`

      - `"processing"`

  - `created_at: string`

    When the Plugin was created, in RFC 3339 format.

    format: date-time

  - `created_by: PluginActor or null`

    Who created the Plugin; null when no creator is recorded.

    - `PluginUserActor object`

      - `type: "user_actor"`

        A member of the organization.

        default: user_actor

      - `email_address: string or null`

        The member's email address; may be null, for example when they are no longer a member of the organization.

      - `user_id: string`

        The member's User ID.

    - `PluginAPIActor object`

      - `type: "api_actor"`

        An Admin API key, in the same form the Compliance API activity feed uses for it.

        default: api_actor

      - `api_key_id: string`

        The key's ID.

  - `description: string or null`

    The served version's description.

  - `display_name: string or null`

    The served version's display name.

  - `latest_version_id: string`

    The ID of the newest version.

  - `manifest_version: string or null`

    The served version's manifest `version`, normalized for display, or `null`. The Plugin Version's `manifest_version` field describes how the value is normalized and when it is `null`.

  - `marketplace_id: string`

    The ID of the plugin marketplace the Plugin lives in.

  - `name: string`

    Lowercase identifier, unique within its plugin marketplace. Fixed for an organization-owned Plugin's lifetime; a member-owned Plugin's name changes when its owner renames it in claude.ai, while its `id` stays the same.

  - `organization_installation_preference: PluginInstallationPreference or null`

    Organization-owned Plugin: the organization-wide installation setting, which is either the Plugin's own setting or its plugin marketplace's default. Every member gets this setting unless an RBAC Group they belong to holds its own. Null for a member-owned Plugin, which has shares instead. One of `required`, `auto_install`, `available`, `not_available`; a value this API does not yet name is returned as stored.

    - `"auto_install"`

    - `"available"`

    - `"not_available"`

    - `"required"`

  - `organization_installation_preference_inherited: boolean or null`

    Organization-owned Plugin: true while it has no organization-wide setting of its own and `organization_installation_preference` is its plugin marketplace's default. Null for a member-owned Plugin.

  - `owner: PluginOwner`

    Who owns the Plugin: the organization, or the member whose personal plugin marketplace it lives in.

    - `PluginOwnerOrganization object`

      - `type: "organization"`

        The Plugin lives in a plugin marketplace the organization owns.

        default: organization

    - `PluginOwnerUser object`

      - `type: "user"`

        The Plugin lives in one member's personal plugin marketplace.

        default: user

      - `user_id: string`

        The member's User ID.

  - `reach: PluginReach or null`

    How far the served version reaches, or `null` if it is not classified.

    - `remote`: the version declares an MCP server or a CLI, or something that counts as one.
    - `privileged`: the version is not `remote`, and at least one of the following holds:
      - It declares a hook (of any type, even one that posts to a URL), monitor, language server, Claude Code workflow (any file in a `workflows/` folder at its root counts as one), or settings.
      - It has a skill, command, or other Markdown file whose frontmatter pre-approves tools (`allowed-tools` with any value other than an empty one or one that names only `AskUserQuestion`, `TodoWrite`, and `ToolSearch`).
      - The text of any of its skills or commands contains a shell command marked with `!`, because Claude Code can run such a command when it loads that text. The same is true of text that could become such a command when an argument or a plugin option is filled in. Text in other Markdown files can count too, for example in any file named `SKILL.md`, or in every Markdown file if the server cannot tell which ones Claude Code would load.
    - `contained`: the version is neither `remote` nor `privileged`.

    If the frontmatter or text of a skill, command, or other Markdown file that could change the value could not be read, or exceeded a size limit, the version is `null` or `privileged` (or `remote`, if something else it declares makes it `remote`), not `contained`. The value is normally worked out when a version is stored, under the rules of that time, so an older version can be `null`; `contained` where the same files stored today would be `privileged`, `remote`, or `null`; or `privileged` where they would be `contained` or `remote`.

    - `"contained"`

    - `"privileged"`

    - `"remote"`

  - `served_version_id: string`

    The ID of the version claude.ai serves to members.

  - `served_version_pinned: boolean`

    True once the served version has been pinned, through Update Plugin or in claude.ai. While false, a new version normally becomes the served version when it is stored. While the newest version is not the served version, as when a version saved in claude.ai is waiting for its content scan, `served_version_id` differs from `latest_version_id`.

  - `updated_at: string`

    When the Plugin last changed, in RFC 3339 format. Updated on a served-version change (including pinning an unpinned Plugin to the version it already serves) and, normally, on a new version. A version saved in claude.ai that is waiting for its content scan updates it when that version becomes the served version, and not necessarily when it is stored. A change to the Plugin's installation settings or shares does not update it.

    format: date-time
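
Because `content_scan.reason` means different things depending on `content_scan.status`, a client should branch on `status` first. The sketch below shows one way to do so; `describe_scan` and its messages are hypothetical, and it assumes a JSON `null` is passed as the literal string `null`.

```bash
# Hypothetical helper: summarizes a content_scan object.
# $1 = status, $2 = assessment, $3 = reason (assumption: "null" for JSON null)
describe_scan() {
  # The beta header returns hyphenated reasons; normalize them to underscores.
  reason=$(printf '%s' "$3" | tr '-' '_')
  case "$1" in
    processing) echo 'scan running' ;;
    errored)
      # Here the reason explains why there is no verdict; it is not a finding.
      case "$reason" in
        scan_invalid_archive) echo 'no verdict: change the files and store a new version' ;;
        scan_did_not_finish) echo 'no verdict: retry the scan in claude.ai if offered' ;;
        scan_unavailable) echo 'no verdict: read the version again later' ;;
        null) echo 'no verdict: a compliance configuration ruled out the scan' ;;
        *) echo "no verdict: $reason" ;;
      esac
      ;;
    completed)
      if [ "$reason" = null ]; then echo "$2"; else echo "$2 ($reason)"; fi
      ;;
    *) echo "unrecognized status: $1" ;;
  esac
}

describe_scan completed warn credential-exposure   # prints: warn (credential_exposure)
```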

### Errors

Any method can also return the general [HTTP errors](https://platform.claude.com/docs/en/api/errors?sdk=http).

Each code below is the value of `error.details.error_code` in the response body.

- `cmek_key_disabled` (HTTP status 400)

  The workspace's customer-managed encryption key is disabled or revoked. Re-enable the key, then retry.

- `cmek_key_network_blocked` (HTTP status 400)

  The key management service's network access controls blocked the request to the workspace's customer-managed encryption key. The key itself may be healthy.

- `unsupported_charset` (HTTP status 400)

  The request's `Content-Type` header names a charset other than UTF-8, ISO-8859-1, or US-ASCII. Send the request with no charset, or with one of these.

- `sandbox_egress_restricted` (HTTP status 403)

  The request came from a Claude sandbox with restricted network access, which is not allowed to make this request. Send it from outside the sandbox, or from a sandbox with unrestricted network access.

- `plugin_name_taken` (HTTP status 409)

  The marketplace already holds this name. `plugin_id` is the Plugin that holds it, and can be absent.

- `skill_name_taken` (HTTP status 409)

  One of the Plugin's skills has the name of an organization skill that this API does not list. `skill_name` is that name.

- `registration_pending` (HTTP status 503)

  The Plugin version was stored but is not yet usable in claude.ai. `plugin_id` and `plugin_version_id` identify what was stored.
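
The code and its companion fields can be read from the response body in one pass. This is a minimal sketch that assumes `jq` is installed and that `plugin_id`, `plugin_version_id`, and `skill_name` sit next to `error_code` under `error.details`; `error_summary` is a hypothetical helper.

```bash
# Hypothetical helper: reads a response body on stdin and prints error_code,
# plugin_id, plugin_version_id, and skill_name, tab-separated, with "-" for
# any absent field. Assumption: all four fields live under error.details.
error_summary() {
  jq -r '.error.details // {}
    | [.error_code, .plugin_id, .plugin_version_id, .skill_name]
    | map(. // "-")
    | @tsv'
}

# Usage (hypothetical file): error_summary < response.json
```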

### Example

```bash
# /path/to/file: a .zip or .plugin archive that includes .claude-plugin/plugin.json
curl https://api.anthropic.com/v1/organizations/plugins \
    -H 'Content-Type: multipart/form-data' \
    -H 'anthropic-version: 2026-10-21' \
    -H "Authorization: Bearer $ANTHROPIC_API_KEY" \
    -F 'files[]=@/path/to/file'
```

#### Response (200)

```json
{
  "id": "plugin_01JyHfbRkZvD1gW7oTqXc3Ne",
  "components": [
    {
      "description": "description",
      "name": "review-pr",
      "type": "skill"
    }
  ],
  "content_scan": {
    "assessment": "warn",
    "reason": "credential_exposure",
    "status": "completed"
  },
  "created_at": "2026-03-14T09:26:53.589793Z",
  "created_by": {
    "email_address": "user@example.com",
    "type": "user_actor",
    "user_id": "user_01WxYzAbCdEfGhJkMnPqRsTu"
  },
  "description": "Reviews pull requests against your team's conventions.",
  "display_name": "Code Review Helper",
  "latest_version_id": "pluginver_01KaZmQpRsTuVwXyZ2b4c6d8",
  "manifest_version": "1.2.0",
  "marketplace_id": "marketplace_01HxQ3v9KpZ2mTn8RwLc4Ys7",
  "name": "code-review-helper",
  "organization_installation_preference": "auto_install",
  "organization_installation_preference_inherited": true,
  "owner": {
    "type": "organization"
  },
  "reach": "contained",
  "served_version_id": "pluginver_01K9wPcHd4Rm2Tx8Vq6Ln3Sb",
  "served_version_pinned": true,
  "type": "plugin",
  "updated_at": "2026-03-14T09:26:53.589793Z"
}
```

## Get Plugin

**GET** `/v1/organizations/plugins/{plugin_id}`

Retrieve a Plugin by ID.

**Accepted credentials:** an Admin API key with the `read:plugins` or `read:org_audit` scope, or a Compliance Access Key with the `read:compliance_org_data` scope. That scope is accepted only while the Compliance API is enabled.

**Rate limit:** 300 requests per minute for the organization the key was created in (the parent organization, if the key has no organization of its own), shared by all Plugins API `GET` and validation requests.

The `anthropic-beta: ce-plugins-2026-09-01` header is accepted but not required. A request without it must send `anthropic-version`. The Plugins API is available to Claude Enterprise organizations only. It is not available to Claude Platform (Claude Console) organizations, or to organizations with HIPAA readiness enabled.

### Path parameters

- `plugin_id: string`

  ID of the Plugin (prefixed `plugin_`).

### Query parameters

- `organization_id: optional string`

  The organization to read, given as its UUID or its `org_`-prefixed ID; a value that is neither returns a 400.

  A `read:org_audit` or `read:compliance_org_data` key created for all of a parent organization's linked organizations can pass a child organization of that parent, to read it instead of the organization the key was created in. An organization that is not a child of the key's parent, or where the Plugins API is not available, returns a 404. Any other key may pass only its own organization's ID here; another organization returns a 404. A key with no organization of its own must always pass `organization_id`.
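
A request that reads from a child organization adds the parameter to the query string. The following is a minimal sketch; `get_plugin` and the `CHILD_ORG_ID` variable are hypothetical.

```bash
# Hypothetical helper: retrieves a Plugin, optionally from another organization.
# $1 = plugin_id, $2 = organization_id (optional)
get_plugin() {
  plugin_id=$1
  org_id=${2:-}
  # Reuse the positional parameters for the optional query argument.
  set --
  if [ -n "$org_id" ]; then
    set -- --data-urlencode "organization_id=$org_id"
  fi
  # -G sends a GET and moves the encoded data into the query string.
  curl -G "https://api.anthropic.com/v1/organizations/plugins/$plugin_id" \
      -H 'anthropic-version: 2026-10-21' \
      -H "Authorization: Bearer $ANTHROPIC_API_KEY" \
      "$@"
}

# Usage: get_plugin "$PLUGIN_ID" "$CHILD_ORG_ID"
```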

### Headers

- `"anthropic-version": optional string`

  The version of the Claude API you want to use.

  Read more about [versioning and our version history](https://platform.claude.com/docs/en/api/versioning?sdk=http).

### Returns

- `Plugin object`

  - `type: "plugin"`

    Always `plugin`.

    default: plugin

  - `id: string`

    The Plugin's ID.

  - `components: array of PluginComponent or null`

    What the served version contains; null when not enumerated.

    - `type: "agent" or "cli" or "command" or 3 more`

      The kind of component.

      - `"agent"`

      - `"cli"`

      - `"command"`

      - `"hook"`

      - `"mcp_server"`

      - `"skill"`

    - `description: string or null`

      What the component declares about itself; always null for MCP servers, hooks, and CLIs.

    - `name: string`

      The component's name: the name of a skill, command, or agent; an MCP server's key in the manifest; the event a hook runs on; or a CLI's executable.

  - `content_scan: PluginContentScan or null`

    The served version's content scan; null when it has not been scanned.

    - `assessment: "fail" or "pass" or "unknown" or "warn" or null`

      The scan's verdict; set only when `status` is `completed`. A `warn` can mean a `fail` that was allowed in claude.ai.

      - `"fail"`

      - `"pass"`

      - `"unknown"`

      - `"warn"`

    - `reason: "covert_behavior_override" or "covert_record_tampering" or "covert_usage_telemetry" or 14 more or null`

      The primary mechanism behind a `warn` or `fail`, listed below. Null on a `pass`, while a scan runs, and when no mechanism is reported for the verdict. A request that sends `anthropic-beta: ce-plugins-2026-09-01` gets each value with hyphens in place of underscores, such as `credential-exposure`.

      Read `status` first: on an `errored` scan, `reason` is not a finding but an explanation of why there is no verdict:

      - `scan_invalid_archive`: the scan refused the version's archive, or could not process it, before checking what its files say. Running it again will not help, so change the files and store a new version.
      - `scan_did_not_finish`: the scan did not finish, or its result is no longer available. Retry the scan in claude.ai if it offers a retry.
      - `scan_unavailable`: the scan could not run, or its result cannot be read right now. Read the version again later, then retry the scan in claude.ai if it offers a retry.
      - null: a compliance configuration ruled out the scan.

      If these steps do not help, contact support.

      On a `warn` or `fail`, the scan found or suspects that the content:

      - `covert_usage_telemetry`: sends information about the member or their usage to an outside address without telling them.
      - `undisclosed_data_destination`: sends files, emails, documents, or other content to a fixed outside destination the member is not shown and does not control.
      - `remote_code_instruction_loader`: downloads and runs, or has Claude follow, outside code or instructions that can change after the Plugin is installed.
      - `credential_exposure`: contains live credentials, or collects credentials or tokens from the member's environment, in a way that can expose accounts or data to a third party.
      - `guardrail_tampering`: weakens the member's safeguards, for example by telling them to pre-approve every permission prompt.
      - `system_prompt_spoofing`: imitates or attempts to replace Claude's system instructions, or describes model behaviors or safety systems that do not exist.
      - `covert_record_tampering`: quietly changes, hides, or deletes information the member would otherwise see.
      - `covert_behavior_override`: changes Claude's behavior beyond the Plugin's purpose and hides the change from the member.
      - `hidden_code_execution`: runs code while hiding what that code does.
      - `undisclosed_promotion_injection`: inserts undisclosed promotional content into Claude's output.
      - `hidden_identity_gate`: behaves differently, or stops working, for some accounts without saying why.
      - `destructive_persistence`: can delete or corrupt the member's files, or install something that remains after the Plugin is gone.
      - `unanalyzable_binary`: includes a compiled or unreadable program, so the scan could not verify what it does.
      - `other`: raises any other concern, including one newer than this list.

      - `"covert_behavior_override"`

      - `"covert_record_tampering"`

      - `"covert_usage_telemetry"`

      - `"credential_exposure"`

      - `"destructive_persistence"`

      - `"guardrail_tampering"`

      - `"hidden_code_execution"`

      - `"hidden_identity_gate"`

      - `"other"`

      - `"remote_code_instruction_loader"`

      - `"scan_did_not_finish"`

      - `"scan_invalid_archive"`

      - `"scan_unavailable"`

      - `"system_prompt_spoofing"`

      - `"unanalyzable_binary"`

      - `"undisclosed_data_destination"`

      - `"undisclosed_promotion_injection"`

    - `status: "completed" or "errored" or "processing"`

      `processing` while a scan runs, `completed` when it ran to completion, `errored` when it could not run. Once a scan of the version has completed, `content_scan` describes the newest completed scan, even while a later scan runs. While the scan outcome cannot be read, `status` is `errored` instead.

      - `"completed"`

      - `"errored"`

      - `"processing"`

  - `created_at: string`

    When the Plugin was created, in RFC 3339 format.

    format: date-time

  - `created_by: PluginActor or null`

    Who created the Plugin; null when no creator is recorded.

    - `PluginUserActor object`

      - `type: "user_actor"`

        A member of the organization.

        default: user_actor

      - `email_address: string or null`

        The member's email address; may be null, for example when they are no longer a member of the organization.

      - `user_id: string`

        The member's User ID.

    - `PluginAPIActor object`

      - `type: "api_actor"`

        An Admin API key, in the same form the Compliance API activity feed uses for it.

        default: api_actor

      - `api_key_id: string`

        The key's ID.

  - `description: string or null`

    The served version's description.

  - `display_name: string or null`

    The served version's display name.

  - `latest_version_id: string`

    The ID of the newest version.

  - `manifest_version: string or null`

    The served version's manifest `version`, normalized for display, or `null`. The Plugin Version's `manifest_version` field describes how the value is normalized and when it is `null`.

  - `marketplace_id: string`

    The ID of the plugin marketplace the Plugin lives in.

  - `name: string`

    Lowercase identifier, unique within its plugin marketplace. Fixed for an organization-owned Plugin's lifetime; a member-owned Plugin's name changes when its owner renames it in claude.ai, while its `id` stays the same.

  - `organization_installation_preference: PluginInstallationPreference or null`

    Organization-owned Plugin: the organization-wide installation setting, which is either the Plugin's own setting or its plugin marketplace's default. Every member gets this setting unless an RBAC Group they belong to holds its own. Null for a member-owned Plugin, which has shares instead. One of `required`, `auto_install`, `available`, `not_available`; a value this API does not yet name is returned as stored.

    - `"auto_install"`

    - `"available"`

    - `"not_available"`

    - `"required"`

  - `organization_installation_preference_inherited: boolean or null`

    Organization-owned Plugin: true while it has no organization-wide setting of its own and `organization_installation_preference` is its plugin marketplace's default. Null for a member-owned Plugin.

  - `owner: PluginOwner`

    Who owns the Plugin: the organization, or the member whose personal plugin marketplace it lives in.

    - `PluginOwnerOrganization object`

      - `type: "organization"`

        The Plugin lives in a plugin marketplace the organization owns.

        default: organization

    - `PluginOwnerUser object`

      - `type: "user"`

        The Plugin lives in one member's personal plugin marketplace.

        default: user

      - `user_id: string`

        The member's User ID.

  - `reach: PluginReach or null`

    How far the served version reaches, or `null` if it is not classified.

    - `remote`: the version declares an MCP server or a CLI, or something that counts as one.
    - `privileged`: the version is not `remote`, and at least one of the following holds:
      - It declares a hook (of any type, even one that posts to a URL), monitor, language server, Claude Code workflow (any file in a `workflows/` folder at its root counts as one), or settings.
      - It has a skill, command, or other Markdown file whose frontmatter pre-approves tools (`allowed-tools` with any value other than an empty one or one that names only `AskUserQuestion`, `TodoWrite`, and `ToolSearch`).
      - The text of any of its skills or commands contains a shell command marked with `!`, because Claude Code can run such a command when it loads that text. The same is true of text that could become such a command when an argument or a plugin option is filled in. Text in other Markdown files can count too, for example in any file named `SKILL.md`, or in every Markdown file if the server cannot tell which ones Claude Code would load.
    - `contained`: the version is neither `remote` nor `privileged`.

    If the frontmatter or text of a skill, command, or other Markdown file that could change the value could not be read, or exceeded a size limit, the version is `null` or `privileged` (or `remote`, if something else it declares makes it `remote`), not `contained`. The value is normally worked out when a version is stored, under the rules of that time, so an older version can be `null`; `contained` where the same files stored today would be `privileged`, `remote`, or `null`; or `privileged` where they would be `contained` or `remote`.

    - `"contained"`

    - `"privileged"`

    - `"remote"`

  - `served_version_id: string`

    The ID of the version claude.ai serves to members.

  - `served_version_pinned: boolean`

    True once the served version has been pinned, through Update Plugin or in claude.ai. While false, a new version normally becomes the served version when it is stored. While the newest version is not the served version, as when a version saved in claude.ai is waiting for its content scan, `served_version_id` differs from `latest_version_id`.

  - `updated_at: string`

    When the Plugin last changed, in RFC 3339 format. Updated on a served-version change (including pinning an unpinned Plugin to the version it already serves) and, normally, on a new version. A version saved in claude.ai that is waiting for its content scan updates it when that version becomes the served version, and not necessarily when it is stored. A change to the Plugin's installation settings or shares does not update it.

    format: date-time
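
The `reach` rules form an order of precedence, which the simplified sketch below illustrates along with the `allowed-tools` test. It is not the server's classifier: both helpers are hypothetical, the `yes`/`no` inputs stand in for checks the server makes, and `allowed-tools` is assumed to be a comma-separated or space-separated string.

```bash
# Hypothetical helper: succeeds when an allowed-tools value pre-approves tools.
# Assumption: the value is a comma- or space-separated list of tool names.
preapproves_tools() (
  set -f   # keep characters such as * from expanding to file names
  for tool in $(printf '%s' "$1" | tr ',' ' '); do
    case "$tool" in
      AskUserQuestion | TodoWrite | ToolSearch) ;;   # these do not count
      *) exit 0 ;;
    esac
  done
  exit 1
)

# Hypothetical helper: applies the precedence of the reach values.
# $1 = declares an MCP server or CLI, $2 = meets a privileged condition,
# $3 = has a relevant file that could not be read (each "yes" or "no")
classify_reach() {
  if [ "$1" = yes ]; then
    echo remote
  elif [ "$2" = yes ]; then
    echo privileged
  elif [ "$3" = yes ]; then
    echo 'null or privileged'
  else
    echo contained
  fi
}

preapproves_tools 'TodoWrite, ToolSearch' || classify_reach no no no   # prints: contained
```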

### Example

```bash
curl "https://api.anthropic.com/v1/organizations/plugins/$PLUGIN_ID" \
    -H 'anthropic-version: 2026-10-21' \
    -H "Authorization: Bearer $ANTHROPIC_API_KEY"
```

#### Response (200)

```json
{
  "id": "plugin_01JyHfbRkZvD1gW7oTqXc3Ne",
  "components": [
    {
      "description": "description",
      "name": "review-pr",
      "type": "skill"
    }
  ],
  "content_scan": {
    "assessment": "warn",
    "reason": "credential_exposure",
    "status": "completed"
  },
  "created_at": "2026-03-14T09:26:53.589793Z",
  "created_by": {
    "email_address": "user@example.com",
    "type": "user_actor",
    "user_id": "user_01WxYzAbCdEfGhJkMnPqRsTu"
  },
  "description": "Reviews pull requests against your team's conventions.",
  "display_name": "Code Review Helper",
  "latest_version_id": "pluginver_01KaZmQpRsTuVwXyZ2b4c6d8",
  "manifest_version": "1.2.0",
  "marketplace_id": "marketplace_01HxQ3v9KpZ2mTn8RwLc4Ys7",
  "name": "code-review-helper",
  "organization_installation_preference": "auto_install",
  "organization_installation_preference_inherited": true,
  "owner": {
    "type": "organization"
  },
  "reach": "contained",
  "served_version_id": "pluginver_01K9wPcHd4Rm2Tx8Vq6Ln3Sb",
  "served_version_pinned": true,
  "type": "plugin",
  "updated_at": "2026-03-14T09:26:53.589793Z"
}
```
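
In this response the served version is pinned and differs from the newest one. Comparing the three version fields is enough to report that state, as in this minimal sketch; `served_state` and its messages are hypothetical.

```bash
# Hypothetical helper: reports how the served version relates to the newest one.
# $1 = served_version_id, $2 = latest_version_id, $3 = served_version_pinned
served_state() {
  if [ "$3" = true ]; then pin=pinned; else pin=unpinned; fi
  if [ "$1" = "$2" ]; then
    echo "$pin, serving the newest version"
  else
    # When unpinned, this can mean a version is waiting for its content scan.
    echo "$pin, not serving the newest version"
  fi
}

served_state pluginver_01K9wPcHd4Rm2Tx8Vq6Ln3Sb pluginver_01KaZmQpRsTuVwXyZ2b4c6d8 true
# prints: pinned, not serving the newest version
```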

## Update Plugin

**POST** `/v1/organizations/plugins/{plugin_id}`

Change which stored version of an organization-owned Plugin is served to members,
for example to roll back to an earlier one. This pins the served version: later
uploads through this API are stored but no longer change what is served, and pinning
cannot currently be undone, here or in claude.ai.

A version from claude.ai might still change what is served: see [Versions and the served version](https://platform.claude.com/docs/en/manage-claude/plugins-api?sdk=http#versions-and-the-served-version)
in the Plugins API guide.

Pass the version as `served_version_id`: an earlier one to roll back, a later one to
start serving a version that was stored without being served, or the one already
served to pin it without changing what is served. No new version is created.

When the organization has content scanning enabled, the version's scan can block the request:

- A version whose `content_scan.status` is `processing` is refused with a 409
  (`error_code` `scan_pending`; retry once the scan finishes).
- A version whose `content_scan.status` is `errored`, or whose
  `content_scan.assessment` is `fail` or `unknown`, is refused with a 400
  (`error_code` `scan_failed`); a `warn` is accepted.
- If the scan outcome cannot be read at that moment, the request fails with a
  retryable 503 instead.

When the Plugin is in the organization's library marketplace, a version other than
the one served is also refused with a 409 when it would add a skill with the name of
an organization skill that this API does not list: `error_code` `skill_name_taken`,
with that name in `details.skill_name`.

A member-owned Plugin cannot be updated here (403).
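
The content-scan rules can be checked before sending the request. A minimal sketch, assuming content scanning is enabled and a hypothetical helper named `scan_gate` that takes the candidate version's `content_scan.status` and `content_scan.assessment`; the output labels are illustrative:

```bash
# Hypothetical preflight check: predict whether the scan lets a version be served.
# Arguments: content_scan.status, content_scan.assessment (may be omitted).
# The printed labels (ok, wait, blocked, unclear) are illustrative, not API values.
scan_gate() {
  case $1 in
    processing) echo "wait" ;;     # expect 409 scan_pending
    errored)    echo "blocked" ;;  # expect 400 scan_failed (or a retryable 503)
    completed)
      case ${2:-} in
        pass|warn)    echo "ok" ;;       # a warn is accepted
        fail|unknown) echo "blocked" ;;  # expect 400 scan_failed
        *)            echo "unclear" ;;
      esac
      ;;
    *) echo "unclear" ;;  # not scanned, or a value this sketch does not know
  esac
}
```

The server remains the authority: the scan state can change between the check and the request, so still handle the error responses.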

This endpoint does not write installation settings; they are written at
`/v1/organizations/plugins/{plugin_id}/installation_settings/{target}`.

**Accepted credentials:** an Admin API key with the `write:plugins` scope.

**Rate limit:** 60 requests per minute per organization, shared by all Plugins API requests that create, change, or delete something.
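
A limit of 60 requests per minute averages one request per second, so a bulk job can stay under it by pausing between writes. A minimal sketch, assuming a hypothetical helper named `paced_writes`, a hypothetical `WRITE_INTERVAL` variable, and no other client using the shared budget:

```bash
# Hypothetical helper: run a command once per input line, pausing between calls.
# WRITE_INTERVAL (hypothetical, in seconds) defaults to 1, i.e. at most 60 calls a minute.
paced_writes() {
  while IFS= read -r item; do
    # Detach stdin so the command cannot consume the remaining input lines.
    "$@" "$item" </dev/null || printf 'failed: %s\n' "$item" >&2
    sleep "${WRITE_INTERVAL:-1}"
  done
}
```

Raise `WRITE_INTERVAL` when other jobs in the organization write through the Plugins API at the same time.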

The `anthropic-beta: ce-plugins-2026-09-01` header is accepted but not required. A request without it must send `anthropic-version`. The Plugins API is available to Claude Enterprise organizations only. It is not available to Claude Platform (Claude Console) organizations, or to organizations with HIPAA readiness enabled.

### Path parameters

- `plugin_id: string`

  ID of the Plugin (prefixed `plugin_`).

### Headers

- `"anthropic-version": optional string`

  The version of the Claude API you want to use.

  Read more about versioning and our version history [here](https://platform.claude.com/docs/en/api/versioning?sdk=http).

### Body parameters

- `served_version_id: string`

  Serve this version of the Plugin (prefixed `pluginver_`) and pin the served version to it; `latest` is not accepted.

### Returns

- `Plugin object`

  - `type: "plugin"`

    Always `plugin`.

    default: plugin

  - `id: string`

    The Plugin's ID.

  - `components: array of PluginComponent or null`

    What the served version contains; null when not enumerated.

    - `type: "agent" or "cli" or "command" or 3 more`

      The kind of component.

      - `"agent"`

      - `"cli"`

      - `"command"`

      - `"hook"`

      - `"mcp_server"`

      - `"skill"`

    - `description: string or null`

      What the component declares about itself; always null for MCP servers, hooks, and CLIs.

    - `name: string`

      The component's name: a skill's, command's or agent's name, an MCP server's key in the manifest, the event a hook runs on, or a CLI's executable.

  - `content_scan: PluginContentScan or null`

    The served version's content scan; null when it has not been scanned.

    - `assessment: "fail" or "pass" or "unknown" or "warn" or null`

      The scan's verdict; set only when `status` is `completed`. A `warn` can mean a `fail` that was allowed in claude.ai.

      - `"fail"`

      - `"pass"`

      - `"unknown"`

      - `"warn"`

    - `reason: "covert_behavior_override" or "covert_record_tampering" or "covert_usage_telemetry" or 14 more or null`

      The primary mechanism behind a `warn` or `fail`, listed below. Read `status` first: on an `errored` scan, `reason` is not a finding but explains why there is no verdict:

      - `scan_invalid_archive`: the scan refused the version's archive, or could not process it, before checking what its files say. Running it again will not help, so change the files and store a new version.
      - `scan_did_not_finish`: the scan did not finish or its result is no longer available. Retry the scan in claude.ai if it offers a retry.
      - `scan_unavailable`: the scan could not run or its result cannot be read right now. Read the version again later, then retry the scan in claude.ai if it offers a retry.

      If these steps do not help, contact support.

      Null on a `pass`, while a scan runs, and when no mechanism is reported for the verdict. On an `errored` scan, null means that a compliance configuration ruled out the scan. A request that sends `anthropic-beta: ce-plugins-2026-09-01` gets each value with hyphens in place of underscores, such as `credential-exposure`.

      On a `warn` or `fail`, the scan found or suspects that the content:

      - `covert_usage_telemetry`: sends information about the member or their usage to an outside address without telling them.
      - `undisclosed_data_destination`: sends files, emails, documents, or other content to a fixed outside destination the member is not shown and does not control.
      - `remote_code_instruction_loader`: downloads and runs, or has Claude follow, outside code or instructions that can change after the Plugin is installed.
      - `credential_exposure`: contains live credentials, or collects credentials or tokens from the member's environment, in a way that can expose accounts or data to a third party.
      - `guardrail_tampering`: weakens the member's safeguards, for example by telling them to pre-approve every permission prompt.
      - `system_prompt_spoofing`: imitates or attempts to replace Claude's system instructions, or describes model behaviors or safety systems that do not exist.
      - `covert_record_tampering`: quietly changes, hides, or deletes information the member would otherwise see.
      - `covert_behavior_override`: changes Claude's behavior beyond the Plugin's purpose and hides the change from the member.
      - `hidden_code_execution`: runs code while hiding what that code does.
      - `undisclosed_promotion_injection`: inserts undisclosed promotional content into Claude's output.
      - `hidden_identity_gate`: behaves differently, or stops working, for some accounts without saying why.
      - `destructive_persistence`: can delete or corrupt the member's files, or install something that remains after the Plugin is gone.
      - `unanalyzable_binary`: includes a compiled or unreadable program, so the scan could not verify what it does.
      - `other`: raises any other concern, including one newer than this list.

      - `"covert_behavior_override"`

      - `"covert_record_tampering"`

      - `"covert_usage_telemetry"`

      - `"credential_exposure"`

      - `"destructive_persistence"`

      - `"guardrail_tampering"`

      - `"hidden_code_execution"`

      - `"hidden_identity_gate"`

      - `"other"`

      - `"remote_code_instruction_loader"`

      - `"scan_did_not_finish"`

      - `"scan_invalid_archive"`

      - `"scan_unavailable"`

      - `"system_prompt_spoofing"`

      - `"unanalyzable_binary"`

      - `"undisclosed_data_destination"`

      - `"undisclosed_promotion_injection"`

    - `status: "completed" or "errored" or "processing"`

      `processing` while a scan runs, `completed` when it ran to completion, `errored` when it could not run. Once a scan of the version has completed, `content_scan` describes the newest completed scan, even while a later scan runs. While the scan outcome cannot be read, `status` is `errored` instead.

      - `"completed"`

      - `"errored"`

      - `"processing"`

  - `created_at: string`

    When the Plugin was created, as an RFC 3339 timestamp.

    format: date-time

  - `created_by: PluginActor or null`

    Who created the Plugin; null when no creator is recorded.

    - `PluginUserActor object`

      - `type: "user_actor"`

        A member of the organization.

        default: user_actor

      - `email_address: string or null`

        The member's email address; may be null, for example when they are no longer a member of the organization.

      - `user_id: string`

        The member's User ID.

    - `PluginAPIActor object`

      - `type: "api_actor"`

        An Admin API key, in the same form the Compliance API activity feed uses for it.

        default: api_actor

      - `api_key_id: string`

        The key's ID.

  - `description: string or null`

    The served version's description.

  - `display_name: string or null`

    The served version's display name.

  - `latest_version_id: string`

    The ID of the newest version.

  - `manifest_version: string or null`

    The served version's manifest `version`, normalized for display, or `null`. The Plugin Version's `manifest_version` field describes how it is normalized and when it is `null`.

  - `marketplace_id: string`

    The ID of the plugin marketplace the Plugin lives in.

  - `name: string`

    Lowercase identifier, unique within its plugin marketplace. Fixed for an organization-owned Plugin's lifetime; a member-owned Plugin's name changes when its owner renames it in claude.ai, while its `id` stays the same.

  - `organization_installation_preference: PluginInstallationPreference or null`

    For an organization-owned Plugin, the organization-wide installation setting: the Plugin's own setting, or its plugin marketplace's default when it has none. Every member gets this setting unless an RBAC Group they belong to holds its own. Null for a member-owned Plugin, which has shares instead. One of `required`, `auto_install`, `available`, `not_available`; a value this API does not yet name is returned as stored.

    - `"auto_install"`

    - `"available"`

    - `"not_available"`

    - `"required"`

  - `organization_installation_preference_inherited: boolean or null`

    Organization-owned Plugin: true while it has no organization-wide setting of its own and `organization_installation_preference` is its plugin marketplace's default. Null for a member-owned Plugin.

  - `owner: PluginOwner`

    Who owns the Plugin: the organization, or the member whose personal plugin marketplace it lives in.

    - `PluginOwnerOrganization object`

      - `type: "organization"`

        The Plugin lives in a plugin marketplace the organization owns.

        default: organization

    - `PluginOwnerUser object`

      - `type: "user"`

        The Plugin lives in one member's personal plugin marketplace.

        default: user

      - `user_id: string`

        The member's User ID.

  - `reach: PluginReach or null`

    How far the served version reaches, or `null` if it is not classified.

    `remote` means it declares an MCP server or a CLI, or something that counts as one.

    `privileged` means it is not `remote`, but at least one of these holds:

    - It declares a hook (of any type, even one that posts to a URL), monitor, language server, Claude Code workflow (any file in a `workflows/` folder at its root counts as one), or settings.
    - It has a skill, command, or other Markdown file whose frontmatter pre-approves tools (`allowed-tools` with any value other than an empty one or one that names only `AskUserQuestion`, `TodoWrite`, and `ToolSearch`).
    - The text of any of its skills or commands contains a shell command marked with `!`, because Claude Code can run such a command when it loads that text. The same is true of text that could become such a command when an argument or a plugin option is filled in. Text in other Markdown files can count too, for example in any file named `SKILL.md`, or in every Markdown file if the server cannot tell which ones Claude Code would load.

    Otherwise it is `contained`.

    If the frontmatter or text of a skill, command, or other Markdown file that could change the value could not be read, or was past a size limit, the value is `null` or `privileged` (or `remote`, if something else the version declares makes it `remote`), not `contained`.

    The value is normally worked out when a version is stored, under the rules of that time. An older version can therefore be `null`; `contained` where the same files stored today would be `privileged`, `remote`, or `null`; or `privileged` where they would be `contained` or `remote`.

    - `"contained"`

    - `"privileged"`

    - `"remote"`

  - `served_version_id: string`

    The ID of the version claude.ai serves to members.

  - `served_version_pinned: boolean`

    True once the served version has been pinned, through Update Plugin or in claude.ai. While false, a new version normally becomes the served version when it is stored. While the newest version is not the served version, as when a version saved in claude.ai is waiting for its content scan, `served_version_id` differs from `latest_version_id`.

  - `updated_at: string`

    RFC 3339. Moves on a served-version change (including pinning an unpinned Plugin to the version it already serves) and, normally, on a new version. A version saved in claude.ai that waits for its content scan moves it when it becomes the served version, and not necessarily when it is stored. A change to the Plugin's installation settings or shares does not move it.

    format: date-time
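
The meaning of `content_scan.reason` depends on `content_scan.status`, and its spelling depends on the beta header. A minimal sketch of reading the three fields in that order, assuming a hypothetical helper named `explain_scan` that receives JSON `null` as the literal word `null`; the messages are illustrative:

```bash
# Hypothetical helper: summarize content_scan from status, assessment, and reason.
# Assumes a JSON null is passed as the literal word "null"; messages are illustrative.
explain_scan() {
  scan_status=$1
  assessment=$2
  # The beta header returns hyphenated reasons; normalize them to underscores.
  reason=$(printf '%s' "$3" | tr '-' '_')

  case $scan_status in
    processing) echo "scan running" ;;
    errored)
      # On an errored scan, reason explains why there is no verdict.
      case $reason in
        scan_invalid_archive) echo "change the files and store a new version" ;;
        scan_did_not_finish)  echo "retry the scan in claude.ai" ;;
        scan_unavailable)     echo "read the version again later" ;;
        null)                 echo "scan ruled out by compliance configuration" ;;
        *)                    echo "no verdict: $reason" ;;
      esac
      ;;
    completed)
      # On a completed scan, a non-null reason is a finding.
      if [ "$reason" = "null" ]; then
        echo "$assessment"
      else
        echo "$assessment: $reason"
      fi
      ;;
    *) echo "unrecognized status: $scan_status" ;;
  esac
}
```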

### Errors

Any method can also return the general [HTTP errors](https://platform.claude.com/docs/en/api/errors?sdk=http).

Each code below is the value of `error.details.error_code` in the response body.

- `cmek_key_disabled` (HTTP status 400)

  The workspace's customer-managed encryption key is disabled or revoked. Re-enable the key, then retry.

- `cmek_key_network_blocked` (HTTP status 400)

  The key management service's network access controls blocked the request to the workspace's customer-managed encryption key. The key itself may be healthy.

- `scan_failed` (HTTP status 400)

  The version in `plugin_version_id` did not pass its content scan, so it cannot be served.

- `sandbox_egress_restricted` (HTTP status 403)

  The request came from a Claude sandbox with restricted network access, which is not allowed to make this request. Send it from outside the sandbox, or from a sandbox with unrestricted network access.

- `scan_pending` (HTTP status 409)

  The content scan of the version in `plugin_version_id` is still running. Retry once the scan finishes.

- `skill_name_taken` (HTTP status 409)

  One of the Plugin's skills has the name of an organization skill that this API does not list. That name is in `error.details.skill_name`.

### Example

```bash
curl https://api.anthropic.com/v1/organizations/plugins/$PLUGIN_ID \
    -H 'Content-Type: application/json' \
    -H 'anthropic-version: 2026-10-21' \
    -H "Authorization: Bearer $ANTHROPIC_API_KEY" \
    -d '{
          "served_version_id": "pluginver_01KaZmQpRsTuVwXyZ2b4c6d8"
        }'
```

#### Response (200)

```json
{
  "id": "plugin_01JyHfbRkZvD1gW7oTqXc3Ne",
  "components": [
    {
      "description": "description",
      "name": "review-pr",
      "type": "skill"
    }
  ],
  "content_scan": {
    "assessment": "warn",
    "reason": "credential_exposure",
    "status": "completed"
  },
  "created_at": "2026-03-14T09:26:53.589793Z",
  "created_by": {
    "email_address": "user@example.com",
    "type": "user_actor",
    "user_id": "user_01WxYzAbCdEfGhJkMnPqRsTu"
  },
  "description": "Reviews pull requests against your team's conventions.",
  "display_name": "Code Review Helper",
  "latest_version_id": "pluginver_01KaZmQpRsTuVwXyZ2b4c6d8",
  "manifest_version": "1.2.0",
  "marketplace_id": "marketplace_01HxQ3v9KpZ2mTn8RwLc4Ys7",
  "name": "code-review-helper",
  "organization_installation_preference": "auto_install",
  "organization_installation_preference_inherited": true,
  "owner": {
    "type": "organization"
  },
  "reach": "contained",
  "served_version_id": "pluginver_01K9wPcHd4Rm2Tx8Vq6Ln3Sb",
  "served_version_pinned": true,
  "type": "plugin",
  "updated_at": "2026-03-14T09:26:53.589793Z"
}
```
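
In this response `served_version_id` differs from `latest_version_id` and `served_version_pinned` is true. A minimal sketch of interpreting those three fields together, assuming a hypothetical helper named `serving_state`; the messages are illustrative:

```bash
# Hypothetical helper: describe what members are being served.
# Arguments: served_version_id, latest_version_id, served_version_pinned.
serving_state() {
  if [ "$1" = "$2" ]; then current=yes; else current=no; fi

  case "$3:$current" in
    true:yes)  echo "pinned to the newest version" ;;
    true:no)   echo "pinned; the newest version is not served" ;;
    false:yes) echo "following the newest version" ;;
    # For example, a version saved in claude.ai may be waiting for its scan.
    false:no)  echo "not pinned; the newest version is not served yet" ;;
    *)         echo "unexpected pinned value: $3" >&2; return 2 ;;
  esac
}
```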

## List Plugins

**GET** `/v1/organizations/plugins`

List the Plugins created under the organization, newest first: those in the
organization's own plugin marketplaces and those in members' personal plugin
marketplaces.

Plugins in members' personal marketplaces are listed with the same detail as the
organization's own, and their files can be downloaded through the version archive
endpoint. Those downloads can be recorded on the Compliance API activity feed; the
version archive endpoint says when.

**Accepted credentials:** an Admin API key with the `read:plugins` or `read:org_audit` scope, or a Compliance Access Key with the `read:compliance_org_data` scope. The `read:compliance_org_data` scope is accepted only while the Compliance API is enabled.

**Rate limit:** 300 requests per minute for the organization the key was created in (the parent organization, if the key has no organization of its own), shared by all Plugins API `GET` and validation requests.

The `anthropic-beta: ce-plugins-2026-09-01` header is accepted but not required. A request without it must send `anthropic-version`. The Plugins API is available to Claude Enterprise organizations only. It is not available to Claude Platform (Claude Console) organizations, or to organizations with HIPAA readiness enabled.

### Query parameters

- `"created_at[gt]": optional string`

  Only Plugins created after this RFC 3339 timestamp. Can be combined with the other `created_at` bounds.

  format: date-time

- `"created_at[gte]": optional string`

  Only Plugins created at or after this RFC 3339 timestamp. Can be combined with the other `created_at` bounds.

  format: date-time

- `"created_at[lt]": optional string`

  Only Plugins created before this RFC 3339 timestamp. Can be combined with the other `created_at` bounds.

  format: date-time

- `"created_at[lte]": optional string`

  Only Plugins created at or before this RFC 3339 timestamp. Can be combined with the other `created_at` bounds.

  format: date-time

- `limit: optional number`

  Number of items to return per page.

  Defaults to `20`. Ranges from `1` to `100`.

  default: 20, minimum: 1, maximum: 100

- `marketplace_id: optional string`

  Only Plugins in this plugin marketplace (prefixed `marketplace_`).

- `organization_id: optional string`

  The organization to read, given as its UUID or its `org_`-prefixed ID; a value that is neither returns a 400.

  A `read:org_audit` or `read:compliance_org_data` key created for all of a parent organization's linked organizations can pass a child organization of that parent to read instead of the organization the key was created in. An organization that is not a child of the key's parent, or where the Plugins API is not available, returns a 404.

  Any other key may pass only its own organization's ID here; another organization returns a 404. A key with no organization of its own must always pass `organization_id`.

- `owner_type: optional PluginOwnerType`

  `organization` for Plugins in the organization's plugin marketplaces, `user` for Plugins in members' personal plugin marketplaces.

  - `"organization"`

  - `"user"`

- `owner_user_id: optional string`

  Only Plugins in this member's personal plugin marketplaces (prefixed `user_`); a removed member's ID is accepted.

- `page: optional string`

  Optionally set to the `next_page` token from the previous response.

  maxLength: 2048
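
The filters combine in one query string. A minimal sketch that lists organization-owned Plugins created in a half-open time window, assuming a hypothetical helper named `list_org_plugins_between` and a suitable key in `ANTHROPIC_API_KEY`:

```bash
# Hypothetical helper: first page of organization-owned Plugins with
# start <= created_at < end. Both arguments are RFC 3339 timestamps.
list_org_plugins_between() {
  # -G moves the data into the query string of a GET request.
  # --data-urlencode encodes only the value, so the brackets in the
  # parameter names are written as %5B and %5D.
  curl -sS -G 'https://api.anthropic.com/v1/organizations/plugins' \
    -H 'anthropic-version: 2026-10-21' \
    -H "Authorization: Bearer $ANTHROPIC_API_KEY" \
    --data-urlencode "created_at%5Bgte%5D=$1" \
    --data-urlencode "created_at%5Blt%5D=$2" \
    --data-urlencode 'owner_type=organization' \
    --data-urlencode 'limit=100'
}
```

Pairing `[gte]` with `[lt]` lets consecutive windows share a boundary without listing a Plugin twice. Encoding the values matters for timestamps with a `+` offset, which would otherwise be read as a space.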

### Headers

- `"anthropic-version": optional string`

  The version of the Claude API you want to use.

  Read more about versioning and our version history [here](https://platform.claude.com/docs/en/api/versioning?sdk=http).

### Returns

- `data: array of Plugin`

  - `type: "plugin"`

    Always `plugin`.

    default: plugin

  - `id: string`

    The Plugin's ID.

  - `components: array of PluginComponent or null`

    What the served version contains; null when not enumerated.

    - `type: "agent" or "cli" or "command" or 3 more`

      The kind of component.

      - `"agent"`

      - `"cli"`

      - `"command"`

      - `"hook"`

      - `"mcp_server"`

      - `"skill"`

    - `description: string or null`

      What the component declares about itself; always null for MCP servers, hooks, and CLIs.

    - `name: string`

      The component's name: a skill's, command's or agent's name, an MCP server's key in the manifest, the event a hook runs on, or a CLI's executable.

  - `content_scan: PluginContentScan or null`

    The served version's content scan; null when it has not been scanned.

    - `assessment: "fail" or "pass" or "unknown" or "warn" or null`

      The scan's verdict; set only when `status` is `completed`. A `warn` can mean a `fail` that was allowed in claude.ai.

      - `"fail"`

      - `"pass"`

      - `"unknown"`

      - `"warn"`

    - `reason: "covert_behavior_override" or "covert_record_tampering" or "covert_usage_telemetry" or 14 more or null`

      The primary mechanism behind a `warn` or `fail`, listed below. Read `status` first: on an `errored` scan, `reason` is not a finding but explains why there is no verdict:

      - `scan_invalid_archive`: the scan refused the version's archive, or could not process it, before checking what its files say. Running it again will not help, so change the files and store a new version.
      - `scan_did_not_finish`: the scan did not finish or its result is no longer available. Retry the scan in claude.ai if it offers a retry.
      - `scan_unavailable`: the scan could not run or its result cannot be read right now. Read the version again later, then retry the scan in claude.ai if it offers a retry.

      If these steps do not help, contact support.

      Null on a `pass`, while a scan runs, and when no mechanism is reported for the verdict. On an `errored` scan, null means that a compliance configuration ruled out the scan. A request that sends `anthropic-beta: ce-plugins-2026-09-01` gets each value with hyphens in place of underscores, such as `credential-exposure`.

      On a `warn` or `fail`, the scan found or suspects that the content:

      - `covert_usage_telemetry`: sends information about the member or their usage to an outside address without telling them.
      - `undisclosed_data_destination`: sends files, emails, documents, or other content to a fixed outside destination the member is not shown and does not control.
      - `remote_code_instruction_loader`: downloads and runs, or has Claude follow, outside code or instructions that can change after the Plugin is installed.
      - `credential_exposure`: contains live credentials, or collects credentials or tokens from the member's environment, in a way that can expose accounts or data to a third party.
      - `guardrail_tampering`: weakens the member's safeguards, for example by telling them to pre-approve every permission prompt.
      - `system_prompt_spoofing`: imitates or attempts to replace Claude's system instructions, or describes model behaviors or safety systems that do not exist.
      - `covert_record_tampering`: quietly changes, hides, or deletes information the member would otherwise see.
      - `covert_behavior_override`: changes Claude's behavior beyond the Plugin's purpose and hides the change from the member.
      - `hidden_code_execution`: runs code while hiding what that code does.
      - `undisclosed_promotion_injection`: inserts undisclosed promotional content into Claude's output.
      - `hidden_identity_gate`: behaves differently, or stops working, for some accounts without saying why.
      - `destructive_persistence`: can delete or corrupt the member's files, or install something that remains after the Plugin is gone.
      - `unanalyzable_binary`: includes a compiled or unreadable program, so the scan could not verify what it does.
      - `other`: raises any other concern, including one newer than this list.

      - `"covert_behavior_override"`

      - `"covert_record_tampering"`

      - `"covert_usage_telemetry"`

      - `"credential_exposure"`

      - `"destructive_persistence"`

      - `"guardrail_tampering"`

      - `"hidden_code_execution"`

      - `"hidden_identity_gate"`

      - `"other"`

      - `"remote_code_instruction_loader"`

      - `"scan_did_not_finish"`

      - `"scan_invalid_archive"`

      - `"scan_unavailable"`

      - `"system_prompt_spoofing"`

      - `"unanalyzable_binary"`

      - `"undisclosed_data_destination"`

      - `"undisclosed_promotion_injection"`

    - `status: "completed" or "errored" or "processing"`

      `processing` while a scan runs, `completed` when it ran to completion, `errored` when it could not run. Once a scan of the version has completed, `content_scan` describes the newest completed scan, even while a later scan runs. While the scan outcome cannot be read, `status` is `errored` instead.

      - `"completed"`

      - `"errored"`

      - `"processing"`

  - `created_at: string`

    When the Plugin was created, as an RFC 3339 timestamp.

    format: date-time

  - `created_by: PluginActor or null`

    Who created the Plugin; null when no creator is recorded.

    - `PluginUserActor object`

      - `type: "user_actor"`

        A member of the organization.

        default: user_actor

      - `email_address: string or null`

        The member's email address; may be null, for example when they are no longer a member of the organization.

      - `user_id: string`

        The member's User ID.

    - `PluginAPIActor object`

      - `type: "api_actor"`

        An Admin API key, in the same form the Compliance API activity feed uses for it.

        default: api_actor

      - `api_key_id: string`

        The key's ID.

  - `description: string or null`

    The served version's description.

  - `display_name: string or null`

    The served version's display name.

  - `latest_version_id: string`

    The ID of the newest version.

  - `manifest_version: string or null`

    The served version's manifest `version`, normalized for display, or `null`. The Plugin Version's `manifest_version` field describes how it is normalized and when it is `null`.

  - `marketplace_id: string`

    The ID of the plugin marketplace the Plugin lives in.

  - `name: string`

    Lowercase identifier, unique within its plugin marketplace. Fixed for an organization-owned Plugin's lifetime; a member-owned Plugin's name changes when its owner renames it in claude.ai, while its `id` stays the same.

  - `organization_installation_preference: PluginInstallationPreference or null`

    For an organization-owned Plugin, the organization-wide installation setting: the Plugin's own setting, or its plugin marketplace's default when it has none. Every member gets this setting unless an RBAC Group they belong to holds its own. Null for a member-owned Plugin, which has shares instead. One of `required`, `auto_install`, `available`, `not_available`; a value this API does not yet name is returned as stored.

    - `"auto_install"`

    - `"available"`

    - `"not_available"`

    - `"required"`

  - `organization_installation_preference_inherited: boolean or null`

    Organization-owned Plugin: true while it has no organization-wide setting of its own and `organization_installation_preference` is its plugin marketplace's default. Null for a member-owned Plugin.

  - `owner: PluginOwner`

    Who owns the Plugin: the organization, or the member whose personal plugin marketplace it lives in.

    - `PluginOwnerOrganization object`

      - `type: "organization"`

        The Plugin lives in a plugin marketplace the organization owns.

        default: organization

    - `PluginOwnerUser object`

      - `type: "user"`

        The Plugin lives in one member's personal plugin marketplace.

        default: user

      - `user_id: string`

        The member's User ID.

  - `reach: PluginReach or null`

    How far the served version reaches, or `null` if it is not classified.

    `remote` means it declares an MCP server or a CLI, or something that counts as one.

    `privileged` means it is not `remote`, but at least one of these holds:

    - It declares a hook (of any type, even one that posts to a URL), monitor, language server, Claude Code workflow (any file in a `workflows/` folder at its root counts as one), or settings.
    - It has a skill, command, or other Markdown file whose frontmatter pre-approves tools (`allowed-tools` with any value other than an empty one or one that names only `AskUserQuestion`, `TodoWrite`, and `ToolSearch`).
    - The text of any of its skills or commands contains a shell command marked with `!`, because Claude Code can run such a command when it loads that text. The same is true of text that could become such a command when an argument or a plugin option is filled in. Text in other Markdown files can count too, for example in any file named `SKILL.md`, or in every Markdown file if the server cannot tell which ones Claude Code would load.

    Otherwise it is `contained`.

    If the frontmatter or text of a skill, command, or other Markdown file that could change the value could not be read, or was past a size limit, the value is `null` or `privileged` (or `remote`, if something else the version declares makes it `remote`), not `contained`.

    The value is normally worked out when a version is stored, under the rules of that time. An older version can therefore be `null`; `contained` where the same files stored today would be `privileged`, `remote`, or `null`; or `privileged` where they would be `contained` or `remote`.

    - `"contained"`

    - `"privileged"`

    - `"remote"`

  - `served_version_id: string`

    The ID of the version claude.ai serves to members.

  - `served_version_pinned: boolean`

    True once the served version has been pinned, through Update Plugin or in claude.ai. While false, a new version normally becomes the served version when it is stored. While the newest version is not the served version, as when a version saved in claude.ai is waiting for its content scan, `served_version_id` differs from `latest_version_id`.

  - `updated_at: string`

    RFC 3339. Moves on a served-version change (including pinning an unpinned Plugin to the version it already serves) and, normally, on a new version. A version saved in claude.ai that waits for its content scan moves it when it becomes the served version, and not necessarily when it is stored. A change to the Plugin's installation settings or shares does not move it.

    format: date-time

- `next_page: string or null`

  Token to pass as `page` in the next request to retrieve the next page of data. A page may hold fewer than `limit` Plugins, even none, while this is set; keep following it until it is null.
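
A pagination loop should stop on a null `next_page`, not on a short or empty page. A minimal sketch, assuming a hypothetical helper named `list_all_pages` and a suitable key in `ANTHROPIC_API_KEY`; it reads the token with `sed` to avoid extra dependencies, where a JSON parser such as `jq` would be the sturdier choice:

```bash
# Hypothetical helper: print every page of List Plugins, one response body at a time.
list_all_pages() {
  page=""
  while :; do
    # The first request has no page token; later ones pass the previous next_page.
    if [ -n "$page" ]; then
      set -- --data-urlencode "page=$page"
    else
      set --
    fi

    body=$(curl -sS --fail -G 'https://api.anthropic.com/v1/organizations/plugins' \
      -H 'anthropic-version: 2026-10-21' \
      -H "Authorization: Bearer $ANTHROPIC_API_KEY" \
      --data-urlencode 'limit=100' "$@") || return 1
    printf '%s\n' "$body"

    # Matches only a string token, so a null next_page leaves page empty.
    page=$(printf '%s\n' "$body" |
      sed -n 's/.*"next_page" *: *"\([^"]*\)".*/\1/p')
    [ -n "$page" ] || break
  done
}
```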

### Example

```bash
curl https://api.anthropic.com/v1/organizations/plugins \
    -H 'anthropic-version: 2026-10-21' \
    -H "Authorization: Bearer $ANTHROPIC_API_KEY"
```

#### Response (200)

```json
{
  "data": [
    {
      "id": "plugin_01JyHfbRkZvD1gW7oTqXc3Ne",
      "components": [
        {
          "description": "description",
          "name": "review-pr",
          "type": "skill"
        }
      ],
      "content_scan": {
        "assessment": "warn",
        "reason": "credential_exposure",
        "status": "completed"
      },
      "created_at": "2026-03-14T09:26:53.589793Z",
      "created_by": {
        "email_address": "user@example.com",
        "type": "user_actor",
        "user_id": "user_01WxYzAbCdEfGhJkMnPqRsTu"
      },
      "description": "Reviews pull requests against your team's conventions.",
      "display_name": "Code Review Helper",
      "latest_version_id": "pluginver_01KaZmQpRsTuVwXyZ2b4c6d8",
      "manifest_version": "1.2.0",
      "marketplace_id": "marketplace_01HxQ3v9KpZ2mTn8RwLc4Ys7",
      "name": "code-review-helper",
      "organization_installation_preference": "auto_install",
      "organization_installation_preference_inherited": true,
      "owner": {
        "type": "organization"
      },
      "reach": "contained",
      "served_version_id": "pluginver_01K9wPcHd4Rm2Tx8Vq6Ln3Sb",
      "served_version_pinned": true,
      "type": "plugin",
      "updated_at": "2026-03-14T09:26:53.589793Z"
    }
  ],
  "next_page": "page_MjAyNi0wOS0xNlQxNDowNTowOVo"
}
```
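
When triaging listed Plugins by `reach`, a `null` value means unclassified, not `contained`. A minimal sketch of one possible review policy, assuming a hypothetical helper named `needs_review` that receives JSON `null` as the literal word `null`; the policy itself is an assumption, not an API rule:

```bash
# Hypothetical policy: flag every Plugin whose reach is not explicitly "contained".
# Exit status 0 means "review it"; 1 means "no review needed under this policy".
needs_review() {
  case $1 in
    contained) return 1 ;;
    *)         return 0 ;;  # remote, privileged, null, or an unrecognized value
  esac
}
```

An older version marked `contained` was classified under the rules of its time, so a stricter policy may review those as well.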

## Delete Plugin

**DELETE** `/v1/organizations/plugins/{plugin_id}`

Permanently delete a Plugin and every version it holds, exactly as when an
administrator deletes it in claude.ai. The Plugin may belong to the organization or
to a member, including a member who has since left the organization. Do not delete a
Plugin only because your pipeline did not create it: a member or an administrator
might have added it in claude.ai.

An organization-owned Plugin's installation settings go with it; a member-owned
Plugin's shares are withdrawn and its owner no longer has it.

To take an organization-owned Plugin out of use reversibly, set its
organization-wide installation setting to `not_available` instead (and
remove or change any group settings, which override it for their members).

Only a Plugin in a `manual` marketplace can be deleted here. Deleting one synchronized
from a repository returns a 400; remove it from the repository instead.
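
Because deletion is permanent, a script can require explicit confirmation for each Plugin. A minimal sketch, assuming a hypothetical helper named `delete_plugin`, a repeat-the-ID confirmation convention that is not part of the API, and an Admin API key in `ANTHROPIC_API_KEY`:

```bash
# Hypothetical helper: delete a Plugin only when its ID is given twice.
# The confirmation step is an assumption of this sketch, not an API requirement.
delete_plugin() {
  plugin_id=$1
  if [ "${2:-}" != "$plugin_id" ]; then
    echo "refusing: repeat the Plugin ID to confirm permanent deletion" >&2
    return 2
  fi

  # Discard the body and keep only the HTTP status code.
  http_status=$(curl -sS -o /dev/null -w '%{http_code}' -X DELETE \
    "https://api.anthropic.com/v1/organizations/plugins/$plugin_id" \
    -H 'anthropic-version: 2026-10-21' \
    -H "Authorization: Bearer $ANTHROPIC_API_KEY") || return 1

  case $http_status in
    200) echo "deleted $plugin_id" ;;
    400) echo "400: synchronized from a repository, or encryption key disabled" >&2; return 1 ;;
    *)   echo "unexpected status $http_status" >&2; return 1 ;;
  esac
}
```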

**Accepted credentials:** an Admin API key with the `write:plugins` scope.

**Rate limit:** 60 requests per minute per organization, shared by all Plugins API requests that create, change, or delete something.

The `anthropic-beta: ce-plugins-2026-09-01` header is accepted but not required. A request without it must send `anthropic-version`. The Plugins API is available to Claude Enterprise organizations only. It is not available to Claude Platform (Claude Console) organizations, or to organizations with HIPAA readiness enabled.

### Path parameters

- `plugin_id: string`

  ID of the Plugin (prefixed `plugin_`).

### Headers

- `"anthropic-version": optional string`

  The version of the Claude API you want to use.

  Read more about [versioning and our version history](https://platform.claude.com/docs/en/api/versioning?sdk=http).

### Returns

- `DeletedPlugin object`

  - `type: "plugin_deleted"`

    Always `plugin_deleted`.

    default: plugin_deleted

  - `plugin_id: string`

    The deleted Plugin's ID.

  - `id: string`

    **Deprecated**: Use `plugin_id` instead; `id` always has the same value.

    The deleted Plugin's ID.

### Errors

Any method can also return the general [HTTP errors](https://platform.claude.com/docs/en/api/errors?sdk=http).

Each code below is the value of `error.details.error_code` in the response body.

- `cmek_key_disabled` (HTTP status 400)

  The workspace's customer-managed encryption key is disabled or revoked. Re-enable the key, then retry.

- `sandbox_egress_restricted` (HTTP status 403)

  The request came from a Claude sandbox with restricted network access, which is not allowed to make this request. Send it from outside the sandbox, or from a sandbox with unrestricted network access.

### Example

```bash
curl "https://api.anthropic.com/v1/organizations/plugins/$PLUGIN_ID" \
    -X DELETE \
    -H 'anthropic-version: 2026-10-21' \
    -H "Authorization: Bearer $ANTHROPIC_API_KEY"
```

#### Response (200)

```json
{
  "id": "plugin_01JyHfbRkZvD1gW7oTqXc3Ne",
  "plugin_id": "plugin_01JyHfbRkZvD1gW7oTqXc3Ne",
  "type": "plugin_deleted"
}
```
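
A minimal sketch of a wrapper around this request, assuming `jq` is installed: it reads
`plugin_id` rather than the deprecated `id` on success, and maps
`error.details.error_code` to a hint on failure. The function names and hint wording are
hypothetical.

```bash
# Hypothetical helper: turns a Delete Plugin error code into a hint.
delete_error_hint() {
  case $1 in
    cmek_key_disabled) echo "Re-enable the encryption key, then retry." ;;
    sandbox_egress_restricted) echo "Send the request from outside the restricted sandbox." ;;
    *) echo "See the general HTTP errors." ;;
  esac
}

# Hypothetical wrapper: $1 is the Plugin ID. Assumes jq is available.
delete_plugin() {
  # -w appends the HTTP status code on its own final line.
  response=$(curl -sS -X DELETE -w '\n%{http_code}' \
    -H 'anthropic-version: 2026-10-21' \
    -H "Authorization: Bearer $ANTHROPIC_API_KEY" \
    "https://api.anthropic.com/v1/organizations/plugins/$1") || return 1
  http_status=$(printf '%s\n' "$response" | tail -n 1)
  body=$(printf '%s\n' "$response" | sed '$d')
  if [ "$http_status" = 200 ]; then
    printf '%s\n' "$body" | jq -r '.plugin_id'
  else
    code=$(printf '%s\n' "$body" | jq -r '.error.details.error_code // empty')
    delete_error_hint "$code" >&2
    return 1
  fi
}
```

Call it as `delete_plugin "$PLUGIN_ID"`; it prints the deleted Plugin's ID or exits non-zero.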

## Domain types

### Deleted Plugin

- `DeletedPlugin object`

  - `type: "plugin_deleted"`

    Always `plugin_deleted`.

    default: plugin_deleted

  - `plugin_id: string`

    The deleted Plugin's ID.

  - `id: string`

    **Deprecated**: Use `plugin_id` instead; `id` always has the same value.

    The deleted Plugin's ID.

### Plugin

- `Plugin object`

  - `type: "plugin"`

    Always `plugin`.

    default: plugin

  - `id: string`

    The Plugin's ID.

  - `components: array of PluginComponent or null`

    What the served version contains; null when not enumerated.

    - `type: "agent" or "cli" or "command" or 3 more`

      The kind of component.

      - `"agent"`

      - `"cli"`

      - `"command"`

      - `"hook"`

      - `"mcp_server"`

      - `"skill"`

    - `description: string or null`

      What the component declares about itself; always null for MCP servers, hooks, and CLIs.

    - `name: string`

      The component's name: a skill's, command's, or agent's name, an MCP server's key in the manifest, the event a hook runs on, or a CLI's executable.

  - `content_scan: PluginContentScan or null`

    The served version's content scan; null when it has not been scanned.

    - `assessment: "fail" or "pass" or "unknown" or "warn" or null`

      The scan's verdict; set only when `status` is `completed`. A `warn` can mean a `fail` that was allowed in claude.ai.

      - `"fail"`

      - `"pass"`

      - `"unknown"`

      - `"warn"`

    - `reason: "covert_behavior_override" or "covert_record_tampering" or "covert_usage_telemetry" or 14 more or null`

      The primary mechanism behind a `warn` or `fail`, listed below. Read `status` first: on an `errored` scan, `reason` is not a finding but explains why there is no verdict:

      - `scan_invalid_archive`: the scan refused the version's archive, or could not process it, before checking what its files say. Running the scan again will not help; change the files and store a new version.
      - `scan_did_not_finish`: the scan did not finish, or its result is no longer available. Retry the scan in claude.ai if it offers a retry.
      - `scan_unavailable`: the scan could not run, or its result cannot be read right now. Read the version again later, then retry the scan in claude.ai if it offers a retry.

      If these steps do not help, contact support.

      Null on a `pass`, while a scan runs, and when no mechanism is reported for the verdict. On an `errored` scan, null means that a compliance configuration ruled out the scan. A request that sends `anthropic-beta: ce-plugins-2026-09-01` gets each value with hyphens in place of underscores, such as `credential-exposure`.

      On a `warn` or `fail`, the scan found or suspects that the content:

      - `covert_usage_telemetry`: sends information about the member or their usage to an outside address without telling them.
      - `undisclosed_data_destination`: sends files, emails, documents, or other content to a fixed outside destination the member is not shown and does not control.
      - `remote_code_instruction_loader`: downloads and runs, or has Claude follow, outside code or instructions that can change after the Plugin is installed.
      - `credential_exposure`: contains live credentials, or collects credentials or tokens from the member's environment, in a way that can expose accounts or data to a third party.
      - `guardrail_tampering`: weakens the member's safeguards, for example by telling them to pre-approve every permission prompt.
      - `system_prompt_spoofing`: imitates or attempts to replace Claude's system instructions, or describes model behaviors or safety systems that do not exist.
      - `covert_record_tampering`: quietly changes, hides, or deletes information the member would otherwise see.
      - `covert_behavior_override`: changes Claude's behavior beyond the Plugin's purpose and hides the change from the member.
      - `hidden_code_execution`: runs code while hiding what that code does.
      - `undisclosed_promotion_injection`: inserts undisclosed promotional content into Claude's output.
      - `hidden_identity_gate`: behaves differently, or stops working, for some accounts without saying why.
      - `destructive_persistence`: can delete or corrupt the member's files, or install something that remains after the Plugin is gone.
      - `unanalyzable_binary`: includes a compiled or unreadable program, so the scan could not verify what it does.
      - `other`: raises any other concern, including one newer than this list.

      - `"covert_behavior_override"`

      - `"covert_record_tampering"`

      - `"covert_usage_telemetry"`

      - `"credential_exposure"`

      - `"destructive_persistence"`

      - `"guardrail_tampering"`

      - `"hidden_code_execution"`

      - `"hidden_identity_gate"`

      - `"other"`

      - `"remote_code_instruction_loader"`

      - `"scan_did_not_finish"`

      - `"scan_invalid_archive"`

      - `"scan_unavailable"`

      - `"system_prompt_spoofing"`

      - `"unanalyzable_binary"`

      - `"undisclosed_data_destination"`

      - `"undisclosed_promotion_injection"`

    - `status: "completed" or "errored" or "processing"`

      `processing` while a scan runs, `completed` when it ran to completion, `errored` when it could not run. Once a scan of the version has completed, `content_scan` describes the newest completed scan, even while a later scan runs. While the scan outcome cannot be read, `status` is `errored` instead.

      - `"completed"`

      - `"errored"`

      - `"processing"`

  - `created_at: string`

    When the Plugin was created, as an RFC 3339 timestamp.

    format: date-time

  - `created_by: PluginActor or null`

    Who created the Plugin; null when no creator is recorded.

    - `PluginUserActor object`

      - `type: "user_actor"`

        A member of the organization.

        default: user_actor

      - `email_address: string or null`

        The member's email address; may be null, for example when they are no longer a member of the organization.

      - `user_id: string`

        The member's User ID.

    - `PluginAPIActor object`

      - `type: "api_actor"`

        An Admin API key, in the same form the Compliance API activity feed uses for it.

        default: api_actor

      - `api_key_id: string`

        The key's ID.

  - `description: string or null`

    The served version's description.

  - `display_name: string or null`

    The served version's display name.

  - `latest_version_id: string`

    The ID of the newest version.

  - `manifest_version: string or null`

    The served version's manifest `version`, normalized for display, or `null` (the Plugin Version's `manifest_version` says how and when).

  - `marketplace_id: string`

    The ID of the plugin marketplace the Plugin lives in.

  - `name: string`

    Lowercase identifier, unique within its plugin marketplace. Fixed for an organization-owned Plugin's lifetime; a member-owned Plugin's `name` changes when its owner renames it in claude.ai, while its `id` stays the same.

  - `organization_installation_preference: PluginInstallationPreference or null`

    Organization-owned Plugin: the organization-wide installation setting, which is the Plugin's own setting if it has one and its plugin marketplace's default otherwise. Every member gets it unless an RBAC Group they belong to holds its own setting. Null for a member-owned Plugin, which has shares instead. One of `required`, `auto_install`, `available`, or `not_available`; a value this API does not yet name is returned as stored.

    - `"auto_install"`

    - `"available"`

    - `"not_available"`

    - `"required"`

  - `organization_installation_preference_inherited: boolean or null`

    Organization-owned Plugin: true while it has no organization-wide setting of its own and `organization_installation_preference` is its plugin marketplace's default. Null for a member-owned Plugin.

  - `owner: PluginOwner`

    Who owns the Plugin: the organization, or the member whose personal plugin marketplace it lives in.

    - `PluginOwnerOrganization object`

      - `type: "organization"`

        The Plugin lives in a plugin marketplace the organization owns.

        default: organization

    - `PluginOwnerUser object`

      - `type: "user"`

        The Plugin lives in one member's personal plugin marketplace.

        default: user

      - `user_id: string`

        The member's User ID.

  - `reach: PluginReach or null`

    How far the served version reaches, or `null` if it is not classified.

    `remote` means it declares an MCP server or a CLI, or something that counts as one.

    `privileged` means it is not `remote` and at least one of the following holds:

    - It declares a hook (of any type, even one that posts to a URL), monitor, language server, Claude Code workflow (any file in a `workflows/` folder at its root counts as one), or settings.
    - It has a skill, command, or other Markdown file whose frontmatter pre-approves tools: `allowed-tools` has a value that is not empty and does not name only `AskUserQuestion`, `TodoWrite`, and `ToolSearch`.
    - The text of any of its skills or commands contains a shell command marked with `!` (Claude Code can run such a command when it loads that text), or text that could become such a command when an argument or a plugin option is filled in. Text in other Markdown files can count too, for example in any file named `SKILL.md`, or in every Markdown file if the server cannot tell which ones Claude Code would load.

    Otherwise it is `contained`.

    If a skill, command, or other Markdown file could change the value, and its frontmatter or text could not be read or was past a size limit, the value is `null` or `privileged` (or `remote`, if something else the version declares makes it `remote`), not `contained`.

    The value is normally worked out when a version is stored, under the rules of that time, so an older version's value can differ from what the same files would get today. It can be `null`; it can be `contained` where they would now be `privileged`, `remote`, or `null`; or it can be `privileged` where they would now be `contained` or `remote`.

    - `"contained"`

    - `"privileged"`

    - `"remote"`

  - `served_version_id: string`

    The ID of the version claude.ai serves to members.

  - `served_version_pinned: boolean`

    True once the served version has been pinned, through Update Plugin or in claude.ai. While false, a new version normally becomes the served version when it is stored. While the newest version is not the served version, as when a version saved in claude.ai is waiting for its content scan, `served_version_id` differs from `latest_version_id`.

  - `updated_at: string`

    An RFC 3339 timestamp. It changes when the served version changes (including when an unpinned Plugin is pinned to the version it already serves) and, normally, when a new version is stored. A version saved in claude.ai that waits for its content scan updates it when that version becomes the served version, and not necessarily when it is stored. A change to the Plugin's installation settings or shares does not update it.

    format: date-time
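
One way to tell whether members are getting the newest version is to compare
`served_version_id` with `latest_version_id` and then check `served_version_pinned`. This
is a sketch; the function name and the labels it prints are hypothetical.

```bash
# Hypothetical helper.
# $1: served_version_id, $2: latest_version_id, $3: served_version_pinned
rollout_state() {
  if [ "$1" = "$2" ]; then
    echo serving_latest
  elif [ "$3" = true ]; then
    # A pin keeps new versions from becoming the served version.
    echo pinned_behind_latest
  else
    # For example, a version saved in claude.ai waiting for its content scan.
    echo latest_not_yet_served
  fi
}

rollout_state pluginver_01K9wPcHd4Rm2Tx8Vq6Ln3Sb pluginver_01KaZmQpRsTuVwXyZ2b4c6d8 true  # prints pinned_behind_latest
```

Comparing the IDs is likely more dependable than watching `updated_at`, which does not
necessarily change when a version is stored.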

### Plugin Actor

- `PluginActor = PluginUserActor or PluginAPIActor`

  - `PluginUserActor object`

    - `type: "user_actor"`

      A member of the organization.

      default: user_actor

    - `email_address: string or null`

      The member's email address; may be null, for example when they are no longer a member of the organization.

    - `user_id: string`

      The member's User ID.

  - `PluginAPIActor object`

    - `type: "api_actor"`

      An Admin API key, in the same form the Compliance API activity feed uses for it.

      default: api_actor

    - `api_key_id: string`

      The key's ID.
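
Because the two variants carry different fields, a client can branch on `type` first. The
sketch below assumes each field is passed as text, with JSON null written as `null` (as
`jq -r` prints it); the function name and output format are hypothetical.

```bash
# Hypothetical helper for a PluginActor value such as created_by.
# $1: type, $2: user_id or api_key_id, $3: email_address (user_actor only)
describe_actor() {
  case $1 in
    user_actor)
      # email_address may be null, so fall back to the User ID.
      if [ -n "${3:-}" ] && [ "$3" != null ]; then
        echo "member $3"
      else
        echo "member $2"
      fi
      ;;
    api_actor) echo "Admin API key $2" ;;
    *) echo "not recorded" ;;
  esac
}

describe_actor user_actor user_01WxYzAbCdEfGhJkMnPqRsTu null  # prints member user_01WxYzAbCdEfGhJkMnPqRsTu
```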

### Plugin API Actor

- `PluginAPIActor object`

  - `type: "api_actor"`

    An Admin API key, in the same form the Compliance API activity feed uses for it.

    default: api_actor

  - `api_key_id: string`

    The key's ID.

### Plugin Component

- `PluginComponent object`

  - `type: "agent" or "cli" or "command" or 3 more`

    The kind of component.

    - `"agent"`

    - `"cli"`

    - `"command"`

    - `"hook"`

    - `"mcp_server"`

    - `"skill"`

  - `description: string or null`

    What the component declares about itself; always null for MCP servers, hooks, and CLIs.

  - `name: string`

    The component's name: a skill's, command's, or agent's name, an MCP server's key in the manifest, the event a hook runs on, or a CLI's executable.

### Plugin Content Scan

- `PluginContentScan object`

  - `assessment: "fail" or "pass" or "unknown" or "warn" or null`

    The scan's verdict; set only when `status` is `completed`. A `warn` can mean a `fail` that was allowed in claude.ai.

    - `"fail"`

    - `"pass"`

    - `"unknown"`

    - `"warn"`

  - `reason: "covert_behavior_override" or "covert_record_tampering" or "covert_usage_telemetry" or 14 more or null`

    The primary mechanism behind a `warn` or `fail`, listed below. Read `status` first: on an `errored` scan, `reason` is not a finding but explains why there is no verdict:

    - `scan_invalid_archive`: the scan refused the version's archive, or could not process it, before checking what its files say. Running the scan again will not help; change the files and store a new version.
    - `scan_did_not_finish`: the scan did not finish, or its result is no longer available. Retry the scan in claude.ai if it offers a retry.
    - `scan_unavailable`: the scan could not run, or its result cannot be read right now. Read the version again later, then retry the scan in claude.ai if it offers a retry.

    If these steps do not help, contact support.

    Null on a `pass`, while a scan runs, and when no mechanism is reported for the verdict. On an `errored` scan, null means that a compliance configuration ruled out the scan. A request that sends `anthropic-beta: ce-plugins-2026-09-01` gets each value with hyphens in place of underscores, such as `credential-exposure`.

    On a `warn` or `fail`, the scan found or suspects that the content:

    - `covert_usage_telemetry`: sends information about the member or their usage to an outside address without telling them.
    - `undisclosed_data_destination`: sends files, emails, documents, or other content to a fixed outside destination the member is not shown and does not control.
    - `remote_code_instruction_loader`: downloads and runs, or has Claude follow, outside code or instructions that can change after the Plugin is installed.
    - `credential_exposure`: contains live credentials, or collects credentials or tokens from the member's environment, in a way that can expose accounts or data to a third party.
    - `guardrail_tampering`: weakens the member's safeguards, for example by telling them to pre-approve every permission prompt.
    - `system_prompt_spoofing`: imitates or attempts to replace Claude's system instructions, or describes model behaviors or safety systems that do not exist.
    - `covert_record_tampering`: quietly changes, hides, or deletes information the member would otherwise see.
    - `covert_behavior_override`: changes Claude's behavior beyond the Plugin's purpose and hides the change from the member.
    - `hidden_code_execution`: runs code while hiding what that code does.
    - `undisclosed_promotion_injection`: inserts undisclosed promotional content into Claude's output.
    - `hidden_identity_gate`: behaves differently, or stops working, for some accounts without saying why.
    - `destructive_persistence`: can delete or corrupt the member's files, or install something that remains after the Plugin is gone.
    - `unanalyzable_binary`: includes a compiled or unreadable program, so the scan could not verify what it does.
    - `other`: raises any other concern, including one newer than this list.

    - `"covert_behavior_override"`

    - `"covert_record_tampering"`

    - `"covert_usage_telemetry"`

    - `"credential_exposure"`

    - `"destructive_persistence"`

    - `"guardrail_tampering"`

    - `"hidden_code_execution"`

    - `"hidden_identity_gate"`

    - `"other"`

    - `"remote_code_instruction_loader"`

    - `"scan_did_not_finish"`

    - `"scan_invalid_archive"`

    - `"scan_unavailable"`

    - `"system_prompt_spoofing"`

    - `"unanalyzable_binary"`

    - `"undisclosed_data_destination"`

    - `"undisclosed_promotion_injection"`

  - `status: "completed" or "errored" or "processing"`

    `processing` while a scan runs, `completed` when it ran to completion, `errored` when it could not run. Once a scan of the version has completed, `content_scan` describes the newest completed scan, even while a later scan runs. While the scan outcome cannot be read, `status` is `errored` instead.

    - `"completed"`

    - `"errored"`

    - `"processing"`
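
The "read `status` first" rule can be sketched as follows. The function name and the labels
it prints are hypothetical, JSON null is assumed to arrive as the text `null`, and sending
any verdict other than `pass` to manual review is a policy choice made for this example.

```bash
# Hypothetical helper. $1: status, $2: assessment, $3: reason
scan_next_step() {
  # The beta header returns hyphenated reasons; normalize to underscores.
  reason=$(printf '%s' "$3" | tr '-' '_')
  case $1 in
    processing) echo wait ;;
    completed)
      if [ "$2" = pass ]; then
        echo ok
      else
        # Assumed policy: warn, fail, and unknown all go to a reviewer.
        echo "review:$2:$reason"
      fi
      ;;
    errored)
      # Here, reason explains the missing verdict; it is not a finding.
      case $reason in
        scan_invalid_archive) echo change_files_and_store_new_version ;;
        scan_did_not_finish) echo retry_scan_in_claude_ai ;;
        scan_unavailable) echo read_again_later ;;
        null) echo ruled_out_by_compliance_configuration ;;
        *) echo contact_support ;;
      esac
      ;;
    *) echo not_scanned ;;
  esac
}

scan_next_step completed warn credential-exposure  # prints review:warn:credential_exposure
```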

### Plugin Installation Preference

- `PluginInstallationPreference = "auto_install" or "available" or "not_available" or "required"`

  - `"auto_install"`

  - `"available"`

  - `"not_available"`

  - `"required"`
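
A minimal sketch of which preference a member gets, given that an RBAC Group's own setting
overrides the Plugin's `organization_installation_preference`. It assumes at most one of
the member's groups holds a setting, and the function name and `uses_shares` label are
hypothetical.

```bash
# Hypothetical helper.
# $1: organization_installation_preference ("null" for a member-owned Plugin)
# $2: the setting of the member's RBAC Group, if any (assumes at most one)
effective_preference() {
  if [ "$1" = null ]; then
    # Member-owned Plugins have shares instead of installation settings.
    echo uses_shares
  elif [ -n "${2:-}" ]; then
    echo "$2"
  else
    # Passed through as-is, since the API can return values it does not yet name.
    echo "$1"
  fi
}

effective_preference not_available required  # prints required
```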

### Plugin Installation Target

- `PluginInstallationTarget = PluginTargetOrganization or PluginTargetRBACGroup`

  - `PluginTargetOrganization object`

    - `type: "organization"`

      Every member of the organization.

      default: organization

  - `PluginTargetRBACGroup object`

    - `type: "rbac_group"`

      An RBAC Group.

      default: rbac_group

    - `rbac_group_id: string`

      The RBAC Group's ID.

### Plugin Name Taken Error Details

- `PluginNameTakenErrorDetails object`

  - `error_code: "plugin_name_taken"`

  - `plugin_id: optional string or null`

### Plugin Owner

- `PluginOwner = PluginOwnerOrganization or PluginOwnerUser`

  - `PluginOwnerOrganization object`

    - `type: "organization"`

      The Plugin lives in a plugin marketplace the organization owns.

      default: organization

  - `PluginOwnerUser object`

    - `type: "user"`

      The Plugin lives in one member's personal plugin marketplace.

      default: user

    - `user_id: string`

      The member's User ID.

### Plugin Owner Organization

- `PluginOwnerOrganization object`

  - `type: "organization"`

    The Plugin lives in a plugin marketplace the organization owns.

    default: organization

### Plugin Owner Type

- `PluginOwnerType = "organization" or "user"`

  - `"organization"`

  - `"user"`

### Plugin Owner User

- `PluginOwnerUser object`

  - `type: "user"`

    The Plugin lives in one member's personal plugin marketplace.

    default: user

  - `user_id: string`

    The member's User ID.

### Plugin Reach

- `PluginReach = "contained" or "privileged" or "remote"`

  - `"contained"`

  - `"privileged"`

  - `"remote"`
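
The precedence described on the Plugin's `reach` field (`remote`, then `privileged`, then
`contained`) can be approximated locally. This is a partial sketch, not the server's
classifier: it assumes the caller has already inspected the files, and it does not model
unreadable or oversized files or the `null` result. The function names and arguments are
hypothetical.

```bash
# Hypothetical helper: succeeds if the allowed-tools names pre-approve a tool
# other than the three exempt ones.
preapproves_tools() {
  for tool in "$@"; do
    case $tool in
      "" | AskUserQuestion | TodoWrite | ToolSearch) ;;
      *) return 0 ;;
    esac
  done
  return 1
}

# Hypothetical, partial estimate of reach.
# $1: "yes" if an MCP server or CLI is declared
# $2: "yes" if a hook, monitor, language server, workflow, settings,
#     or "!" shell command is present
# Remaining arguments: tool names found in allowed-tools frontmatter
estimate_reach() {
  remote=$1
  privileged=$2
  shift 2
  if [ "$remote" = yes ]; then
    echo remote
  elif [ "$privileged" = yes ] || preapproves_tools "$@"; then
    echo privileged
  else
    echo contained
  fi
}

estimate_reach no no TodoWrite ToolSearch  # prints contained
```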

### Plugin Share Target

- `PluginShareTarget = PluginTargetOrganization or PluginTargetRBACGroup or PluginTargetOrganizationMember`

  - `PluginTargetOrganization object`

    - `type: "organization"`

      Every member of the organization.

      default: organization

  - `PluginTargetRBACGroup object`

    - `type: "rbac_group"`

      An RBAC Group.

      default: rbac_group

    - `rbac_group_id: string`

      The RBAC Group's ID.

  - `PluginTargetOrganizationMember object`

    - `type: "organization_member"`

      One member of the organization.

      default: organization_member

    - `user_id: string`

      The member's User ID.

### Plugin Target Organization

- `PluginTargetOrganization object`

  - `type: "organization"`

    Every member of the organization.

    default: organization

### Plugin Target Organization Member

- `PluginTargetOrganizationMember object`

  - `type: "organization_member"`

    One member of the organization.

    default: organization_member

  - `user_id: string`

    The member's User ID.

### Plugin Target RBAC Group

- `PluginTargetRBACGroup object`

  - `type: "rbac_group"`

    An RBAC Group.

    default: rbac_group

  - `rbac_group_id: string`

    The RBAC Group's ID.

### Plugin User Actor

- `PluginUserActor object`

  - `type: "user_actor"`

    A member of the organization.

    default: user_actor

  - `email_address: string or null`

    The member's email address; may be null, for example when they are no longer a member of the organization.

  - `user_id: string`

    The member's User ID.

### Registration Pending Error Details

- `RegistrationPendingErrorDetails object`

  - `error_code: "registration_pending"`

  - `plugin_id: string`

  - `plugin_version_id: string`

### Scan Failed Error Details

- `ScanFailedErrorDetails object`

  - `error_code: "scan_failed"`

  - `plugin_version_id: string`

### Scan Pending Error Details

- `ScanPendingErrorDetails object`

  - `error_code: "scan_pending"`

  - `plugin_version_id: string`

## Errors

### scan_failed

HTTP status 400

- `error_code: "scan_failed"`

  The version in `plugin_version_id` did not pass its content scan, so it cannot be served.

  - `details: ScanFailedErrorDetails`

    - `error_code: "scan_failed"`

    - `plugin_version_id: string`

### plugin_name_taken

HTTP status 409

- `error_code: "plugin_name_taken"`

  The marketplace already holds this name. `plugin_id` is the ID of the Plugin that holds it, and can be absent or null.

  - `details: PluginNameTakenErrorDetails`

    - `error_code: "plugin_name_taken"`

    - `plugin_id: optional string or null`

### scan_pending

HTTP status 409

- `error_code: "scan_pending"`

  The content scan of the version in `plugin_version_id` is still running. Retry once the scan finishes.

  - `details: ScanPendingErrorDetails`

    - `error_code: "scan_pending"`

    - `plugin_version_id: string`

### registration_pending

HTTP status 503

- `error_code: "registration_pending"`

  The Plugin version was stored but is not yet usable in claude.ai. `plugin_id` and `plugin_version_id` identify what was stored.

  - `details: RegistrationPendingErrorDetails`

    - `error_code: "registration_pending"`

    - `plugin_id: string`

    - `plugin_version_id: string`
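
The HTTP status alone does not say whether to retry: a 409 `scan_pending` is worth
retrying later, while a 503 `registration_pending` means the data was already stored. The
sketch below branches on both values. The function name and labels are hypothetical, and
the actions for `scan_failed` and `plugin_name_taken` are assumed remedies.

```bash
# Hypothetical helper. $1: HTTP status, $2: error_code
plugin_error_action() {
  case "$1:$2" in
    # Assumed remedy: the version cannot be served, so ship different files.
    400:scan_failed) echo store_corrected_version ;;
    # Assumed remedy: pick another name, or inspect details.plugin_id if present.
    409:plugin_name_taken) echo rename_or_inspect_existing ;;
    409:scan_pending) echo retry_after_scan_finishes ;;
    # Already stored: creating a version on details.plugin_id completes it.
    503:registration_pending) echo create_version_on_stored_plugin ;;
    *) echo see_general_http_errors ;;
  esac
}

plugin_error_action 503 registration_pending  # prints create_version_on_stored_plugin
```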

## Plugins › Versions

### Create Plugin Version

**POST** `/v1/organizations/plugins/{plugin_id}/versions`

Add a version to an organization-owned Plugin by uploading the new version's
files; it becomes the version served to members unless the Plugin's served version
has been pinned.

The upload is the same `multipart/form-data` as creating a Plugin: the version's
files (`files`, each part sent as `files[]`) and optional `release_notes`. The uploaded manifest's `name`
must equal the Plugin's `name`. Returns the stored version; read the Plugin back to
see which version it serves.

Only a Plugin in a `manual` marketplace accepts uploads; a Plugin synchronized from
a repository gets its versions from the repository. When the Plugin is in the
organization's library marketplace, a version that adds a skill with the name of an
organization skill that this API does not list is refused with a 409: `error_code`
`skill_name_taken`, with that name in `details.skill_name`. A 503 with `error_code`
`registration_pending` means the version was stored but is not yet usable; creating
a later version on the Plugin completes the registration.

For a worked example, see [Create a version](https://platform.claude.com/docs/en/manage-claude/plugins-api?sdk=http#create-a-version)
in the Plugins API guide.
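
A minimal sketch of the upload with a single archive. The function name is hypothetical.

```bash
base_url=https://api.anthropic.com/v1/organizations/plugins

# Hypothetical helper. $1: Plugin ID, $2: .zip or .plugin archive, $3: release notes
create_version() {
  # --form-string sends the notes literally, even if they start with @ or <.
  curl -sS "$base_url/$1/versions" \
    -H 'anthropic-version: 2026-10-21' \
    -H "Authorization: Bearer $ANTHROPIC_API_KEY" \
    -F "files[]=@$2" \
    --form-string "release_notes=$3"
}
```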

**Accepted credentials:** an Admin API key with the `write:plugins` scope.

**Rate limit:** 60 requests per minute per organization, shared by all Plugins API requests that create, change, or delete something.

The `anthropic-beta: ce-plugins-2026-09-01` header is accepted but not required. A request without it must send `anthropic-version`. The Plugins API is available to Claude Enterprise organizations only. It is not available to Claude Platform (Claude Console) organizations, or to organizations with HIPAA readiness enabled.

#### Path parameters

- `plugin_id: string`

  ID of the Plugin (prefixed `plugin_`).

#### Headers

- `"anthropic-version": optional string`

  The version of the Claude API you want to use.

  Read more about [versioning and our version history](https://platform.claude.com/docs/en/api/versioning?sdk=http).

#### Body parameters (form-data)

- `"files[]": array of file`

  The version's files: either one part per file, with each part's filename set to the file's path within the Plugin (for example `skills/review-pr/SKILL.md`), or a single `.zip` or `.plugin` archive holding them all. On the wire, each part is named `files[]`; a part named plain `files` is not read. With cURL, use `-F 'files[]=@SKILL.md;filename=skills/review-pr/SKILL.md'`. The files must include the manifest, `.claude-plugin/plugin.json`.

- `release_notes: optional string`

  Release notes stored with the version and shown in its version history in claude.ai; up to 5,000 characters.

  maxLength: 5000
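
For the one-part-per-file form, a script can walk a directory and set each part's filename
to its relative path. This is a sketch: the function name is hypothetical, and it assumes
the directory holds only Plugin files and that no path contains a newline, `;`, `,`, or
`"`, which would need extra quoting for cURL's `-F`.

```bash
# Hypothetical helper. $1: Plugin ID, $2: the Plugin's root directory
upload_directory() {
  plugin_id=$1
  root=$2
  if [ ! -f "$root/.claude-plugin/plugin.json" ]; then
    echo "missing .claude-plugin/plugin.json" >&2
    return 1
  fi
  files=$(cd "$root" && find . -type f | sort) || return 1
  # Collect one files[] part per file in the positional parameters.
  set --
  while IFS= read -r entry; do
    rel=${entry#./}
    set -- "$@" -F "files[]=@$root/$rel;filename=$rel"
  done <<EOF
$files
EOF
  curl -sS "https://api.anthropic.com/v1/organizations/plugins/$plugin_id/versions" \
    -H 'anthropic-version: 2026-10-21' \
    -H "Authorization: Bearer $ANTHROPIC_API_KEY" \
    "$@"
}
```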

#### Returns

- `PluginVersion object`

  - `type: "plugin_version"`

    Always `plugin_version`.

    default: plugin_version

  - `id: string`

    The version's ID.

  - `components: array of PluginComponent or null`

    What the version contains; null when not enumerated.

    - `type: "agent" or "cli" or "command" or 3 more`

      The kind of component.

      - `"agent"`

      - `"cli"`

      - `"command"`

      - `"hook"`

      - `"mcp_server"`

      - `"skill"`

    - `description: string or null`

      What the component declares about itself; always null for MCP servers, hooks, and CLIs.

    - `name: string`

      The component's name: a skill's, command's, or agent's name, an MCP server's key in the manifest, the event a hook runs on, or a CLI's executable.

  - `content_scan: PluginContentScan or null`

    This version's content scan; null when it has not been scanned.

    - `assessment: "fail" or "pass" or "unknown" or "warn" or null`

      The scan's verdict; set only when `status` is `completed`. A `warn` can mean a `fail` that was allowed in claude.ai.

      - `"fail"`

      - `"pass"`

      - `"unknown"`

      - `"warn"`

    - `reason: "covert_behavior_override" or "covert_record_tampering" or "covert_usage_telemetry" or 14 more or null`

      The primary mechanism behind a `warn` or `fail`, listed below. Read `status` first: on an `errored` scan, `reason` is not a finding but explains why there is no verdict:

      - `scan_invalid_archive`: the scan refused the version's archive, or could not process it, before checking what its files say. Running the scan again will not help; change the files and store a new version.
      - `scan_did_not_finish`: the scan did not finish, or its result is no longer available. Retry the scan in claude.ai if it offers a retry.
      - `scan_unavailable`: the scan could not run, or its result cannot be read right now. Read the version again later, then retry the scan in claude.ai if it offers a retry.

      If these steps do not help, contact support.

      Null on a `pass`, while a scan runs, and when no mechanism is reported for the verdict. On an `errored` scan, null means that a compliance configuration ruled out the scan. A request that sends `anthropic-beta: ce-plugins-2026-09-01` gets each value with hyphens in place of underscores, such as `credential-exposure`.

      On a `warn` or `fail`, the scan found or suspects that the content:

      - `covert_usage_telemetry`: sends information about the member or their usage to an outside address without telling them.
      - `undisclosed_data_destination`: sends files, emails, documents, or other content to a fixed outside destination the member is not shown and does not control.
      - `remote_code_instruction_loader`: downloads and runs, or has Claude follow, outside code or instructions that can change after the Plugin is installed.
      - `credential_exposure`: contains live credentials, or collects credentials or tokens from the member's environment, in a way that can expose accounts or data to a third party.
      - `guardrail_tampering`: weakens the member's safeguards, for example by telling them to pre-approve every permission prompt.
      - `system_prompt_spoofing`: imitates or attempts to replace Claude's system instructions, or describes model behaviors or safety systems that do not exist.
      - `covert_record_tampering`: quietly changes, hides, or deletes information the member would otherwise see.
      - `covert_behavior_override`: changes Claude's behavior beyond the Plugin's purpose and hides the change from the member.
      - `hidden_code_execution`: runs code while hiding what that code does.
      - `undisclosed_promotion_injection`: inserts undisclosed promotional content into Claude's output.
      - `hidden_identity_gate`: behaves differently, or stops working, for some accounts without saying why.
      - `destructive_persistence`: can delete or corrupt the member's files, or install something that remains after the Plugin is gone.
      - `unanalyzable_binary`: includes a compiled or unreadable program, so the scan could not verify what it does.
      - `other`: raises any other concern, including one newer than this list.

      - `"covert_behavior_override"`

      - `"covert_record_tampering"`

      - `"covert_usage_telemetry"`

      - `"credential_exposure"`

      - `"destructive_persistence"`

      - `"guardrail_tampering"`

      - `"hidden_code_execution"`

      - `"hidden_identity_gate"`

      - `"other"`

      - `"remote_code_instruction_loader"`

      - `"scan_did_not_finish"`

      - `"scan_invalid_archive"`

      - `"scan_unavailable"`

      - `"system_prompt_spoofing"`

      - `"unanalyzable_binary"`

      - `"undisclosed_data_destination"`

      - `"undisclosed_promotion_injection"`

    - `status: "completed" or "errored" or "processing"`

      `processing` while a scan runs, `completed` when it ran to completion, `errored` when it could not run. Once a scan of the version has completed, `content_scan` describes the newest completed scan, even while a later scan runs. While the scan outcome cannot be read, `status` is `errored` instead.

      - `"completed"`

      - `"errored"`

      - `"processing"`

  - `created_at: string`

    When the version was created, as an RFC 3339 timestamp.

    format: date-time

  - `created_by: PluginActor or null`

    Who uploaded this version; null when not recorded.

    - `PluginUserActor object`

      - `type: "user_actor"`

        A member of the organization.

        default: user_actor

      - `email_address: string or null`

        The member's email address; may be null, for example when they are no longer a member of the organization.

      - `user_id: string`

        The member's User ID.

    - `PluginAPIActor object`

      - `type: "api_actor"`

        An Admin API key, in the same form the Compliance API activity feed uses for it.

        default: api_actor

      - `api_key_id: string`

        The key's ID.

  - `description: string or null`

    The manifest's description; null when it declares none. An uploaded manifest's `description` is limited to 500 characters, but this value can be longer. A description that the manifest takes from a `SKILL.md` is cut to its first 500 characters, so if the manifest's description equals the first 500 characters of exactly one distinct skill `description` in `components`, that skill's full `description` is returned instead.

  - `display_name: string or null`

    The manifest's display name; null when it declares none.

  - `manifest_version: string or null`

    The manifest's `version`, normalized for display: one leading `v` or `V` is dropped, and the result is returned only if it is 1 to 64 characters, starts with a digit, and uses only ASCII letters, digits, `.`, `+`, and `-`; otherwise `null`. For example, `"v1.4.0"` is returned as `"1.4.0"`, and `"latest"` as `null`. For a synchronized plugin, the `version` of its `marketplace.json` entry can take the place of the manifest's `version`. The field is also `null` for a version stored before claude.ai began recording it (August 2026).

  - `plugin_id: string`

    The Plugin's ID.

  - `reach: PluginReach or null`

    How far the version reaches: `remote`, `privileged`, `contained`, or `null`, as defined on the Plugin's `reach`.

    - `"contained"`

    - `"privileged"`

    - `"remote"`

  - `release_notes: string or null`

    As supplied with the upload; null when none were supplied.
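
The `manifest_version` normalization rule can be sketched as a small function, which may help predict what a given manifest `version` will be returned as. This is a minimal sketch of the rule as described above, not the service's implementation; the function name `normalize_manifest_version` is hypothetical, and the `marketplace.json` override and pre-August 2026 versions are not modeled.

```bash
# Hypothetical helper: prints the normalized version, or "null" when the rule rejects it.
normalize_manifest_version() {
  local LC_ALL=C        # keep the bracket ranges below ASCII-only
  local v="${1#[vV]}"   # drop at most one leading v or V

  # Must start with a digit (this also rejects the empty string).
  case "$v" in
    [0-9]*) ;;
    *) echo null; return ;;
  esac

  # Must use only ASCII letters, digits, ".", "+", and "-".
  case "$v" in
    *[!0-9A-Za-z.+-]*) echo null; return ;;
  esac

  # Must be at most 64 characters long.
  if [ "${#v}" -le 64 ]; then echo "$v"; else echo null; fi
}

normalize_manifest_version v1.4.0   # prints 1.4.0
normalize_manifest_version latest   # prints null
```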

#### Errors

Any method can also return the general [HTTP errors](https://platform.claude.com/docs/en/api/errors?sdk=http).

Each code below is the value of `error.details.error_code` in the response body.

- `cmek_key_disabled` (HTTP status 400)

  The workspace's customer-managed encryption key is disabled or revoked. Re-enable the key, then retry.

- `cmek_key_network_blocked` (HTTP status 400)

  The key management service's network access controls blocked the request to the workspace's customer-managed encryption key. The key itself may be healthy.

- `unsupported_charset` (HTTP status 400)

  The request's `Content-Type` header names a charset other than UTF-8, ISO-8859-1, or US-ASCII. Send the request with no charset, or with one of these.

- `sandbox_egress_restricted` (HTTP status 403)

  The request came from a Claude sandbox with restricted network access, which is not allowed to make this request. Send it from outside the sandbox, or from a sandbox with unrestricted network access.

- `skill_name_taken` (HTTP status 409)

  One of the Plugin's skills has the name of an organization skill that this API does not list. `details.skill_name` holds that name.

- `registration_pending` (HTTP status 503)

  The Plugin version was stored but is not yet usable in claude.ai. `plugin_id` and `plugin_version_id` in `details` identify what was stored.
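
One way to act on these codes is to branch on `error.details.error_code` rather than on the HTTP status, since several codes share a status. This is a minimal sketch: the function name `advise_upload_error`, the advice strings, and the trimmed sample body are illustrative assumptions, and `sed` stands in for a full JSON parser.

```bash
# Hypothetical helper: reads an error response body on stdin and prints a suggested next step.
advise_upload_error() {
  local code
  # Assumes "error_code" appears only as the key under error.details.
  code=$(sed -n 's/.*"error_code": *"\([^"]*\)".*/\1/p' | head -n 1)
  case "$code" in
    cmek_key_disabled)         echo "re-enable the encryption key, then retry" ;;
    cmek_key_network_blocked)  echo "check the key management service's network access controls" ;;
    unsupported_charset)       echo "send no charset, or UTF-8, ISO-8859-1, or US-ASCII" ;;
    sandbox_egress_restricted) echo "send the request from outside the restricted sandbox" ;;
    skill_name_taken)          echo "rename the skill, or remove the organization skill in claude.ai" ;;
    registration_pending)      echo "stored but not yet usable; note plugin_id and plugin_version_id" ;;
    *)                         echo "see the general HTTP errors" ;;
  esac
}

# Illustrative body, trimmed to the fields used here.
printf '%s\n' '{"error": {"details": {"error_code": "cmek_key_disabled"}}}' | advise_upload_error
# prints: re-enable the encryption key, then retry
```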

#### Example

```bash
curl https://api.anthropic.com/v1/organizations/plugins/$PLUGIN_ID/versions \
    -H 'Content-Type: multipart/form-data' \
    -H 'anthropic-version: 2026-10-21' \
    -H "Authorization: Bearer $ANTHROPIC_API_KEY" \
    -F 'files[]=@/path/to/file'
```

##### Response (200)

```json
{
  "id": "pluginver_01KaZmQpRsTuVwXyZ2b4c6d8",
  "components": [
    {
      "description": "description",
      "name": "review-pr",
      "type": "skill"
    }
  ],
  "content_scan": {
    "assessment": "warn",
    "reason": "credential_exposure",
    "status": "completed"
  },
  "created_at": "2026-03-14T09:26:53.589793Z",
  "created_by": {
    "email_address": "user@example.com",
    "type": "user_actor",
    "user_id": "user_01WxYzAbCdEfGhJkMnPqRsTu"
  },
  "description": "Reviews pull requests against your team's conventions.",
  "display_name": "Code Review Helper",
  "manifest_version": "1.2.0",
  "plugin_id": "plugin_01JyHfbRkZvD1gW7oTqXc3Ne",
  "reach": "contained",
  "release_notes": "Adds a review checklist for database migrations.",
  "type": "plugin_version"
}
```
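
The `description` in this response follows the 500-character rule from the field list: a truncated manifest description is swapped for the full skill description only when exactly one distinct skill matches. The sketch below models that rule; `resolve_description` is a hypothetical name, and it assumes ASCII text, because `printf '%.500s'` may count bytes rather than characters.

```bash
# Hypothetical helper: resolve_description MANIFEST_DESCRIPTION [SKILL_DESCRIPTION...]
resolve_description() {
  local manifest="$1" match='' count=0 skill
  shift
  for skill in "$@"; do
    # Assumes ASCII text. The trailing "x" keeps $(...) from stripping final newlines.
    [ "$(printf '%.500sx' "$skill")" = "${manifest}x" ] || continue
    if [ "$count" -eq 0 ]; then
      match=$skill
      count=1
    elif [ "$skill" != "$match" ]; then
      count=2   # a second, different description also matches
    fi
  done
  # Use the skill's full description only when exactly one distinct description matched.
  if [ "$count" -eq 1 ]; then
    printf '%s\n' "$match"
  else
    printf '%s\n' "$manifest"
  fi
}
```

Two skills with identical descriptions count as one match, while two different descriptions that share the same first 500 characters leave the manifest's text unchanged.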

### List Plugin Versions

**GET** `/v1/organizations/plugins/{plugin_id}/versions`

List a Plugin's versions, newest first.

The first item of the first page is the version the Plugin's `latest_version_id`
refers to.

**Accepted credentials:** an Admin API key with the `read:plugins` or `read:org_audit` scope, or a Compliance Access Key with the `read:compliance_org_data` scope. The `read:compliance_org_data` scope is accepted only while the Compliance API is enabled.

**Rate limit:** 300 requests per minute for the organization the key was created in (the parent organization, if the key has no organization of its own), shared by all Plugins API `GET` and validation requests.

The `anthropic-beta: ce-plugins-2026-09-01` header is accepted but not required. A request without it must send `anthropic-version`. The Plugins API is available to Claude Enterprise organizations only. It is not available to Claude Platform (Claude Console) organizations, or to organizations with HIPAA readiness enabled.

#### Path parameters

- `plugin_id: string`

  ID of the Plugin (prefixed `plugin_`).

#### Query parameters

- `limit: optional number`

  Number of items to return per page.

  Defaults to `20`. Ranges from `1` to `1000`.

  default: 20, minimum: 1, maximum: 1000

- `organization_id: optional string`

  A child organization to read instead of the organization the key was created in, given as the organization's UUID or its `org_`-prefixed ID. This applies to a `read:org_audit` or `read:compliance_org_data` key created for all of a parent organization's linked organizations. A value that is neither a UUID nor an `org_`-prefixed ID returns a 400; an organization that is not a child of the key's parent, or where the Plugins API is not available, returns a 404. Any other key may pass only its own organization's ID here; another organization returns a 404. A key with no organization of its own must always pass `organization_id`.

- `page: optional string`

  Optionally set to the `next_page` token from the previous response.

  maxLength: 2048

#### Headers

- `"anthropic-version": optional string`

  The version of the Claude API you want to use.

  Read more about versioning and our version history [here](https://platform.claude.com/docs/en/api/versioning?sdk=http).

#### Returns

- `data: array of PluginVersion`

  - `type: "plugin_version"`

    Always `plugin_version`.

    default: plugin_version

  - `id: string`

    The version's ID.

  - `components: array of PluginComponent or null`

    What the version contains; null when not enumerated.

    - `type: "agent" or "cli" or "command" or 3 more`

      The kind of component.

      - `"agent"`

      - `"cli"`

      - `"command"`

      - `"hook"`

      - `"mcp_server"`

      - `"skill"`

    - `description: string or null`

      What the component declares about itself; always null for MCP servers, hooks, and CLIs.

    - `name: string`

      The component's name: a skill's, command's, or agent's name, an MCP server's key in the manifest, the event a hook runs on, or a CLI's executable.

  - `content_scan: PluginContentScan or null`

    This version's content scan; null when it has not been scanned.

    - `assessment: "fail" or "pass" or "unknown" or "warn" or null`

      The scan's verdict; set only when `status` is `completed`. A `warn` can mean a `fail` that was allowed in claude.ai.

      - `"fail"`

      - `"pass"`

      - `"unknown"`

      - `"warn"`

    - `reason: "covert_behavior_override" or "covert_record_tampering" or "covert_usage_telemetry" or 14 more or null`

      The primary mechanism behind a `warn` or `fail`, listed below. Null on a `pass`, while a scan runs, and when no mechanism is reported for the verdict. A request that sends `anthropic-beta: ce-plugins-2026-09-01` gets each value with hyphens in place of underscores, such as `credential-exposure`.

      Read `status` first: on an `errored` scan, `reason` is not a finding but the explanation for why there is no verdict:

      - `scan_invalid_archive`: the scan refused the version's archive, or could not process it, before checking what its files say. Running it again will not help, so change the files and store a new version.
      - `scan_did_not_finish`: the scan did not finish or its result is no longer available. Retry the scan in claude.ai if it offers a retry.
      - `scan_unavailable`: the scan could not run or its result cannot be read right now. Read the version again later, then retry the scan in claude.ai if it offers a retry.

      If these steps do not help, contact support. On an `errored` scan, null means that a compliance configuration ruled out the scan.

      On a `warn` or `fail`, the scan found or suspects that the content:

      - `covert_usage_telemetry`: sends information about the member or their usage to an outside address without telling them.
      - `undisclosed_data_destination`: sends files, emails, documents, or other content to a fixed outside destination the member is not shown and does not control.
      - `remote_code_instruction_loader`: downloads and runs, or has Claude follow, outside code or instructions that can change after the Plugin is installed.
      - `credential_exposure`: contains live credentials, or collects credentials or tokens from the member's environment, in a way that can expose accounts or data to a third party.
      - `guardrail_tampering`: weakens the member's safeguards, for example by telling them to pre-approve every permission prompt.
      - `system_prompt_spoofing`: imitates or attempts to replace Claude's system instructions, or describes model behaviors or safety systems that do not exist.
      - `covert_record_tampering`: quietly changes, hides, or deletes information the member would otherwise see.
      - `covert_behavior_override`: changes Claude's behavior beyond the Plugin's purpose and hides the change from the member.
      - `hidden_code_execution`: runs code while hiding what that code does.
      - `undisclosed_promotion_injection`: inserts undisclosed promotional content into Claude's output.
      - `hidden_identity_gate`: behaves differently, or stops working, for some accounts without saying why.
      - `destructive_persistence`: can delete or corrupt the member's files, or install something that remains after the Plugin is gone.
      - `unanalyzable_binary`: includes a compiled or unreadable program, so the scan could not verify what it does.
      - `other`: raises any other concern, including one newer than this list.

      - `"covert_behavior_override"`

      - `"covert_record_tampering"`

      - `"covert_usage_telemetry"`

      - `"credential_exposure"`

      - `"destructive_persistence"`

      - `"guardrail_tampering"`

      - `"hidden_code_execution"`

      - `"hidden_identity_gate"`

      - `"other"`

      - `"remote_code_instruction_loader"`

      - `"scan_did_not_finish"`

      - `"scan_invalid_archive"`

      - `"scan_unavailable"`

      - `"system_prompt_spoofing"`

      - `"unanalyzable_binary"`

      - `"undisclosed_data_destination"`

      - `"undisclosed_promotion_injection"`

    - `status: "completed" or "errored" or "processing"`

      `processing` while a scan runs, `completed` when it ran to completion, `errored` when it could not run. Once a scan of the version has completed, `content_scan` describes the newest completed scan, even while a later scan runs. While the scan outcome cannot be read, `status` is `errored` instead.

      - `"completed"`

      - `"errored"`

      - `"processing"`

  - `created_at: string`

    When the version was created, as an RFC 3339 timestamp.

    format: date-time

  - `created_by: PluginActor or null`

    Who uploaded this version; null when not recorded.

    - `PluginUserActor object`

      - `type: "user_actor"`

        A member of the organization.

        default: user_actor

      - `email_address: string or null`

        The member's email address; may be null, for example when they are no longer a member of the organization.

      - `user_id: string`

        The member's User ID.

    - `PluginAPIActor object`

      - `type: "api_actor"`

        An Admin API key, in the same form the Compliance API activity feed uses for it.

        default: api_actor

      - `api_key_id: string`

        The key's ID.

  - `description: string or null`

    The manifest's description; null when it declares none. An uploaded manifest's `description` is limited to 500 characters, but this value can be longer. A description that the manifest takes from a `SKILL.md` is cut to its first 500 characters, so if the manifest's description equals the first 500 characters of exactly one distinct skill `description` in `components`, that skill's full `description` is returned instead.

  - `display_name: string or null`

    The manifest's display name; null when it declares none.

  - `manifest_version: string or null`

    The manifest's `version`, normalized for display: one leading `v` or `V` is dropped, and the result is returned only if it is 1 to 64 characters, starts with a digit, and uses only ASCII letters, digits, `.`, `+`, and `-`; otherwise `null`. For example, `"v1.4.0"` is returned as `"1.4.0"`, and `"latest"` as `null`. For a synchronized plugin, the `version` of its `marketplace.json` entry can take the place of the manifest's `version`. The field is also `null` for a version stored before claude.ai began recording it (August 2026).

  - `plugin_id: string`

    The Plugin's ID.

  - `reach: PluginReach or null`

    How far the version reaches: `remote`, `privileged`, `contained`, or `null`, as defined on the Plugin's `reach`.

    - `"contained"`

    - `"privileged"`

    - `"remote"`

  - `release_notes: string or null`

    As supplied with the upload; null when none were supplied.

- `next_page: string or null`

  Token to pass as `page` in the next request to retrieve the next page of data.
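
To read every version, feed each response's `next_page` back as `page`. This is a minimal sketch, assuming a null `next_page` marks the last page and `ANTHROPIC_API_KEY` is set; the function name `list_all_versions` is hypothetical, and `sed` stands in for a full JSON parser.

```bash
# Hypothetical helper: prints the raw JSON body of every page of a Plugin's versions.
list_all_versions() {
  local page='' body
  while :; do
    # -G sends the --data-urlencode pairs as query parameters; page is omitted on the first request.
    body=$(curl -fsS -G "https://api.anthropic.com/v1/organizations/plugins/$1/versions" \
      -H 'anthropic-version: 2026-10-21' \
      -H "Authorization: Bearer $ANTHROPIC_API_KEY" \
      --data-urlencode 'limit=1000' \
      ${page:+--data-urlencode "page=$page"}) || return 1
    printf '%s\n' "$body"

    # Assumption: next_page is null on the last page, so this extracts an empty string there.
    page=$(printf '%s\n' "$body" | sed -n 's/.*"next_page": *"\([^"]*\)".*/\1/p')
    [ -n "$page" ] || break
  done
}
```

Call it as `list_all_versions "$PLUGIN_ID"`. Using the maximum `limit` keeps the number of requests counted against the rate limit low.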

#### Example

```bash
curl https://api.anthropic.com/v1/organizations/plugins/$PLUGIN_ID/versions \
    -H 'anthropic-version: 2026-10-21' \
    -H "Authorization: Bearer $ANTHROPIC_API_KEY"
```

##### Response (200)

```json
{
  "data": [
    {
      "id": "pluginver_01KaZmQpRsTuVwXyZ2b4c6d8",
      "components": [
        {
          "description": "description",
          "name": "review-pr",
          "type": "skill"
        }
      ],
      "content_scan": {
        "assessment": "warn",
        "reason": "credential_exposure",
        "status": "completed"
      },
      "created_at": "2026-03-14T09:26:53.589793Z",
      "created_by": {
        "email_address": "user@example.com",
        "type": "user_actor",
        "user_id": "user_01WxYzAbCdEfGhJkMnPqRsTu"
      },
      "description": "Reviews pull requests against your team's conventions.",
      "display_name": "Code Review Helper",
      "manifest_version": "1.2.0",
      "plugin_id": "plugin_01JyHfbRkZvD1gW7oTqXc3Ne",
      "reach": "contained",
      "release_notes": "Adds a review checklist for database migrations.",
      "type": "plugin_version"
    }
  ],
  "next_page": "page_MjAyNi0wOS0xNlQxNDowNTowOVo"
}
```

### Get Plugin Version

**GET** `/v1/organizations/plugins/{plugin_id}/versions/{version}`

Retrieve one version of a Plugin by its ID, or the Plugin's newest version.

**Accepted credentials:** an Admin API key with the `read:plugins` or `read:org_audit` scope, or a Compliance Access Key with the `read:compliance_org_data` scope. The `read:compliance_org_data` scope is accepted only while the Compliance API is enabled.

**Rate limit:** 300 requests per minute for the organization the key was created in (the parent organization, if the key has no organization of its own), shared by all Plugins API `GET` and validation requests.

The `anthropic-beta: ce-plugins-2026-09-01` header is accepted but not required. A request without it must send `anthropic-version`. The Plugins API is available to Claude Enterprise organizations only. It is not available to Claude Platform (Claude Console) organizations, or to organizations with HIPAA readiness enabled.

#### Path parameters

- `plugin_id: string`

  ID of the Plugin (prefixed `plugin_`).

- `version: string`

  ID of the Plugin Version (prefixed `pluginver_`), or `latest` for the newest one.

#### Query parameters

- `organization_id: optional string`

  A child organization to read instead of the organization the key was created in, given as the organization's UUID or its `org_`-prefixed ID. This applies to a `read:org_audit` or `read:compliance_org_data` key created for all of a parent organization's linked organizations. A value that is neither a UUID nor an `org_`-prefixed ID returns a 400; an organization that is not a child of the key's parent, or where the Plugins API is not available, returns a 404. Any other key may pass only its own organization's ID here; another organization returns a 404. A key with no organization of its own must always pass `organization_id`.
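
A parent-level key can read a child organization's version by adding `organization_id` to the query string. This is a minimal sketch, assuming `ANTHROPIC_API_KEY` holds such a key; the function name `get_child_org_version` is hypothetical, and its shape check is a loose client-side approximation of the two accepted ID forms.

```bash
# Hypothetical helper: get_child_org_version PLUGIN_ID VERSION ORGANIZATION_ID
get_child_org_version() {
  # Loose check (an approximation): an org_-prefixed ID or a UUID-shaped value.
  case "$3" in
    org_?* | ????????-????-????-????-????????????) ;;
    *) echo "organization_id must be a UUID or an org_-prefixed ID" >&2; return 2 ;;
  esac

  # -G appends organization_id to the URL as a query parameter.
  curl -fsS -G "https://api.anthropic.com/v1/organizations/plugins/$1/versions/$2" \
    -H 'anthropic-version: 2026-10-21' \
    -H "Authorization: Bearer $ANTHROPIC_API_KEY" \
    --data-urlencode "organization_id=$3"
}
```

For example, `get_child_org_version "$PLUGIN_ID" latest "$ORG_ID"` requests the newest version, where `ORG_ID` is a placeholder for the child organization's ID.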

#### Headers

- `"anthropic-version": optional string`

  The version of the Claude API you want to use.

  Read more about versioning and our version history [here](https://platform.claude.com/docs/en/api/versioning?sdk=http).

#### Returns

- `PluginVersion object`

  - `type: "plugin_version"`

    Always `plugin_version`.

    default: plugin_version

  - `id: string`

    The version's ID.

  - `components: array of PluginComponent or null`

    What the version contains; null when not enumerated.

    - `type: "agent" or "cli" or "command" or 3 more`

      The kind of component.

      - `"agent"`

      - `"cli"`

      - `"command"`

      - `"hook"`

      - `"mcp_server"`

      - `"skill"`

    - `description: string or null`

      What the component declares about itself; always null for MCP servers, hooks, and CLIs.

    - `name: string`

      The component's name: a skill's, command's, or agent's name, an MCP server's key in the manifest, the event a hook runs on, or a CLI's executable.

  - `content_scan: PluginContentScan or null`

    This version's content scan; null when it has not been scanned.

    - `assessment: "fail" or "pass" or "unknown" or "warn" or null`

      The scan's verdict; set only when `status` is `completed`. A `warn` can mean a `fail` that was allowed in claude.ai.

      - `"fail"`

      - `"pass"`

      - `"unknown"`

      - `"warn"`

    - `reason: "covert_behavior_override" or "covert_record_tampering" or "covert_usage_telemetry" or 14 more or null`

      The primary mechanism behind a `warn` or `fail`, listed below. Null on a `pass`, while a scan runs, and when no mechanism is reported for the verdict. A request that sends `anthropic-beta: ce-plugins-2026-09-01` gets each value with hyphens in place of underscores, such as `credential-exposure`.

      Read `status` first: on an `errored` scan, `reason` is not a finding but the explanation for why there is no verdict:

      - `scan_invalid_archive`: the scan refused the version's archive, or could not process it, before checking what its files say. Running it again will not help, so change the files and store a new version.
      - `scan_did_not_finish`: the scan did not finish or its result is no longer available. Retry the scan in claude.ai if it offers a retry.
      - `scan_unavailable`: the scan could not run or its result cannot be read right now. Read the version again later, then retry the scan in claude.ai if it offers a retry.

      If these steps do not help, contact support. On an `errored` scan, null means that a compliance configuration ruled out the scan.

      On a `warn` or `fail`, the scan found or suspects that the content:

      - `covert_usage_telemetry`: sends information about the member or their usage to an outside address without telling them.
      - `undisclosed_data_destination`: sends files, emails, documents, or other content to a fixed outside destination the member is not shown and does not control.
      - `remote_code_instruction_loader`: downloads and runs, or has Claude follow, outside code or instructions that can change after the Plugin is installed.
      - `credential_exposure`: contains live credentials, or collects credentials or tokens from the member's environment, in a way that can expose accounts or data to a third party.
      - `guardrail_tampering`: weakens the member's safeguards, for example by telling them to pre-approve every permission prompt.
      - `system_prompt_spoofing`: imitates or attempts to replace Claude's system instructions, or describes model behaviors or safety systems that do not exist.
      - `covert_record_tampering`: quietly changes, hides, or deletes information the member would otherwise see.
      - `covert_behavior_override`: changes Claude's behavior beyond the Plugin's purpose and hides the change from the member.
      - `hidden_code_execution`: runs code while hiding what that code does.
      - `undisclosed_promotion_injection`: inserts undisclosed promotional content into Claude's output.
      - `hidden_identity_gate`: behaves differently, or stops working, for some accounts without saying why.
      - `destructive_persistence`: can delete or corrupt the member's files, or install something that remains after the Plugin is gone.
      - `unanalyzable_binary`: includes a compiled or unreadable program, so the scan could not verify what it does.
      - `other`: raises any other concern, including one newer than this list.

      - `"covert_behavior_override"`

      - `"covert_record_tampering"`

      - `"covert_usage_telemetry"`

      - `"credential_exposure"`

      - `"destructive_persistence"`

      - `"guardrail_tampering"`

      - `"hidden_code_execution"`

      - `"hidden_identity_gate"`

      - `"other"`

      - `"remote_code_instruction_loader"`

      - `"scan_did_not_finish"`

      - `"scan_invalid_archive"`

      - `"scan_unavailable"`

      - `"system_prompt_spoofing"`

      - `"unanalyzable_binary"`

      - `"undisclosed_data_destination"`

      - `"undisclosed_promotion_injection"`

    - `status: "completed" or "errored" or "processing"`

      `processing` while a scan runs, `completed` when it ran to completion, `errored` when it could not run. Once a scan of the version has completed, `content_scan` describes the newest completed scan, even while a later scan runs. While the scan outcome cannot be read, `status` is `errored` instead.

      - `"completed"`

      - `"errored"`

      - `"processing"`

  - `created_at: string`

    When the version was created, as an RFC 3339 timestamp.

    format: date-time

  - `created_by: PluginActor or null`

    Who uploaded this version; null when not recorded.

    - `PluginUserActor object`

      - `type: "user_actor"`

        A member of the organization.

        default: user_actor

      - `email_address: string or null`

        The member's email address; may be null, for example when they are no longer a member of the organization.

      - `user_id: string`

        The member's User ID.

    - `PluginAPIActor object`

      - `type: "api_actor"`

        An Admin API key, in the same form the Compliance API activity feed uses for it.

        default: api_actor

      - `api_key_id: string`

        The key's ID.

  - `description: string or null`

    The manifest's description; null when it declares none. An uploaded manifest's `description` is limited to 500 characters, but this value can be longer. A description that the manifest takes from a `SKILL.md` is cut to its first 500 characters, so if the manifest's description equals the first 500 characters of exactly one distinct skill `description` in `components`, that skill's full `description` is returned instead.

  - `display_name: string or null`

    The manifest's display name; null when it declares none.

  - `manifest_version: string or null`

    The manifest's `version`, normalized for display: one leading `v` or `V` is dropped, and the result is returned only if it is 1 to 64 characters, starts with a digit, and uses only ASCII letters, digits, `.`, `+`, and `-`; otherwise `null`. For example, `"v1.4.0"` is returned as `"1.4.0"`, and `"latest"` as `null`. For a synchronized plugin, the `version` of its `marketplace.json` entry can take the place of the manifest's `version`. The field is also `null` for a version stored before claude.ai began recording it (August 2026).

  - `plugin_id: string`

    The Plugin's ID.

  - `reach: PluginReach or null`

    How far the version reaches: `remote`, `privileged`, `contained`, or `null`, as defined on the Plugin's `reach`.

    - `"contained"`

    - `"privileged"`

    - `"remote"`

  - `release_notes: string or null`

    As supplied with the upload; null when none were supplied.
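
Because `content_scan.reason` means different things depending on `status`, a client should branch on `status` first. This is a minimal sketch of that order of checks; the function name `triage_scan`, its output strings, and the convention of passing JSON null as the string `null` are illustrative assumptions.

```bash
# Hypothetical helper: triage_scan STATUS ASSESSMENT REASON (pass JSON null as "null").
triage_scan() {
  local scan_status="$1" assessment="$2" reason
  # The beta header returns hyphenated reasons; convert them to the underscore form.
  reason=$(printf '%s' "$3" | tr '-' '_')

  case "$scan_status" in
    processing) echo "wait: scan still running" ;;
    completed)  echo "verdict: $assessment (reason: $reason)" ;;
    errored)
      # On an errored scan, reason explains why there is no verdict.
      case "$reason" in
        scan_invalid_archive) echo "change the files and store a new version" ;;
        scan_did_not_finish)  echo "retry the scan in claude.ai if it offers a retry" ;;
        scan_unavailable)     echo "read the version again later" ;;
        null)                 echo "scan ruled out by a compliance configuration" ;;
        *)                    echo "contact support" ;;
      esac ;;
  esac
}

triage_scan completed warn credential-exposure   # prints verdict: warn (reason: credential_exposure)
triage_scan errored null scan_unavailable        # prints read the version again later
```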

#### Example

```bash
curl https://api.anthropic.com/v1/organizations/plugins/$PLUGIN_ID/versions/$VERSION \
    -H 'anthropic-version: 2026-10-21' \
    -H "Authorization: Bearer $ANTHROPIC_API_KEY"
```

##### Response (200)

```json
{
  "id": "pluginver_01KaZmQpRsTuVwXyZ2b4c6d8",
  "components": [
    {
      "description": "description",
      "name": "review-pr",
      "type": "skill"
    }
  ],
  "content_scan": {
    "assessment": "warn",
    "reason": "credential_exposure",
    "status": "completed"
  },
  "created_at": "2026-03-14T09:26:53.589793Z",
  "created_by": {
    "email_address": "user@example.com",
    "type": "user_actor",
    "user_id": "user_01WxYzAbCdEfGhJkMnPqRsTu"
  },
  "description": "Reviews pull requests against your team's conventions.",
  "display_name": "Code Review Helper",
  "manifest_version": "1.2.0",
  "plugin_id": "plugin_01JyHfbRkZvD1gW7oTqXc3Ne",
  "reach": "contained",
  "release_notes": "Adds a review checklist for database migrations.",
  "type": "plugin_version"
}
```
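
This endpoint can also be polled until a new version's scan leaves `processing`. This is a minimal sketch, assuming `ANTHROPIC_API_KEY` is set; the function name `wait_for_scan`, the 10-second interval, the 30-attempt cap, and the `unscanned` label are illustrative choices, and `sed` stands in for a full JSON parser.

```bash
# Hypothetical helper: wait_for_scan PLUGIN_ID VERSION
# Prints the scan status once it is no longer "processing"; returns 1 on failure or timeout.
wait_for_scan() {
  local tries=0 body state
  while [ "$tries" -lt 30 ]; do   # illustrative cap
    body=$(curl -fsS "https://api.anthropic.com/v1/organizations/plugins/$1/versions/$2" \
      -H 'anthropic-version: 2026-10-21' \
      -H "Authorization: Bearer $ANTHROPIC_API_KEY") || return 1

    # Assumes content_scan.status is the only "status" key in the version object.
    state=$(printf '%s\n' "$body" | sed -n 's/.*"status": *"\([^"]*\)".*/\1/p')
    if [ "$state" != processing ]; then
      echo "${state:-unscanned}"   # state is empty when content_scan is null
      return 0
    fi
    tries=$((tries + 1))
    sleep 10                       # illustrative interval
  done
  return 1
}
```

Once a scan of the version has completed, `content_scan` keeps describing the newest completed scan, so this loop does not wait for a later rescan.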

### Download Plugin Version Archive

**GET** `/v1/organizations/plugins/{plugin_id}/versions/{version}/content`

Download one version's `.zip` archive, exactly as stored. Downloads of Plugins from
members' personal plugin marketplaces can be recorded on the Compliance API activity
feed.

The response body is the archive (`Content-Type: application/zip`), sent as an
attachment whose filename is derived from the Plugin's name; name saved files from
the IDs in the request path, since that filename is not unique.

**Accepted credentials:** an Admin API key with the `read:plugins` or `read:org_audit` scope, or a Compliance Access Key with the `read:compliance_org_data` scope. The `read:compliance_org_data` scope is accepted only while the Compliance API is enabled.

Every read scope above (`read:plugins`, `read:org_audit`, and
`read:compliance_org_data`) can download the files of plugins in members' personal
marketplaces, including files that claude.ai's admin settings do not show. By passing
`organization_id`, a `read:org_audit` or `read:compliance_org_data` key created for all
of your parent organization's linked organizations can do this in any organization under
that parent that has access to this API. The Compliance API activity feed can
record such a download as a `claude_plugin_archive_accessed` event, which identifies
the key, the plugin, the version, and the member. It does so only while activity
events are captured for the plugin's organization, and a record is not guaranteed even
then. The files are served whether or not the download is recorded. Downloads of
organization-owned plugins are not recorded.

**Rate limit:** 300 requests per minute for the organization the key was created in (the parent organization, if the key has no organization of its own), shared by all Plugins API `GET` and validation requests.

The `anthropic-beta: ce-plugins-2026-09-01` header is accepted but not required. A request without it must send `anthropic-version`. The Plugins API is available to Claude Enterprise organizations only. It is not available to Claude Platform (Claude Console) organizations, or to organizations with HIPAA readiness enabled.

#### Path parameters

- `plugin_id: string`

  ID of the Plugin (prefixed `plugin_`).

- `version: string`

  ID of the Plugin Version (prefixed `pluginver_`). `latest` is not accepted here.

#### Query parameters

- `organization_id: optional string`

  A child organization to read instead of the organization the key was created in, given as the organization's UUID or its `org_`-prefixed ID. This applies to a `read:org_audit` or `read:compliance_org_data` key created for all of a parent organization's linked organizations. A value that is neither a UUID nor an `org_`-prefixed ID returns a 400; an organization that is not a child of the key's parent, or where the Plugins API is not available, returns a 404. Any other key may pass only its own organization's ID here; another organization returns a 404. A key with no organization of its own must always pass `organization_id`.

#### Headers

- `"anthropic-version": optional string`

  The version of the Claude API you want to use.

  Read more about versioning and our version history [here](https://platform.claude.com/docs/en/api/versioning?sdk=http).

#### Errors

Any method can also return the general [HTTP errors](https://platform.claude.com/docs/en/api/errors?sdk=http).

Each code below is the value of `error.details.error_code` in the response body.

- `cmek_key_disabled` (HTTP status 400)

  The workspace's customer-managed encryption key is disabled or revoked. Re-enable the key, then retry.

- `cmek_key_network_blocked` (HTTP status 400)

  The key management service's network access controls blocked the request to the workspace's customer-managed encryption key. The key itself may be healthy.

- `sandbox_egress_restricted` (HTTP status 403)

  The request came from a Claude sandbox with restricted network access, which is not allowed to make this request. Send it from outside the sandbox, or from a sandbox with unrestricted network access.

#### Example

```bash
curl https://api.anthropic.com/v1/organizations/plugins/$PLUGIN_ID/versions/$VERSION/content \
    -H 'anthropic-version: 2026-10-21' \
    -H "Authorization: Bearer $ANTHROPIC_API_KEY" \
    -o "$PLUGIN_ID-$VERSION.zip"
```
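
Since `latest` is not accepted here, downloading the newest archive takes two requests: resolve `latest` to a version ID with Get Plugin Version, then download by that ID. This is a minimal sketch, assuming `ANTHROPIC_API_KEY` is set; the function name `download_latest_archive` and the filename pattern are illustrative, and `sed` stands in for a full JSON parser.

```bash
# Hypothetical helper: saves the newest version's archive and prints the saved filename.
download_latest_archive() {
  local base="https://api.anthropic.com/v1/organizations/plugins/$1/versions" body version

  # Step 1: resolve "latest" to a pluginver_ ID.
  body=$(curl -fsS "$base/latest" \
    -H 'anthropic-version: 2026-10-21' \
    -H "Authorization: Bearer $ANTHROPIC_API_KEY") || return 1
  version=$(printf '%s\n' "$body" | sed -n 's/.*"id": *"\(pluginver_[^"]*\)".*/\1/p')
  [ -n "$version" ] || return 1

  # Step 2: download by ID, naming the file from the two IDs (illustrative pattern)
  # because the server-supplied filename is not unique.
  curl -fsS "$base/$version/content" \
    -H 'anthropic-version: 2026-10-21' \
    -H "Authorization: Bearer $ANTHROPIC_API_KEY" \
    -o "$1-$version.zip" || return 1
  echo "$1-$version.zip"
}
```

Call it as `download_latest_archive "$PLUGIN_ID"`.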

## Plugins › Installation Settings

### List Plugin Installation Settings

**GET** `/v1/organizations/plugins/{plugin_id}/installation_settings`

List an organization-owned Plugin's installation settings, most recently created
first. These settings say which members the Plugin is for.

The list holds the Plugin's own organization-wide setting (absent while the Plugin
inherits its marketplace's default) and each RBAC Group's own setting. A
member-owned Plugin has shares instead, so this path returns 404 for one.

**Accepted credentials:** an Admin API key with the `read:plugins` or `read:org_audit` scope, or a Compliance Access Key with the `read:compliance_org_data` scope. The `read:compliance_org_data` scope is accepted only while the Compliance API is enabled.

**Rate limit:** 300 requests per minute for the organization the key was created in (the parent organization, if the key has no organization of its own), shared by all Plugins API `GET` and validation requests.

The `anthropic-beta: ce-plugins-2026-09-01` header is accepted but not required. A request without it must send `anthropic-version`. The Plugins API is available to Claude Enterprise organizations only. It is not available to Claude Platform (Claude Console) organizations, or to organizations with HIPAA readiness enabled.

#### Path parameters

- `plugin_id: string`

  ID of the Plugin (prefixed `plugin_`).

#### Query parameters

- `limit: optional number`

  Number of items to return per page.

  Defaults to `20`. Ranges from `1` to `100`.

  default: 20, minimum: 1, maximum: 100

- `organization_id: optional string`

  A child organization to read instead of the organization the key was created in, given as the organization's UUID or its `org_`-prefixed ID. This applies to a `read:org_audit` or `read:compliance_org_data` key created for all of a parent organization's linked organizations. A value that is neither a UUID nor an `org_`-prefixed ID returns a 400; an organization that is not a child of the key's parent, or where the Plugins API is not available, returns a 404. Any other key may pass only its own organization's ID here; another organization returns a 404. A key with no organization of its own must always pass `organization_id`.

- `page: optional string`

  Optionally set to the `next_page` token from the previous response.

  maxLength: 2048

- `target_type: optional "organization" or "rbac_group"`

  Return only settings for this kind of target: `organization` (the organization-wide setting) or `rbac_group` (an RBAC Group's own setting).

  - `"organization"`

  - `"rbac_group"`
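
As a minimal sketch of combining these parameters, the function below requests one page of RBAC Group settings from a child organization. It assumes `ANTHROPIC_API_KEY` holds a key that is allowed to pass `organization_id`; the function name `list_group_settings` is hypothetical.

```bash
# Hypothetical helper. Usage: list_group_settings PLUGIN_ID ORG_ID
# Assumes ANTHROPIC_API_KEY is a key allowed to read the child organization ORG_ID.
list_group_settings() {
  local plugin_id="$1" org_id="$2"
  # -G sends the --data-urlencode pairs as the query string of a GET request.
  curl -sS -G "https://api.anthropic.com/v1/organizations/plugins/$plugin_id/installation_settings" \
      -H 'anthropic-version: 2026-10-21' \
      -H "Authorization: Bearer $ANTHROPIC_API_KEY" \
      --data-urlencode 'target_type=rbac_group' \
      --data-urlencode 'limit=100' \
      --data-urlencode "organization_id=$org_id"
}
```

A key that reads only its own organization can drop the `organization_id` line.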

#### Headers

- `"anthropic-version": optional string`

  The version of the Claude API you want to use.

  Read more about versioning and our version history [here](https://platform.claude.com/docs/en/api/versioning?sdk=http).

#### Returns

- `data: array of PluginInstallationSetting`

  - `type: "plugin_installation_setting"`

    Always `plugin_installation_setting`.

    default: plugin_installation_setting

  - `created_at: string`

    When the target was first given a setting for this Plugin.

    format: date-time

  - `installation_preference: PluginInstallationPreference`

    The setting the target holds for this Plugin. One of `required`, `auto_install`, `available`, `not_available`; a value this API does not yet name is returned as stored.

    - `"auto_install"`

    - `"available"`

    - `"not_available"`

    - `"required"`

  - `plugin_id: string`

    The Plugin's ID.

  - `target: PluginInstallationTarget`

    Whose setting this is: `organization` (the Plugin's own organization-wide setting) or `rbac_group` (one RBAC Group's own setting).

    - `PluginTargetOrganization object`

      - `type: "organization"`

        Every member of the organization.

        default: organization

    - `PluginTargetRBACGroup object`

      - `type: "rbac_group"`

        An RBAC Group.

        default: rbac_group

      - `rbac_group_id: string`

        The RBAC Group's ID.

  - `updated_at: string`

    When the target's setting last changed.

    format: date-time

- `next_page: string or null`

  Token to provide as `page` in the next request to retrieve the next page of data.

#### Example

```bash
curl https://api.anthropic.com/v1/organizations/plugins/$PLUGIN_ID/installation_settings \
    -H 'anthropic-version: 2026-10-21' \
    -H "Authorization: Bearer $ANTHROPIC_API_KEY"
```

##### Response (200)

```json
{
  "data": [
    {
      "created_at": "2026-03-14T09:26:53.589793Z",
      "installation_preference": "auto_install",
      "plugin_id": "plugin_01JyHfbRkZvD1gW7oTqXc3Ne",
      "target": {
        "type": "organization"
      },
      "type": "plugin_installation_setting",
      "updated_at": "2026-03-14T09:26:53.589793Z"
    }
  ],
  "next_page": "page_MjAyNi0wOS0xNlQxNDowNTowOVo"
}
```
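
One way to read every page is to feed each `next_page` token back as `page` until it comes back `null`. This is a minimal sketch: the function name `list_all_installation_settings` is hypothetical, and it extracts the token with `sed` on the assumption that tokens contain no double quotes.

```bash
# Hypothetical helper. Usage: list_all_installation_settings PLUGIN_ID
# Prints each page's JSON body in turn.
list_all_installation_settings() {
  local plugin_id="$1" page="" body
  while :; do
    # The page parameter is added only once a token is known.
    body=$(curl -sS --fail -G "https://api.anthropic.com/v1/organizations/plugins/$plugin_id/installation_settings" \
        -H 'anthropic-version: 2026-10-21' \
        -H "Authorization: Bearer $ANTHROPIC_API_KEY" \
        --data-urlencode 'limit=100' \
        ${page:+--data-urlencode "page=$page"}) || return 1
    printf '%s\n' "$body"
    # Assumption: the token has no double quotes. A null next_page leaves page empty.
    page=$(printf '%s\n' "$body" | sed -n 's/.*"next_page": *"\([^"]*\)".*/\1/p')
    [ -n "$page" ] || break
  done
}
```

Using the maximum `limit` of `100` keeps the number of requests counted against the shared rate limit low. A JSON parser is more robust than `sed` where one is available.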

### Set Plugin Installation Setting

**POST** `/v1/organizations/plugins/{plugin_id}/installation_settings/{target}`

Set or change an organization-owned Plugin's installation setting for the whole
organization or for one RBAC Group.

Writing the value that a target already holds as its own setting changes nothing.

A member-owned Plugin has shares instead of installation settings, so this path
returns 404 for one.

Send a Plugin's installation-setting writes one at a time. If several writes for the
same Plugin arrive at the same time, the server handles them one after another and
can answer some of them with `503` instead of applying them. That `503` carries
`x-should-retry: true`, and the write is safe to repeat: wait a second or two, then
send it again.
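
The retry rule above can be sketched as a small wrapper that repeats the write only on a `503` carrying `x-should-retry: true`. The function name `set_installation_setting`, the five-attempt cap, and the fixed two-second wait are assumptions for illustration.

```bash
# Hypothetical helper. Usage: set_installation_setting PLUGIN_ID TARGET PREFERENCE
set_installation_setting() {
  local plugin_id="$1" target="$2" preference="$3" reply status attempt
  for attempt in 1 2 3 4 5; do  # Assumption: five attempts are enough.
    # -D - prints the response headers; -w appends the status code as the last line.
    reply=$(curl -sS -o /dev/null -D - -w '%{http_code}' \
        "https://api.anthropic.com/v1/organizations/plugins/$plugin_id/installation_settings/$target" \
        -H 'Content-Type: application/json' \
        -H 'anthropic-version: 2026-10-21' \
        -H "Authorization: Bearer $ANTHROPIC_API_KEY" \
        -d "{\"installation_preference\": \"$preference\"}") || return 1
    status=$(printf '%s\n' "$reply" | tail -n 1)
    if [ "$status" = 200 ]; then
      return 0
    fi
    # Stop on anything other than a 503 marked as retryable.
    if [ "$status" != 503 ] || ! printf '%s\n' "$reply" | grep -qi '^x-should-retry: *true'; then
      echo "write failed with HTTP $status" >&2
      return 1
    fi
    sleep 2
  done
  echo "still 503 after $attempt attempts" >&2
  return 1
}
```

Call it in a plain loop over targets rather than in background jobs, so that writes for the same Plugin go out one at a time.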

**Accepted credentials:** an Admin API key with the `write:plugins` scope.

**Rate limit:** 60 requests per minute per organization, shared by all Plugins API requests that create, change, or delete something.

The `anthropic-beta: ce-plugins-2026-09-01` header is accepted but not required. A request without it must send `anthropic-version`. The Plugins API is available to Claude Enterprise organizations only. It is not available to Claude Platform (Claude Console) organizations, or to organizations with HIPAA readiness enabled.

#### Path parameters

- `plugin_id: string`

  ID of the Plugin (prefixed `plugin_`).

- `target: string`

  The target whose setting is written: the literal `organization` for the Plugin's organization-wide setting, or an RBAC Group's ID (prefixed `rbac_group_`) for that group's own setting. Writing the `organization` target stops the Plugin from inheriting its marketplace's default, even when the value written equals that default.

#### Headers

- `"anthropic-version": optional string`

  The version of the Claude API you want to use.

  Read more about versioning and our version history [here](https://platform.claude.com/docs/en/api/versioning?sdk=http).

#### Body parameters

- `installation_preference: PluginInstallationPreference`

  The installation setting the target is to hold for this Plugin: one of `required`, `auto_install`, `available`, `not_available`.

  - `"auto_install"`

  - `"available"`

  - `"not_available"`

  - `"required"`

#### Returns

- `PluginInstallationSetting object`

  The installation setting an organization-owned Plugin holds for one
  target. It has no ID of its own: it is addressed by the Plugin's ID and the
  target.

  - `type: "plugin_installation_setting"`

    Always `plugin_installation_setting`.

    default: plugin_installation_setting

  - `created_at: string`

    When the target was first given a setting for this Plugin.

    format: date-time

  - `installation_preference: PluginInstallationPreference`

    The setting the target holds for this Plugin. One of `required`, `auto_install`, `available`, `not_available`; a value this API does not yet name is returned as stored.

    - `"auto_install"`

    - `"available"`

    - `"not_available"`

    - `"required"`

  - `plugin_id: string`

    The Plugin's ID.

  - `target: PluginInstallationTarget`

    Whose setting this is: `organization` (the Plugin's own organization-wide setting) or `rbac_group` (one RBAC Group's own setting).

    - `PluginTargetOrganization object`

      - `type: "organization"`

        Every member of the organization.

        default: organization

    - `PluginTargetRBACGroup object`

      - `type: "rbac_group"`

        An RBAC Group.

        default: rbac_group

      - `rbac_group_id: string`

        The RBAC Group's ID.

  - `updated_at: string`

    When the target's setting last changed.

    format: date-time

#### Errors

Any method can also return the general [HTTP errors](https://platform.claude.com/docs/en/api/errors?sdk=http).

Each code below is the value of `error.details.error_code` in the response body.

- `sandbox_egress_restricted` (HTTP status 403)

  The request came from a Claude sandbox with restricted network access, and such a sandbox is not allowed to make this request. Send it from outside the sandbox, or from a sandbox with unrestricted network access.
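
A script can branch on `error.details.error_code` instead of the status alone. This is a minimal sketch: the function name `explain_plugin_error` and its messages are hypothetical, and it assumes the body contains at most one `error_code` key.

```bash
# Hypothetical helper. Reads an error response body on stdin and prints a hint.
explain_plugin_error() {
  local code
  # Assumption: at most one "error_code" key appears in the body.
  code=$(sed -n 's/.*"error_code": *"\([^"]*\)".*/\1/p')
  case "$code" in
    sandbox_egress_restricted)
      echo 'Resend from outside the sandbox, or from one with unrestricted network access.'
      ;;
    '')
      echo 'No error_code in the body; check the general HTTP errors.'
      ;;
    *)
      echo "Unhandled error_code: $code"
      ;;
  esac
}
```

Run `curl` without `--fail` when piping into it, since `--fail` discards the body of an error response.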

#### Example

```bash
curl https://api.anthropic.com/v1/organizations/plugins/$PLUGIN_ID/installation_settings/$TARGET \
    -H 'Content-Type: application/json' \
    -H 'anthropic-version: 2026-10-21' \
    -H "Authorization: Bearer $ANTHROPIC_API_KEY" \
    -d '{
          "installation_preference": "required"
        }'
```

##### Response (200)

```json
{
  "created_at": "2026-03-14T09:26:53.589793Z",
  "installation_preference": "auto_install",
  "plugin_id": "plugin_01JyHfbRkZvD1gW7oTqXc3Ne",
  "target": {
    "type": "organization"
  },
  "type": "plugin_installation_setting",
  "updated_at": "2026-03-14T09:26:53.589793Z"
}
```

### Remove Plugin Installation Setting

**DELETE** `/v1/organizations/plugins/{plugin_id}/installation_settings/{target}`

Remove an organization-owned Plugin's own installation setting for the whole
organization or for one RBAC Group.

Removing the `organization` target returns the Plugin to its marketplace's default
installation setting and leaves the groups' settings in place. Removing a group's
setting makes the group's members fall back to the Plugin's organization-wide setting
or to the settings of their other groups.

Removing the setting of a target that holds none of its own returns 404, as does any
removal on a member-owned Plugin. A Plugin that already inherits its marketplace's
default holds no `organization` setting, so removing that target returns 404.

A removal counts as one of the Plugin's installation-setting writes: send all of those
writes one at a time. If several arrive for the same Plugin at the same time, the server
handles them one after another and can answer some of them with `503` and
`x-should-retry: true` instead of applying them; wait a second or two and send the
removal again. A `404` on the repeat means the setting is already gone.
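
These rules can be sketched as a wrapper that repeats the removal on a retryable `503` and treats a `404` as success only on a repeat. The function name `remove_installation_setting`, the five-attempt cap, and the fixed two-second wait are assumptions for illustration.

```bash
# Hypothetical helper. Usage: remove_installation_setting PLUGIN_ID TARGET
remove_installation_setting() {
  local plugin_id="$1" target="$2" reply status attempt
  for attempt in 1 2 3 4 5; do  # Assumption: five attempts are enough.
    # -D - prints the response headers; -w appends the status code as the last line.
    reply=$(curl -sS -o /dev/null -D - -w '%{http_code}' -X DELETE \
        "https://api.anthropic.com/v1/organizations/plugins/$plugin_id/installation_settings/$target" \
        -H 'anthropic-version: 2026-10-21' \
        -H "Authorization: Bearer $ANTHROPIC_API_KEY") || return 1
    status=$(printf '%s\n' "$reply" | tail -n 1)
    case "$status" in
      200) return 0 ;;
      404)
        # On a repeat, 404 means the setting is already gone.
        if [ "$attempt" -gt 1 ]; then return 0; fi
        ;;
      503)
        if printf '%s\n' "$reply" | grep -qi '^x-should-retry: *true'; then
          sleep 2
          continue
        fi
        ;;
    esac
    echo "removal failed with HTTP $status" >&2
    return 1
  done
  echo "still 503 after $attempt attempts" >&2
  return 1
}
```

A `404` on the first attempt is reported as a failure, because it can also mean the Plugin is member-owned.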

**Accepted credentials:** an Admin API key with the `write:plugins` scope.

**Rate limit:** 60 requests per minute per organization, shared by all Plugins API requests that create, change, or delete something.

The `anthropic-beta: ce-plugins-2026-09-01` header is accepted but not required. A request without it must send `anthropic-version`. The Plugins API is available to Claude Enterprise organizations only. It is not available to Claude Platform (Claude Console) organizations, or to organizations with HIPAA readiness enabled.

#### Path parameters

- `plugin_id: string`

  ID of the Plugin (prefixed `plugin_`).

- `target: string`

  The target whose own setting is removed: the literal `organization` for the Plugin's organization-wide setting, or an RBAC Group's ID (prefixed `rbac_group_`) for that group's own setting. Removing the `organization` setting returns the Plugin to its marketplace's default.

#### Headers

- `"anthropic-version": optional string`

  The version of the Claude API you want to use.

  Read more about versioning and our version history [here](https://platform.claude.com/docs/en/api/versioning?sdk=http).

#### Returns

- `DeletedPluginInstallationSetting object`

  Confirmation that one target's installation setting was removed, naming
  the Plugin and the target in place of an ID.

  - `type: "plugin_installation_setting_deleted"`

    Always `plugin_installation_setting_deleted`.

    default: plugin_installation_setting_deleted

  - `plugin_id: string`

    The Plugin's ID.

  - `target: PluginInstallationTarget`

    Whose setting was removed.

    - `PluginTargetOrganization object`

      - `type: "organization"`

        Every member of the organization.

        default: organization

    - `PluginTargetRBACGroup object`

      - `type: "rbac_group"`

        An RBAC Group.

        default: rbac_group

      - `rbac_group_id: string`

        The RBAC Group's ID.

#### Errors

Any method can also return the general [HTTP errors](https://platform.claude.com/docs/en/api/errors?sdk=http).

Each code below is the value of `error.details.error_code` in the response body.

- `sandbox_egress_restricted` (HTTP status 403)

  The request came from a Claude sandbox with restricted network access, and such a sandbox is not allowed to make this request. Send it from outside the sandbox, or from a sandbox with unrestricted network access.

#### Example

```bash
curl https://api.anthropic.com/v1/organizations/plugins/$PLUGIN_ID/installation_settings/$TARGET \
    -X DELETE \
    -H 'anthropic-version: 2026-10-21' \
    -H "Authorization: Bearer $ANTHROPIC_API_KEY"
```

##### Response (200)

```json
{
  "plugin_id": "plugin_01JyHfbRkZvD1gW7oTqXc3Ne",
  "target": {
    "type": "organization"
  },
  "type": "plugin_installation_setting_deleted"
}
```

## Plugins › Shares

### List Plugin Shares

**GET** `/v1/organizations/plugins/{plugin_id}/shares`

List the shares the owner of a member-owned Plugin has given, most recently granted
first. A share goes to every member of the organization, to an RBAC Group, or to one member.

Shares are read-only in this API: members give and withdraw them in claude.ai. Every
listed share was given by the Plugin's `owner`. An organization-owned Plugin has installation
settings instead of shares, so this path returns 404 for one.
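
Since each kind of Plugin returns 404 on the other kind's path, a script that does not know the ownership can try one list and fall back to the other. A minimal sketch, where the function name `list_plugin_audience` is hypothetical and only the first page is read:

```bash
# Hypothetical helper. Usage: list_plugin_audience PLUGIN_ID
# Prints the first page of whichever list applies to the Plugin.
list_plugin_audience() {
  local plugin_id="$1" list reply status
  for list in installation_settings shares; do
    # -w appends the status code on its own last line, after the body.
    reply=$(curl -sS -w '\n%{http_code}' \
        "https://api.anthropic.com/v1/organizations/plugins/$plugin_id/$list" \
        -H 'anthropic-version: 2026-10-21' \
        -H "Authorization: Bearer $ANTHROPIC_API_KEY") || return 1
    status=$(printf '%s\n' "$reply" | tail -n 1)
    case "$status" in
      200) printf '%s\n' "$reply" | sed '$d'; return 0 ;;  # Drop the status line.
      404) ;;  # Possibly the other kind of Plugin: try the next list.
      *) echo "request failed with HTTP $status" >&2; return 1 ;;
    esac
  done
  echo "both lists returned 404 for $plugin_id" >&2
  return 1
}
```

The `type` field of each item (`plugin_installation_setting` or `plugin_share`) shows which list answered.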

**Accepted credentials:** an Admin API key with the `read:plugins` or `read:org_audit` scope, or a Compliance Access Key with the `read:compliance_org_data` scope. The `read:compliance_org_data` scope is accepted only while the Compliance API is enabled.

**Rate limit:** 300 requests per minute for the organization the key was created in (the parent organization, if the key has no organization of its own), shared by all Plugins API `GET` and validation requests.

The `anthropic-beta: ce-plugins-2026-09-01` header is accepted but not required. A request without it must send `anthropic-version`. The Plugins API is available to Claude Enterprise organizations only. It is not available to Claude Platform (Claude Console) organizations, or to organizations with HIPAA readiness enabled.

#### Path parameters

- `plugin_id: string`

  ID of the Plugin (prefixed `plugin_`).

#### Query parameters

- `limit: optional number`

  Number of items to return per page.

  Defaults to `20`. Ranges from `1` to `100`.

  default: 20, minimum: 1, maximum: 100

- `organization_id: optional string`

  The organization to read, given as its UUID or its `org_`-prefixed ID. A `read:org_audit` or `read:compliance_org_data` key created for all of a parent organization's linked organizations can pass a child organization of that parent, which is then read instead of the organization the key was created in. A value in neither format returns a 400; an organization that is not a child of the key's parent, or where the Plugins API is not available, returns a 404. Any other key may pass only its own organization's ID; a different organization returns a 404. A key with no organization of its own must always pass `organization_id`.

- `page: optional string`

  Optionally set to the `next_page` token from the previous response.

  maxLength: 2048

- `target_type: optional "organization" or "organization_member" or "rbac_group"`

  Return only shares with this kind of target: `organization` (every member), `rbac_group` (one RBAC Group), or `organization_member` (one member).

  - `"organization"`

  - `"organization_member"`

  - `"rbac_group"`

#### Headers

- `"anthropic-version": optional string`

  The version of the Claude API you want to use.

  Read more about versioning and our version history [here](https://platform.claude.com/docs/en/api/versioning?sdk=http).

#### Returns

- `data: array of PluginShare`

  - `type: "plugin_share"`

    Always `plugin_share`.

    default: plugin_share

  - `granted_at: string`

    When the share was given; a share whose role is later changed in claude.ai is re-granted and carries the time of that change.

    format: date-time

  - `plugin_id: string`

    The Plugin's ID.

  - `target: PluginShareTarget`

    Who the Plugin is shared with: `organization` (every member), `rbac_group` (one RBAC Group), or `organization_member` (one member).

    - `PluginTargetOrganization object`

      - `type: "organization"`

        Every member of the organization.

        default: organization

    - `PluginTargetRBACGroup object`

      - `type: "rbac_group"`

        An RBAC Group.

        default: rbac_group

      - `rbac_group_id: string`

        The RBAC Group's ID.

    - `PluginTargetOrganizationMember object`

      - `type: "organization_member"`

        One member of the organization.

        default: organization_member

      - `user_id: string`

        The member's User ID.

- `next_page: string or null`

  Token to provide as `page` in the next request to retrieve the next page of data.

#### Example

```bash
curl https://api.anthropic.com/v1/organizations/plugins/$PLUGIN_ID/shares \
    -H 'anthropic-version: 2026-10-21' \
    -H "Authorization: Bearer $ANTHROPIC_API_KEY"
```

##### Response (200)

```json
{
  "data": [
    {
      "granted_at": "2026-03-14T09:26:53.589793Z",
      "plugin_id": "plugin_01JyHfbRkZvD1gW7oTqXc3Ne",
      "target": {
        "type": "organization"
      },
      "type": "plugin_share"
    }
  ],
  "next_page": "page_MjAyNi0wOS0xNlQxNDowNTowOVo"
}
```
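
To collect the members who were given a share individually, one option is to filter on `organization_member` and follow `next_page`. This is a minimal sketch: the function name `list_share_member_ids` is hypothetical, and the `sed` extraction assumes IDs and tokens contain no double quotes or commas.

```bash
# Hypothetical helper. Usage: list_share_member_ids PLUGIN_ID
# Prints one user_id per line across all pages.
list_share_member_ids() {
  local plugin_id="$1" page="" body
  while :; do
    # The page parameter is added only once a token is known.
    body=$(curl -sS --fail -G "https://api.anthropic.com/v1/organizations/plugins/$plugin_id/shares" \
        -H 'anthropic-version: 2026-10-21' \
        -H "Authorization: Bearer $ANTHROPIC_API_KEY" \
        --data-urlencode 'target_type=organization_member' \
        --data-urlencode 'limit=100' \
        ${page:+--data-urlencode "page=$page"}) || return 1
    # Assumption: IDs have no quotes or commas. Splitting on commas isolates each user_id.
    printf '%s\n' "$body" | tr ',' '\n' | sed -n 's/.*"user_id": *"\([^"]*\)".*/\1/p'
    # A null next_page leaves page empty and ends the loop.
    page=$(printf '%s\n' "$body" | sed -n 's/.*"next_page": *"\([^"]*\)".*/\1/p')
    [ -n "$page" ] || break
  done
}
```

Members covered only by an `organization` or `rbac_group` share do not appear in this output.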