---
title: Projects
url: https://platform.claude.com/docs/en/api/organization/analytics/apps/chat/projects
---

# Projects

## Get Chat Project Usage

**GET** `/v1/organizations/analytics/apps/chat/projects`

Get per-project activity for a given day or date range, with cursor-based pagination.

Returns activity metrics for each project in the organization, sorted by
project ID. Use `group_by[]` to break projects out per member or per RBAC
group, and `filter[]` to scope results; the parameter descriptions list the
supported dimensions. Available to organizations on a Claude Enterprise
plan. Requires an API key with the `read:analytics` scope.
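
As a minimal sketch, a single-day request broken out per member might look like
the following. The function name `project_usage_by_member` is hypothetical; the
URL, headers, and parameter names come from this page, and `ANTHROPIC_API_KEY`
is assumed to hold a key with the `read:analytics` scope.

```bash
# Hypothetical helper: fetch one page of per-member project activity for a day.
# $1: UTC date in YYYY-MM-DD format.
# Assumption: ANTHROPIC_API_KEY holds a key with the read:analytics scope.
project_usage_by_member() {
  # --get moves the --data-urlencode pairs into the query string.
  curl --silent --show-error --fail --get --globoff \
      https://api.anthropic.com/v1/organizations/analytics/apps/chat/projects \
      -H 'anthropic-version: 2026-10-21' \
      -H "Authorization: Bearer $ANTHROPIC_API_KEY" \
      --data-urlencode "date=$1" \
      --data-urlencode 'group_by[]=user_id'
}

# Usage: project_usage_by_member 2026-01-05
```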

### Query parameters

- `date: optional string`

  UTC date in YYYY-MM-DD format. The day to get project activity for. Data is typically available with a 1-day lag (varies by query; the error for a too-recent date names the latest available day) and may be revised by a few percent over the following days. No earlier than 2026-01-01.

  format: date

- `ending_date: optional string`

  UTC date in YYYY-MM-DD format. End of the date range (exclusive); only valid with `starting_date`. Data is typically available with a 1-day lag (varies by query; the error for a too-recent date names the latest available day), so this can be at most today. Defaults to today when omitted; the default is resolved once when the first page is served and reused for the rest of the pagination sequence. At most 366 days after `starting_date`.

  format: date

- `"filter[]": optional array of string`

  Filters in the form `dimension:value`, e.g. `filter[]=rbac_group_id:{id}`. Repeat the parameter to combine filters: values for the same dimension are combined with OR, and different dimensions are combined with AND. Supported dimensions on this endpoint: `project_id`, `rbac_group_id`, `user_id`. An unsupported dimension returns 400. At most 100 entries.

  Value forms: `project_id` takes a tagged project ID (`claude_proj_...`). `rbac_group_id` takes the tagged ID (`rbac_group_...`, as emitted in responses and by the spend-limits API) or a bare group UUID, and matches users who held the group at any point during each covered UTC day (time-of-usage attribution). `user_id` takes a tagged user ID (`user_...`), as emitted in responses.

  maxItems: 100

- `"group_by[]": optional array of AnalyticsProjectGroupBy`

  Dimensions to break results out by (e.g. `group_by[]=user_id`). Supported on this endpoint: `rbac_group_id`, `user_id`. Grouped rows carry the requested dimension values as additional fields and paginate like ungrouped responses via `next_page`; an unsupported dimension returns 400. `rbac_group_id` attributes a user to every group they held at any point during each covered UTC day, so grouped rows are not an exclusive partition and can sum above org-level totals. At most 100 entries.

  maxItems: 100

  - `"rbac_group_id"`

  - `"user_id"`

- `limit: optional number`

  Number of results per page (1-1000, default 100).

  minimum: 1, maximum: 1000

- `order: optional AnalyticsOrder`

  Sort direction: `asc` or `desc`. Defaults to `asc` for the endpoint's sort column and to `desc` when `order_by` names a metric (a top-N ranking). Applies to `order_by`, or to the endpoint's default sort field when `order_by` is omitted.

  - `"asc"`

  - `"desc"`

- `order_by: optional string`

  Sort field. Supported on this endpoint: `project_id` (the default). An unsupported value returns 400. Sending `order_by`, or `order` without `order_by`, returns 400 if the request also has `group_by[]` or a filter on `rbac_group_id` or `user_id`.

- `page: optional string`

  Opaque cursor from a previous response's `next_page` field.

- `starting_date: optional string`

  UTC date in YYYY-MM-DD format. Start of a date range (inclusive). Use either `date` or `starting_date`, not both. Data is typically available with a 1-day lag (varies by query; the error for a too-recent date names the latest available day) and may be revised by a few percent over the following days. No earlier than 2026-01-01.

  Enables rollup mode: one row per entity, aggregated over the whole range. Addable counters are summed across days, and a distinct count is never summed where summing could double-count. A field's range value is one of: recomputed exactly over the window; approximate, with typical error under 2%; null; or, for creation-event counts (whose per-day values cannot overlap), a per-day sum that is itself exact. Each field's own description says which applies.

  format: date
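
Several of these parameters constrain each other. The sketch below checks three of the combination rules client-side before sending a request; it does not cover every server-side validation (date bounds, entry limits, supported values). The functions `check_params` and `get_projects` and the IDs in the usage comment are hypothetical.

```bash
# Hypothetical pre-flight check for three documented parameter combinations.
# Arguments are name=value pairs; returns 1 if a combination is invalid.
check_params() {
  has_date='' has_start='' has_end='' has_sort='' has_scope=''
  for p in "$@"; do
    case $p in
      date=*) has_date=1 ;;
      starting_date=*) has_start=1 ;;
      ending_date=*) has_end=1 ;;
      order=*|order_by=*) has_sort=1 ;;
      'group_by[]='*|'filter[]=rbac_group_id:'*|'filter[]=user_id:'*) has_scope=1 ;;
    esac
  done
  if [ -n "$has_date" ] && [ -n "$has_start" ]; then
    echo 'use either date or starting_date, not both' >&2
    return 1
  fi
  if [ -n "$has_end" ] && [ -z "$has_start" ]; then
    echo 'ending_date requires starting_date' >&2
    return 1
  fi
  if [ -n "$has_sort" ] && [ -n "$has_scope" ]; then
    echo 'order/order_by cannot be combined with group_by[] or user/group filters' >&2
    return 1
  fi
}

# Hypothetical wrapper: validate the pairs, then send them as query parameters.
get_projects() {
  check_params "$@" || return 1
  # Replace each name=value pair with "--data-urlencode name=value".
  for p in "$@"; do
    set -- "$@" --data-urlencode "$p"
    shift
  done
  curl --silent --show-error --fail --get --globoff \
      https://api.anthropic.com/v1/organizations/analytics/apps/chat/projects \
      -H 'anthropic-version: 2026-10-21' \
      -H "Authorization: Bearer $ANTHROPIC_API_KEY" \
      "$@"
}

# Usage (placeholder IDs): January rollup for (project A OR project B) AND one user.
# get_projects starting_date=2026-01-01 ending_date=2026-02-01 \
#     'filter[]=project_id:claude_proj_A' 'filter[]=project_id:claude_proj_B' \
#     'filter[]=user_id:user_X'
```

Because `ending_date` is exclusive, `2026-02-01` makes January 31 the last day covered.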

### Headers

- `"anthropic-version": optional string`

  The version of the Claude API you want to use.

  Read more in the [versioning guide and version history](https://platform.claude.com/docs/en/api/versioning?sdk=http).

### Returns

- `data: array of AnalyticsProjectActivity`

  - `created_at: string or null`

    Project creation timestamp in RFC 3339 format. Null if the project was deleted before attribution was recorded.

    format: date-time

  - `created_by: AnalyticsUser or null`

    User who created the project. Null if the project was deleted before attribution was recorded, or if the creator's account no longer exists.

    - `type: "user"`

      Object type. Always `user`.

      default: user

    - `id: string`

      Tagged user identifier (e.g. `user_...`).

    - `email_address: string`

      Email address of the user.

  - `distinct_conversation_count: number or null`

    Number of distinct conversations in the project. Null on aggregated rows where a distinct count cannot be computed.

  - `distinct_user_count: number`

    Number of distinct users who used the project on the requested day or, in date-range mode, over the requested window. The range value is recomputed as an exact distinct count over the window, never a sum of per-day values.

  - `message_count: number`

    Number of messages sent in the project on the requested day or, in date-range mode, summed across the days in the range.

  - `project_id: string`

    Tagged project identifier (e.g. `claude_proj_...`).

  - `project_name: string`

    Name of the project.

  - `rbac_group_id: optional string or null`

    Tagged RBAC group identifier (`rbac_group_...`), matching the spend-limits API spelling. Present only when the request grouped by `rbac_group_id`.

  - `rbac_group_name: optional string or null`

    Resolved RBAC group display name, alongside `rbac_group_id` when name resolution is available. Null if the group has been deleted or its name could not be resolved; `rbac_group_id` remains the stable key.

  - `user_id: optional string or null`

    Tagged user identifier (e.g. `user_...`). Present only when the request grouped by `user_id`.

- `next_page: string or null`

  Opaque cursor for the next page, or null if there are no more results.
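
To illustrate why some of these values should not be added up client-side, the sketch below works through a made-up activity log for one project. The log, user IDs, and group memberships are hypothetical, and the script only mirrors the arithmetic described on this page, not how the service computes it.

```bash
# Hypothetical log: one line per message, as "day user".
activity='2026-01-05 user_a
2026-01-05 user_a
2026-01-05 user_b
2026-01-06 user_a'

count_lines() { awk 'END { print NR }'; }

# Messages are addable: the range total is the sum of the daily totals.
messages=$(printf '%s\n' "$activity" | count_lines)

# Summing daily distinct users counts (day, user) pairs, so user_a appears twice.
summed_daily_users=$(printf '%s\n' "$activity" | sort -u | count_lines)

# A distinct count over the whole window counts each user once.
distinct_users=$(printf '%s\n' "$activity" | awk '{ print $2 }' | sort -u | count_lines)

# Assumption: user_a holds groups x and y, user_b holds only y.
# user_a's messages are attributed to both groups, so the rows overlap.
grouped_messages=$(printf '%s\n' "$activity" |
  awk '$2 == "user_a" { x++; y++ } $2 == "user_b" { y++ } END { print x + y }')

echo "messages=$messages summed_daily_users=$summed_daily_users distinct_users=$distinct_users grouped_messages=$grouped_messages"
# messages=4 summed_daily_users=3 distinct_users=2 grouped_messages=7
```

For a range-wide user count, request the range with `starting_date` rather than summing daily responses; for an overall total, use ungrouped rows rather than summing `rbac_group_id` rows.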

### Example

```bash
curl https://api.anthropic.com/v1/organizations/analytics/apps/chat/projects \
    -H 'anthropic-version: 2026-10-21' \
    -H "Authorization: Bearer $ANTHROPIC_API_KEY"
```

#### Response (200)

```json
{
  "data": [
    {
      "created_at": "2019-12-27T18:11:19.117Z",
      "created_by": {
        "id": "id",
        "email_address": "email_address",
        "type": "user"
      },
      "distinct_conversation_count": 0,
      "distinct_user_count": 0,
      "message_count": 0,
      "project_id": "project_id",
      "project_name": "project_name",
      "rbac_group_id": "rbac_group_id",
      "rbac_group_name": "rbac_group_name",
      "user_id": "user_id"
    }
  ],
  "next_page": "next_page"
}
```
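
A non-null `next_page` means more results are available. The loop below is a sketch of following the cursor until it is null. The function name `fetch_all_project_pages` is hypothetical, and it assumes that the original query parameters are resent with each page and that the cursor contains no JSON escape sequences.

```bash
# Hypothetical helper: print every page of results for one UTC day ($1).
fetch_all_project_pages() {
  day=$1
  cursor=''
  while :; do
    # Assumption: the same query parameters are resent on every page.
    set -- --data-urlencode "date=$day" --data-urlencode 'limit=1000'
    if [ -n "$cursor" ]; then
      set -- "$@" --data-urlencode "page=$cursor"
    fi

    body=$(curl --silent --show-error --fail --get \
        https://api.anthropic.com/v1/organizations/analytics/apps/chat/projects \
        -H 'anthropic-version: 2026-10-21' \
        -H "Authorization: Bearer $ANTHROPIC_API_KEY" \
        "$@") || return 1
    printf '%s\n' "$body"

    # Extract next_page when it is a string; a null value yields an empty cursor.
    # Assumption: the cursor contains no JSON escape sequences.
    cursor=$(printf '%s\n' "$body" |
      sed -n 's/.*"next_page"[[:space:]]*:[[:space:]]*"\([^"]*\)".*/\1/p')
    [ -n "$cursor" ] || break
  done
}

# Usage: fetch_all_project_pages 2026-01-05
```

The `sed` extraction avoids extra dependencies; a JSON parser is the sturdier choice outside a quick script.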