---
title: Rate Limits
url: https://platform.claude.com/docs/en/api/organization/workspaces/rate_limits
---

# Rate Limits

## List Workspace Rate Limits

**GET** `/v1/organizations/workspaces/{workspace_id}/rate_limits`

List a workspace's rate limits.

By default, returns only the groups and limiter types that have a
workspace-level override. With `include_inherited=true`, returns every
group that the workspace can see and that has organization-level limits,
listing both the values inherited from the organization and the
workspace's own overrides. Each value's `source` says whether it is
inherited or an override.

When `limit` is omitted, every matching entry is returned in a single
page; when `limit` truncates the result, follow `next_page` to fetch
the remaining entries.
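
A minimal sketch of following `next_page`, assuming `curl` and `jq` are installed and `WORKSPACE_ID` and `ANTHROPIC_API_KEY` are set. The function name `list_all_rate_limits` and the default page size of 100 are illustrative choices, not part of the API.

```bash
# Hypothetical helper: prints every entry, one compact JSON object per line.
# $1 is the page size (assumed default: 100).
list_all_rate_limits() {
  url="https://api.anthropic.com/v1/organizations/workspaces/$WORKSPACE_ID/rate_limits"
  cursor=""
  while :; do
    # -G sends the --data-urlencode values as query parameters.
    # `page` is sent only after a response has supplied a cursor.
    body=$(curl -sS --fail -G "$url" \
        --data-urlencode "limit=${1:-100}" \
        ${cursor:+--data-urlencode "page=$cursor"} \
        -H 'anthropic-version: 2026-10-21' \
        -H "Authorization: Bearer $ANTHROPIC_API_KEY") || return 1
    printf '%s' "$body" | jq -c '.data[]'
    # A null next_page becomes an empty string, which ends the loop.
    cursor=$(printf '%s' "$body" | jq -r '.next_page // empty')
    [ -n "$cursor" ] || break
  done
}
```

The cursor is opaque, so the sketch passes it back unchanged and URL-encoded rather than parsing it.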

### Path parameters

- `workspace_id: string`

  The ID of the workspace.

### Query parameters

- `group_type: optional "batch" or "files" or "model_group" or 3 more`

  Filter by group type.

  - `"batch"`

  - `"files"`

  - `"model_group"`

  - `"skills"`

  - `"token_count"`

  - `"web_search"`

- `include_inherited: optional boolean`

  Also list the limiter values the workspace inherits from the organization, including groups with no workspace-level override.

  default: false

- `limit: optional number`

  Maximum number of items to return per page. Ranges from `1` to `1000`.

  When omitted, every remaining entry is returned in a single page and `next_page` is `null`.

  minimum: 1, maximum: 1000

- `page: optional string`

  Opaque cursor from a previous response's `next_page`.
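
As a rough illustration of combining these parameters, the sketch below lists one group type with inherited values included. The function name `list_group_limits` and the client-side check of `group_type` are assumptions added for convenience.

```bash
# Hypothetical helper: lists one group type, including inherited values.
list_group_limits() {
  # Optional client-side check against the documented group_type values.
  case "$1" in
    batch|files|model_group|skills|token_count|web_search) ;;
    *) echo "unknown group_type: $1" >&2; return 1 ;;
  esac
  # -G turns the --data-urlencode values into the query string.
  curl -sS --fail -G \
      "https://api.anthropic.com/v1/organizations/workspaces/$WORKSPACE_ID/rate_limits" \
      --data-urlencode "group_type=$1" \
      --data-urlencode "include_inherited=true" \
      -H 'anthropic-version: 2026-10-21' \
      -H "Authorization: Bearer $ANTHROPIC_API_KEY"
}
```

For example, `list_group_limits model_group` omits `limit`, so all matching entries should arrive in a single page.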

### Headers

- `"anthropic-version": optional string`

  The version of the Claude API you want to use.

  Read more about [versioning and the version history](https://platform.claude.com/docs/en/api/versioning?sdk=http).

### Returns

- `data: array of WorkspaceRateLimit`

  Rate-limit entries for the workspace: one per group with at least one override, or, with `include_inherited` set to `true`, one per group the workspace can see that has organization-level limits.

  - `type: "workspace_rate_limit"`

    Object type. Always `workspace_rate_limit` for workspace rate-limit entries.

    default: workspace_rate_limit

  - `group: OrganizationRateLimitModelGroup or OrganizationRateLimitBatchGroup or OrganizationRateLimitTokenCountGroup or 3 more`

    The rate-limit group this entry's limits apply to.

    - `OrganizationRateLimitModelGroup object`

      - `type: "model_group"`

        Always `model_group`: a family of models.

        default: model_group

      - `id: string`

        Opaque identifier of the rate-limit group (for example, `rlg_01VPTCmyiu5ZLsWkcxYG2pY8`). It is the same in every organization and never changes, unlike the entry's own identifier, which differs per organization.

      - `display_name: string`

        Human-readable name of the model group (for example, `Claude Sonnet 4.x`). For display only; it may change.

    - `OrganizationRateLimitBatchGroup object`

      - `type: "batch"`

        Always `batch`: the Message Batches API.

        default: batch

      - `id: string`

        Opaque identifier of the rate-limit group (for example, `rlg_01VPTCmyiu5ZLsWkcxYG2pY8`). It is the same in every organization and never changes, unlike the entry's own identifier, which differs per organization.

    - `OrganizationRateLimitTokenCountGroup object`

      - `type: "token_count"`

        Always `token_count`: the Token Count API.

        default: token_count

      - `id: string`

        Opaque identifier of the rate-limit group (for example, `rlg_01VPTCmyiu5ZLsWkcxYG2pY8`). It is the same in every organization and never changes, unlike the entry's own identifier, which differs per organization.

    - `OrganizationRateLimitFilesGroup object`

      - `type: "files"`

        Always `files`: the Files API.

        default: files

      - `id: string`

        Opaque identifier of the rate-limit group (for example, `rlg_01VPTCmyiu5ZLsWkcxYG2pY8`). It is the same in every organization and never changes, unlike the entry's own identifier, which differs per organization.

    - `OrganizationRateLimitSkillsGroup object`

      - `type: "skills"`

        Always `skills`: the Skills API.

        default: skills

      - `id: string`

        Opaque identifier of the rate-limit group (for example, `rlg_01VPTCmyiu5ZLsWkcxYG2pY8`). It is the same in every organization and never changes, unlike the entry's own identifier, which differs per organization.

    - `OrganizationRateLimitWebSearchGroup object`

      - `type: "web_search"`

        Always `web_search`: the Messages API web search tool.

        default: web_search

      - `id: string`

        Opaque identifier of the rate-limit group (for example, `rlg_01VPTCmyiu5ZLsWkcxYG2pY8`). It is the same in every organization and never changes, unlike the entry's own identifier, which differs per organization.

  - `limits: array of WorkspaceRateLimitValue`

    The workspace's limiter values for this group. By default only the limiter types with a workspace-level override are listed. With `include_inherited` set to `true`, the limiter types the workspace inherits from the organization are listed too, each marked by `source`.

    - `type: string`

      The limiter type (for example, `requests_per_minute` or `input_tokens_per_minute_cache_aware`).

    - `org_limit: number or null`

      The organization-level value for the same limiter type, for reference. `null` when the organization has no limit configured for this limiter type.

    - `source: WorkspaceRateLimitWorkspaceSource or WorkspaceRateLimitOrganizationSource`

      Where `value` comes from. `organization` values are listed only when `include_inherited` is `true`, and then `value` equals `org_limit`.

      - `WorkspaceRateLimitWorkspaceSource object`

        - `type: "workspace"`

          Always `workspace`: a workspace-level override is stored.

          default: workspace

      - `WorkspaceRateLimitOrganizationSource object`

        - `type: "organization"`

          Always `organization`: no workspace-level override is stored, so the organization's value applies.

          default: organization

    - `value: number`

      The workspace's value for this limiter type: the workspace-level override when `source.type` is `workspace`, otherwise the organization's value.

  - `models: array of string or null`

    Model names this entry's limits apply to, including aliases. `null` when `group.type` is not `"model_group"`. The list covers the models this workspace has access to, so it can differ between workspaces.

  - `rate_limit_id: string`

    The `id` of the organization's rate-limit entry that this workspace entry applies to.

  - `workspace_id: string`

    The ID of the workspace this entry applies to.

- `next_page: string or null`

  Opaque cursor for the next page of results, or `null` when no entries remain beyond this response.
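
One possible way to flatten this response into a readable table, assuming `jq` is installed. The function name `summarize_limits`, the column order, and the `none` placeholder are illustrative.

```bash
# Hypothetical helper: reads a list response on stdin and prints one
# tab-separated row per limiter: group, type, value, org_limit, source.
summarize_limits() {
  # Only model groups have display_name, so fall back to the group type.
  # A null org_limit is shown as "none" (an illustrative placeholder).
  jq -r '.data[]
    | (.group.display_name // .group.type) as $group
    | .limits[]
    | [$group, .type, .value, (.org_limit // "none"), .source.type]
    | @tsv'
}
```

Because `display_name` may change, it is used here only for display; `group.id` is the stable key to store.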

### Example

```bash
# Lists only the groups and limiter types with a workspace-level override.
curl "https://api.anthropic.com/v1/organizations/workspaces/$WORKSPACE_ID/rate_limits" \
    -H 'anthropic-version: 2026-10-21' \
    -H "Authorization: Bearer $ANTHROPIC_API_KEY"
```

#### Response (200)

```json
{
  "data": [
    {
      "group": {
        "id": "id",
        "display_name": "display_name",
        "type": "model_group"
      },
      "limits": [
        {
          "org_limit": 0,
          "source": {
            "type": "workspace"
          },
          "type": "type",
          "value": 0
        }
      ],
      "models": [
        "string"
      ],
      "rate_limit_id": "rate_limit_id",
      "type": "workspace_rate_limit",
      "workspace_id": "workspace_id"
    }
  ],
  "next_page": "next_page"
}
```

### Example (Claude Platform on AWS)

```bash
# Signs the request with AWS SigV4 (--aws-sigv4 requires curl 7.75.0 or later).
curl "https://aws-external-anthropic.$AWS_REGION.api.aws/v1/organizations/workspaces/$WORKSPACE_ID/rate_limits" \
    -H 'anthropic-version: 2026-10-21' \
    --aws-sigv4 "aws:amz:$AWS_REGION:aws-external-anthropic" \
    --user "$AWS_ACCESS_KEY_ID:$AWS_SECRET_ACCESS_KEY" \
    -H "x-amz-security-token: $AWS_SESSION_TOKEN" \
    -H "anthropic-workspace-id: $ANTHROPIC_AWS_WORKSPACE_ID"
```

### Example (Google Cloud, Anthropic managed)

```bash
# Authenticates with an access token from Application Default Credentials.
curl "https://claude.googleapis.com/v1/projects/$ANTHROPIC_GOOGLE_CLOUD_PROJECT/locations/global/claudeOrganization/invoke/v1/organizations/workspaces/$WORKSPACE_ID/rate_limits" \
    -H 'anthropic-version: 2026-10-21' \
    -H "Authorization: Bearer $(gcloud auth application-default print-access-token)"
```

## Set Workspace Rate Limits

**POST** `/v1/organizations/workspaces/{workspace_id}/rate_limits/{rate_limit_id}`

Set or clear rate-limit overrides for one rate-limit group in a workspace.

Only the limiter types named in `limits` change: an integer `value` sets
that type's override and `null` clears it. Types not named keep their
current value. A value above the organization's own limit is stored, but
the organization limit still applies, so the lower of the two is
enforced.
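
A small sketch of the "lower of the two" rule for a single limiter type. The function name `enforced_limit` and the sample numbers are hypothetical.

```bash
# Hypothetical helper: $1 is the workspace override, $2 the organization
# limit; $1 may be the string "null".
enforced_limit() {
  if [ "$1" = null ]; then
    echo "$2"            # no override: the organization's value applies
  elif [ "$1" -lt "$2" ]; then
    echo "$1"            # override is the lower value
  else
    echo "$2"            # override is stored, but the organization limit caps it
  fi
}

enforced_limit 500 1000    # prints 500
enforced_limit 5000 1000   # prints 1000
enforced_limit null 1000   # prints 1000
```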

Returns the targeted group's entry with this request applied, in the same
shape as an entry returned by
`GET /v1/organizations/workspaces/{workspace_id}/rate_limits`.
Changes take effect within about an hour.

### Path parameters

- `workspace_id: string`

  The ID of the workspace.

- `rate_limit_id: string`

  The `id` of the organization's rate-limit entry to set overrides for.
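
One way to find the `rate_limit_id` for a given model is to search the list endpoint's `models` arrays. This sketch assumes `curl` and `jq` are installed; the function name `rate_limit_id_for_model` is hypothetical.

```bash
# Hypothetical helper: prints the rate_limit_id whose models include $1.
rate_limit_id_for_model() {
  # include_inherited=true also returns groups that have no override yet.
  body=$(curl -sS --fail -G \
      "https://api.anthropic.com/v1/organizations/workspaces/$WORKSPACE_ID/rate_limits" \
      --data-urlencode "group_type=model_group" \
      --data-urlencode "include_inherited=true" \
      -H 'anthropic-version: 2026-10-21' \
      -H "Authorization: Bearer $ANTHROPIC_API_KEY") || return 1
  # models can be null, so default it to an empty array before matching.
  printf '%s' "$body" | jq -r --arg model "$1" \
      '.data[] | select((.models // []) | any(. == $model)) | .rate_limit_id'
}
```

The path takes the entry's `rate_limit_id`, not `group.id`, which identifies the group itself.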

### Headers

- `"anthropic-version": optional string`

  The version of the Claude API you want to use.

  Read more about [versioning and the version history](https://platform.claude.com/docs/en/api/versioning?sdk=http).

### Body parameters

- `limits: array of WorkspaceRateLimitUpdateValue`

  Limits to set or clear. Unspecified limit types are unchanged.

  minItems: 1, maxItems: 16

  - `type: WorkspaceRateLimitType`

    Rate limiter type. `input_tokens_per_minute` counts every input token, cache reads included. `input_tokens_per_minute_cache_aware` does not count cache reads, and on current models the organization's input-token limit usually has this type. A workspace limit of either type applies alongside the organization's limit, not in place of it. Because cache reads count toward an `input_tokens_per_minute` limit, that limit can reject requests that read mostly from the cache even while the organization's limit still has room.

    - `"fast_itpmca"`

    - `"fast_otpm"`

    - `"input_tokens_per_minute"`

    - `"input_tokens_per_minute_cache_aware"`

    - `"output_tokens_per_minute"`

    - `"requests_per_minute"`

    - `"tokens_per_day"`

    - `"tokens_per_minute"`

    - `"tool_uses_per_second"`

  - `value: number or null`

    New limit value. Set to `null` to clear the workspace override and fall back to the organization limit.

    minimum: 0, maximum: 9007199254740991
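
A minimal sketch of a request body that sets one override and clears another in the same call. The function name `build_limits_body`, its `type=value` argument format, and the value 500 are assumptions for illustration.

```bash
# Hypothetical helper: turns type=value arguments into a request body.
# It checks the item count only; types and values are inserted as given.
build_limits_body() {
  if [ "$#" -lt 1 ] || [ "$#" -gt 16 ]; then
    echo "limits takes 1 to 16 items" >&2
    return 1
  fi
  items=""
  for pair in "$@"; do
    limiter=${pair%%=*}   # text before the first "="
    value=${pair#*=}      # an integer, or null to clear the override
    items="$items${items:+,}{\"type\":\"$limiter\",\"value\":$value}"
  done
  printf '{"limits":[%s]}\n' "$items"
}

# Sets requests_per_minute and clears output_tokens_per_minute.
build_limits_body requests_per_minute=500 output_tokens_per_minute=null
```

The output can be passed to `curl` with `-d "$(build_limits_body ...)"`; limiter types left out of the body keep their current value.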

### Returns

- `WorkspaceRateLimit object`

  - `type: "workspace_rate_limit"`

    Object type. Always `workspace_rate_limit` for workspace rate-limit entries.

    default: workspace_rate_limit

  - `group: OrganizationRateLimitModelGroup or OrganizationRateLimitBatchGroup or OrganizationRateLimitTokenCountGroup or 3 more`

    The rate-limit group this entry's limits apply to.

    - `OrganizationRateLimitModelGroup object`

      - `type: "model_group"`

        Always `model_group`: a family of models.

        default: model_group

      - `id: string`

        Opaque identifier of the rate-limit group (for example, `rlg_01VPTCmyiu5ZLsWkcxYG2pY8`). It is the same in every organization and never changes, unlike the entry's own identifier, which differs per organization.

      - `display_name: string`

        Human-readable name of the model group (for example, `Claude Sonnet 4.x`). For display only; it may change.

    - `OrganizationRateLimitBatchGroup object`

      - `type: "batch"`

        Always `batch`: the Message Batches API.

        default: batch

      - `id: string`

        Opaque identifier of the rate-limit group (for example, `rlg_01VPTCmyiu5ZLsWkcxYG2pY8`). It is the same in every organization and never changes, unlike the entry's own identifier, which differs per organization.

    - `OrganizationRateLimitTokenCountGroup object`

      - `type: "token_count"`

        Always `token_count`: the Token Count API.

        default: token_count

      - `id: string`

        Opaque identifier of the rate-limit group (for example, `rlg_01VPTCmyiu5ZLsWkcxYG2pY8`). It is the same in every organization and never changes, unlike the entry's own identifier, which differs per organization.

    - `OrganizationRateLimitFilesGroup object`

      - `type: "files"`

        Always `files`: the Files API.

        default: files

      - `id: string`

        Opaque identifier of the rate-limit group (for example, `rlg_01VPTCmyiu5ZLsWkcxYG2pY8`). It is the same in every organization and never changes, unlike the entry's own identifier, which differs per organization.

    - `OrganizationRateLimitSkillsGroup object`

      - `type: "skills"`

        Always `skills`: the Skills API.

        default: skills

      - `id: string`

        Opaque identifier of the rate-limit group (for example, `rlg_01VPTCmyiu5ZLsWkcxYG2pY8`). It is the same in every organization and never changes, unlike the entry's own identifier, which differs per organization.

    - `OrganizationRateLimitWebSearchGroup object`

      - `type: "web_search"`

        Always `web_search`: the Messages API web search tool.

        default: web_search

      - `id: string`

        Opaque identifier of the rate-limit group (for example, `rlg_01VPTCmyiu5ZLsWkcxYG2pY8`). It is the same in every organization and never changes, unlike the entry's own identifier, which differs per organization.

  - `limits: array of WorkspaceRateLimitValue`

    The workspace's limiter values for this group. By default, only the limiter types with a workspace-level override are listed. With `include_inherited` set to `true` on the list endpoint, the limiter types the workspace inherits from the organization are listed too, each marked by `source`.

    - `type: string`

      The limiter type (for example, `requests_per_minute` or `input_tokens_per_minute_cache_aware`).

    - `org_limit: number or null`

      The organization-level value for the same limiter type, for reference. `null` when the organization has no limit configured for this limiter type.

    - `source: WorkspaceRateLimitWorkspaceSource or WorkspaceRateLimitOrganizationSource`

      Where `value` comes from. `organization` values are listed only when `include_inherited` is `true`, and then `value` equals `org_limit`.

      - `WorkspaceRateLimitWorkspaceSource object`

        - `type: "workspace"`

          Always `workspace`: a workspace-level override is stored.

          default: workspace

      - `WorkspaceRateLimitOrganizationSource object`

        - `type: "organization"`

          Always `organization`: no workspace-level override is stored, so the organization's value applies.

          default: organization

    - `value: number`

      The workspace's value for this limiter type: the workspace-level override when `source.type` is `workspace`, otherwise the organization's value.

  - `models: array of string or null`

    Model names this entry's limits apply to, including aliases. `null` when `group.type` is not `"model_group"`. The list covers the models this workspace has access to, so it can differ between workspaces.

  - `rate_limit_id: string`

    The `id` of the organization's rate-limit entry that this workspace entry applies to.

  - `workspace_id: string`

    The ID of the workspace this entry applies to.

### Errors

In addition to the general [HTTP errors](https://platform.claude.com/docs/en/api/errors?sdk=http) that any method can return, this method can return the codes below.

Each code is the value of `error.details.error_code` in the response body.

- `sandbox_egress_restricted` (HTTP status 403)

  The request came from a Claude sandbox with restricted network access, which is not allowed to make this request. Send it from outside the sandbox, or from a sandbox with unrestricted network access.
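
A rough sketch of branching on `error.details.error_code`, assuming `curl` and `jq` are installed. The function name `update_limits` and the message text are hypothetical, and only HTTP 200 is treated as success.

```bash
# Hypothetical helper: POSTs the JSON body in $1 and reports known errors.
update_limits() {
  # -w appends the HTTP status code on its own final line.
  response=$(curl -sS -w '\n%{http_code}' \
      "https://api.anthropic.com/v1/organizations/workspaces/$WORKSPACE_ID/rate_limits/$RATE_LIMIT_ID" \
      -H 'Content-Type: application/json' \
      -H 'anthropic-version: 2026-10-21' \
      -H "Authorization: Bearer $ANTHROPIC_API_KEY" \
      -d "$1") || return 1
  http_status=$(printf '%s\n' "$response" | tail -n 1)
  body=$(printf '%s\n' "$response" | sed '$d')
  if [ "$http_status" = 200 ]; then
    printf '%s\n' "$body"
    return 0
  fi
  code=$(printf '%s' "$body" | jq -r '.error.details.error_code? // empty' 2>/dev/null) || code=""
  case "$code" in
    sandbox_egress_restricted)
      echo "blocked: send this from outside the restricted sandbox" >&2 ;;
    *)
      echo "request failed with HTTP $http_status" >&2 ;;
  esac
  return 1
}
```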

### Example

```bash
# A value of 0 sets the override to zero; use null to clear it instead.
curl "https://api.anthropic.com/v1/organizations/workspaces/$WORKSPACE_ID/rate_limits/$RATE_LIMIT_ID" \
    -H 'Content-Type: application/json' \
    -H 'anthropic-version: 2026-10-21' \
    -H "Authorization: Bearer $ANTHROPIC_API_KEY" \
    -d '{
          "limits": [
            {
              "type": "fast_itpmca",
              "value": 0
            }
          ]
        }'
```

#### Response (200)

```json
{
  "group": {
    "id": "id",
    "display_name": "display_name",
    "type": "model_group"
  },
  "limits": [
    {
      "org_limit": 0,
      "source": {
        "type": "workspace"
      },
      "type": "type",
      "value": 0
    }
  ],
  "models": [
    "string"
  ],
  "rate_limit_id": "rate_limit_id",
  "type": "workspace_rate_limit",
  "workspace_id": "workspace_id"
}
```

### Example (Claude Platform on AWS)

```bash
# Signs the request with AWS SigV4 (--aws-sigv4 requires curl 7.75.0 or later).
curl "https://aws-external-anthropic.$AWS_REGION.api.aws/v1/organizations/workspaces/$WORKSPACE_ID/rate_limits/$RATE_LIMIT_ID" \
    -H 'Content-Type: application/json' \
    -H 'anthropic-version: 2026-10-21' \
    --aws-sigv4 "aws:amz:$AWS_REGION:aws-external-anthropic" \
    --user "$AWS_ACCESS_KEY_ID:$AWS_SECRET_ACCESS_KEY" \
    -H "x-amz-security-token: $AWS_SESSION_TOKEN" \
    -H "anthropic-workspace-id: $ANTHROPIC_AWS_WORKSPACE_ID" \
    -d '{
          "limits": [
            {
              "type": "fast_itpmca",
              "value": 0
            }
          ]
        }'
```

## Domain types

### Workspace Rate Limit

- `WorkspaceRateLimit object`

  - `type: "workspace_rate_limit"`

    Object type. Always `workspace_rate_limit` for workspace rate-limit entries.

    default: workspace_rate_limit

  - `group: OrganizationRateLimitModelGroup or OrganizationRateLimitBatchGroup or OrganizationRateLimitTokenCountGroup or 3 more`

    The rate-limit group this entry's limits apply to.

    - `OrganizationRateLimitModelGroup object`

      - `type: "model_group"`

        Always `model_group`: a family of models.

        default: model_group

      - `id: string`

        Opaque identifier of the rate-limit group (for example, `rlg_01VPTCmyiu5ZLsWkcxYG2pY8`). It is the same in every organization and never changes, unlike the entry's own identifier, which differs per organization.

      - `display_name: string`

        Human-readable name of the model group (for example, `Claude Sonnet 4.x`). For display only; it may change.

    - `OrganizationRateLimitBatchGroup object`

      - `type: "batch"`

        Always `batch`: the Message Batches API.

        default: batch

      - `id: string`

        Opaque identifier of the rate-limit group (for example, `rlg_01VPTCmyiu5ZLsWkcxYG2pY8`). It is the same in every organization and never changes, unlike the entry's own identifier, which differs per organization.

    - `OrganizationRateLimitTokenCountGroup object`

      - `type: "token_count"`

        Always `token_count`: the Token Count API.

        default: token_count

      - `id: string`

        Opaque identifier of the rate-limit group (for example, `rlg_01VPTCmyiu5ZLsWkcxYG2pY8`). It is the same in every organization and never changes, unlike the entry's own identifier, which differs per organization.

    - `OrganizationRateLimitFilesGroup object`

      - `type: "files"`

        Always `files`: the Files API.

        default: files

      - `id: string`

        Opaque identifier of the rate-limit group (for example, `rlg_01VPTCmyiu5ZLsWkcxYG2pY8`). It is the same in every organization and never changes, unlike the entry's own identifier, which differs per organization.

    - `OrganizationRateLimitSkillsGroup object`

      - `type: "skills"`

        Always `skills`: the Skills API.

        default: skills

      - `id: string`

        Opaque identifier of the rate-limit group (for example, `rlg_01VPTCmyiu5ZLsWkcxYG2pY8`). It is the same in every organization and never changes, unlike the entry's own identifier, which differs per organization.

    - `OrganizationRateLimitWebSearchGroup object`

      - `type: "web_search"`

        Always `web_search`: the Messages API web search tool.

        default: web_search

      - `id: string`

        Opaque identifier of the rate-limit group (for example, `rlg_01VPTCmyiu5ZLsWkcxYG2pY8`). It is the same in every organization and never changes, unlike the entry's own identifier, which differs per organization.

  - `limits: array of WorkspaceRateLimitValue`

    The workspace's limiter values for this group. By default only the limiter types with a workspace-level override are listed. With `include_inherited` set to `true`, the limiter types the workspace inherits from the organization are listed too, each marked by `source`.

    - `type: string`

      The limiter type (for example, `requests_per_minute` or `input_tokens_per_minute_cache_aware`).

    - `org_limit: number or null`

      The organization-level value for the same limiter type, for reference. `null` when the organization has no limit configured for this limiter type.

    - `source: WorkspaceRateLimitWorkspaceSource or WorkspaceRateLimitOrganizationSource`

      Where `value` comes from. `organization` values are listed only when `include_inherited` is `true`, and then `value` equals `org_limit`.

      - `WorkspaceRateLimitWorkspaceSource object`

        - `type: "workspace"`

          Always `workspace`: a workspace-level override is stored.

          default: workspace

      - `WorkspaceRateLimitOrganizationSource object`

        - `type: "organization"`

          Always `organization`: no workspace-level override is stored, so the organization's value applies.

          default: organization

    - `value: number`

      The workspace's value for this limiter type: the workspace-level override when `source.type` is `workspace`, otherwise the organization's value.

  - `models: array of string or null`

    Model names this entry's limits apply to, including aliases. `null` when `group.type` is not `"model_group"`. The list covers the models this workspace has access to, so it can differ between workspaces.

  - `rate_limit_id: string`

    The `id` of the organization's rate-limit entry that this workspace entry applies to.

  - `workspace_id: string`

    The ID of the workspace this entry applies to.

### Workspace Rate Limit Organization Source

- `WorkspaceRateLimitOrganizationSource object`

  - `type: "organization"`

    Always `organization`: no workspace-level override is stored, so the organization's value applies.

    default: organization

### Workspace Rate Limit Type

- `WorkspaceRateLimitType = "fast_itpmca" or "fast_otpm" or "input_tokens_per_minute" or 6 more`

  Rate limiter type. `input_tokens_per_minute` counts every input token, cache reads included. `input_tokens_per_minute_cache_aware` does not count cache reads, and on current models the organization's input-token limit usually has this type. A workspace limit of either type applies alongside the organization's limit, not in place of it. Because cache reads count toward an `input_tokens_per_minute` limit, that limit can reject requests that read mostly from the cache even while the organization's limit still has room.

  - `"fast_itpmca"`

  - `"fast_otpm"`

  - `"input_tokens_per_minute"`

  - `"input_tokens_per_minute_cache_aware"`

  - `"output_tokens_per_minute"`

  - `"requests_per_minute"`

  - `"tokens_per_day"`

  - `"tokens_per_minute"`

  - `"tool_uses_per_second"`
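
To show roughly how the two input-token types diverge on cache-heavy traffic, the sketch below counts the same minute of usage both ways. The function name `counted_input_tokens` and the token counts are hypothetical, and every input token that is not a cache read is assumed to count toward both types.

```bash
# Hypothetical helper: $1 is the limiter type, $2 the input tokens that are
# not cache reads (assumed to count for both types), $3 the cache reads.
counted_input_tokens() {
  case "$1" in
    input_tokens_per_minute) echo $(($2 + $3)) ;;          # cache reads count
    input_tokens_per_minute_cache_aware) echo "$2" ;;      # cache reads do not
    *) echo "not an input-token limiter: $1" >&2; return 1 ;;
  esac
}

counted_input_tokens input_tokens_per_minute 20000 180000               # prints 200000
counted_input_tokens input_tokens_per_minute_cache_aware 20000 180000   # prints 20000
```

With these sample numbers, a workspace `input_tokens_per_minute` limit of 100,000 would be exceeded, while a cache-aware limit of the same size would be only 20% used.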

### Workspace Rate Limit Update Value

- `WorkspaceRateLimitUpdateValue object`

  - `type: WorkspaceRateLimitType`

    Rate limiter type. `input_tokens_per_minute` counts every input token, cache reads included. `input_tokens_per_minute_cache_aware` does not count cache reads, and on current models the organization's input-token limit usually has this type. A workspace limit of either type applies alongside the organization's limit, not in place of it. Because cache reads count toward an `input_tokens_per_minute` limit, that limit can reject requests that read mostly from the cache even while the organization's limit still has room.

    - `"fast_itpmca"`

    - `"fast_otpm"`

    - `"input_tokens_per_minute"`

    - `"input_tokens_per_minute_cache_aware"`

    - `"output_tokens_per_minute"`

    - `"requests_per_minute"`

    - `"tokens_per_day"`

    - `"tokens_per_minute"`

    - `"tool_uses_per_second"`

  - `value: number or null`

    New limit value. Set to `null` to clear the workspace override and fall back to the organization limit.

    minimum: 0, maximum: 9007199254740991
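
A minimal client-side check for `value`, assuming a shell with 64-bit integer comparison. The function name `is_valid_limit_value` is hypothetical, and the server remains the authority on what it accepts.

```bash
# Hypothetical helper: succeeds for null or an integer in 0..9007199254740991.
is_valid_limit_value() {
  case "$1" in
    null|0) return 0 ;;
    # Reject empty input, leading zeros (invalid JSON numbers), and non-digits.
    ''|0*|*[!0-9]*) return 1 ;;
  esac
  # The length check keeps very long inputs from overflowing the comparison.
  [ "${#1}" -le 16 ] && [ "$1" -le 9007199254740991 ]
}
```

The maximum equals 2^53 - 1, the largest safe integer for IEEE 754 double-precision numbers.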

### Workspace Rate Limit Value

- `WorkspaceRateLimitValue object`

  - `type: string`

    The limiter type (for example, `requests_per_minute` or `input_tokens_per_minute_cache_aware`).

  - `org_limit: number or null`

    The organization-level value for the same limiter type, for reference. `null` when the organization has no limit configured for this limiter type.

  - `source: WorkspaceRateLimitWorkspaceSource or WorkspaceRateLimitOrganizationSource`

    Where `value` comes from. `organization` values are listed only when `include_inherited` is `true`, and then `value` equals `org_limit`.

    - `WorkspaceRateLimitWorkspaceSource object`

      - `type: "workspace"`

        Always `workspace`: a workspace-level override is stored.

        default: workspace

    - `WorkspaceRateLimitOrganizationSource object`

      - `type: "organization"`

        Always `organization`: no workspace-level override is stored, so the organization's value applies.

        default: organization

  - `value: number`

    The workspace's value for this limiter type: the workspace-level override when `source.type` is `workspace`, otherwise the organization's value.
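
Combining `source`, `value`, and `org_limit` makes it possible to spot overrides that are stored above the organization's limit. A sketch, assuming `jq` is installed; the function name `capped_overrides` and the output format are illustrative.

```bash
# Hypothetical helper: reads a list response on stdin and prints each
# workspace override whose value exceeds the organization's limit.
capped_overrides() {
  # Inherited values equal org_limit, and a null org_limit has nothing to
  # compare against, so both cases are filtered out.
  jq -r '.data[]
    | .rate_limit_id as $id
    | .limits[]
    | select(.source.type == "workspace" and .org_limit != null and .value > .org_limit)
    | "\($id) \(.type) \(.value) > \(.org_limit)"'
}
```

For any row printed, `org_limit` is the lower value and is therefore the one enforced.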

### Workspace Rate Limit Workspace Source

- `WorkspaceRateLimitWorkspaceSource object`

  - `type: "workspace"`

    Always `workspace`: a workspace-level override is stored.

    default: workspace