---
title: Rate Limits
url: https://platform.claude.com/docs/en/api/organization/rate_limits
---

# Rate Limits

## List Organization Rate Limits

**GET** `/v1/organizations/rate_limits`

List Messages API rate limits for your organization.

Each entry corresponds to one rate-limit group (either a model family
or an API-surface category such as the Message Batches API or the web
search tool) and contains the set of limiter values that apply to it.

When `limit` is omitted, every matching entry is returned in a single
page. When `limit` truncates the result, pass the response's `next_page`
value as the `page` parameter to fetch the remaining entries.
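
A minimal sketch of that pagination loop, assuming `curl` and `jq` are installed and `ANTHROPIC_API_KEY` is set. The function name `list_all_rate_limits` and the default page size of `100` are hypothetical; the URL and headers come from this page's request example.

```bash
# Hypothetical helper: print every rate-limit entry, one JSON object per line.
# Assumes curl and jq are installed and ANTHROPIC_API_KEY is set.
list_all_rate_limits() {
  local page_size="${1:-100}" # illustrative default; valid range is 1 to 1000
  local cursor=""
  local body

  while :; do
    # Rebuild the query arguments, adding `page` only once a cursor exists.
    set -- --data-urlencode "limit=$page_size"
    if [ -n "$cursor" ]; then
      set -- "$@" --data-urlencode "page=$cursor"
    fi

    # --get moves the encoded data into the query string; --fail turns HTTP errors into a nonzero exit.
    body=$(curl --silent --show-error --fail --get \
      https://api.anthropic.com/v1/organizations/rate_limits \
      -H 'anthropic-version: 2026-10-21' \
      -H "Authorization: Bearer $ANTHROPIC_API_KEY" \
      "$@") || return 1

    printf '%s\n' "$body" | jq -c '.data[]' || return 1

    # A null next_page yields an empty string, which ends the loop.
    cursor=$(printf '%s\n' "$body" | jq -r '.next_page // empty')
    [ -n "$cursor" ] || break
  done
}
```

For example, `list_all_rate_limits 10` requests up to ten entries per page. The cursor is URL-encoded and passed back unchanged because it is opaque.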

### Query parameters

- `group_type: optional "batch" or "files" or "model_group" or 3 more`

  Return only entries whose `group.type` matches this value.

  - `"batch"`

  - `"files"`

  - `"model_group"`

  - `"skills"`

  - `"token_count"`

  - `"web_search"`

- `limit: optional number`

  Maximum number of items to return per page. Ranges from `1` to `1000`.

  When omitted, every remaining entry is returned in a single page and `next_page` is `null`.

  minimum: 1, maximum: 1000

- `model: optional string`

  Return only the single entry that contains this model. Accepts full model names and aliases. Returns HTTP 404 if the model is not found or has no rate limits for this organization.

- `page: optional string`

  Opaque cursor from a previous response's `next_page`.
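
Because the `model` filter can return 404, callers may want to handle that case separately from other failures. A minimal sketch, assuming `curl` is installed and `ANTHROPIC_API_KEY` is set; the function name `get_model_rate_limit` and its exit codes are hypothetical.

```bash
# Hypothetical helper: print the response body for one model name or alias.
# Illustrative exit codes: 0 = found, 2 = HTTP 404, 1 = any other failure.
get_model_rate_limit() {
  local model="$1"
  local response http_status

  # --write-out appends the HTTP status code on its own final line.
  response=$(curl --silent --show-error --get \
    --write-out '\n%{http_code}' \
    https://api.anthropic.com/v1/organizations/rate_limits \
    -H 'anthropic-version: 2026-10-21' \
    -H "Authorization: Bearer $ANTHROPIC_API_KEY" \
    --data-urlencode "model=$model") || return 1

  http_status=$(printf '%s\n' "$response" | tail -n 1)
  case "$http_status" in
    200)
      # Drop the status line and print only the body.
      printf '%s\n' "$response" | sed '$d'
      ;;
    404)
      echo "Model not found or has no rate limits: $model" >&2
      return 2
      ;;
    *)
      echo "Unexpected HTTP status: $http_status" >&2
      return 1
      ;;
  esac
}
```

The same `--data-urlencode` pattern applies to the other query parameters, for example `--data-urlencode "group_type=batch"`.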

### Headers

- `"anthropic-version": optional string`

  The version of the Claude API you want to use.

  For details and the version history, see [Versioning](https://platform.claude.com/docs/en/api/versioning?sdk=http).

### Returns

- `data: array of OrganizationRateLimit`

  Rate-limit entries for the organization, one per group.

  - `type: "rate_limit"`

    Object type. Always `rate_limit` for organization rate-limit entries.

    default: rate_limit

  - `id: string`

    Identifier of this rate-limit entry. It is stable within the organization and differs between organizations; the group's own identifier is `group.id`. Pass this entry `id` (not `group.id`) as `rate_limit_id` to set a workspace's overrides for this group.

  - `group: OrganizationRateLimitModelGroup or OrganizationRateLimitBatchGroup or OrganizationRateLimitTokenCountGroup or 3 more`

    The rate-limit group this entry's limits apply to.

    - `OrganizationRateLimitModelGroup object`

      - `type: "model_group"`

        Always `model_group`: a family of models.

        default: model_group

      - `id: string`

        Opaque identifier of the rate-limit group (for example, `rlg_01VPTCmyiu5ZLsWkcxYG2pY8`). It is the same in every organization and never changes, unlike the entry's own identifier, which differs per organization.

      - `display_name: string`

        Human-readable name of the model group (for example, `Claude Sonnet 4.x`). For display only; it may change.

    - `OrganizationRateLimitBatchGroup object`

      - `type: "batch"`

        Always `batch`: the Message Batches API.

        default: batch

      - `id: string`

        Opaque identifier of the rate-limit group (for example, `rlg_01VPTCmyiu5ZLsWkcxYG2pY8`). It is the same in every organization and never changes, unlike the entry's own identifier, which differs per organization.

    - `OrganizationRateLimitTokenCountGroup object`

      - `type: "token_count"`

        Always `token_count`: the Token Count API.

        default: token_count

      - `id: string`

        Opaque identifier of the rate-limit group (for example, `rlg_01VPTCmyiu5ZLsWkcxYG2pY8`). It is the same in every organization and never changes, unlike the entry's own identifier, which differs per organization.

    - `OrganizationRateLimitFilesGroup object`

      - `type: "files"`

        Always `files`: the Files API.

        default: files

      - `id: string`

        Opaque identifier of the rate-limit group (for example, `rlg_01VPTCmyiu5ZLsWkcxYG2pY8`). It is the same in every organization and never changes, unlike the entry's own identifier, which differs per organization.

    - `OrganizationRateLimitSkillsGroup object`

      - `type: "skills"`

        Always `skills`: the Skills API.

        default: skills

      - `id: string`

        Opaque identifier of the rate-limit group (for example, `rlg_01VPTCmyiu5ZLsWkcxYG2pY8`). It is the same in every organization and never changes, unlike the entry's own identifier, which differs per organization.

    - `OrganizationRateLimitWebSearchGroup object`

      - `type: "web_search"`

        Always `web_search`: the Messages API web search tool.

        default: web_search

      - `id: string`

        Opaque identifier of the rate-limit group (for example, `rlg_01VPTCmyiu5ZLsWkcxYG2pY8`). It is the same in every organization and never changes, unlike the entry's own identifier, which differs per organization.

  - `limits: array of OrganizationRateLimitValue`

    The limiter values that apply to this group.

    - `type: string`

      The limiter type (for example, `requests_per_minute` or `input_tokens_per_minute_cache_aware`).

    - `value: number`

      The configured limit value for this limiter type.

  - `models: array of string or null`

    Model names this entry's limits apply to, including aliases. `null` when `group.type` is not `"model_group"`. The list covers the models your organization has access to, so it can differ between organizations.

- `next_page: string or null`

  Opaque cursor for the next page of results, or `null` when no entries remain beyond this response.
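
Each entry nests a `limits` array, so one way to scan a response is to flatten it into one row per limiter. A minimal sketch, assuming `jq` is installed; the function name `summarize_rate_limits`, the column order, and the `-` placeholder are hypothetical choices.

```bash
# Hypothetical helper: read a response body on stdin and print one
# tab-separated row per limiter: entry id, group type, display name, limiter type, value.
summarize_rate_limits() {
  jq -r '
    .data[]
    | . as $entry
    | .limits[]
    # Only model groups have display_name, so other groups fall back to "-".
    | [$entry.id, $entry.group.type, ($entry.group.display_name // "-"), .type, .value]
    | @tsv'
}
```

For example, with a response saved to a file named `response.json` (an assumed name), run `summarize_rate_limits < response.json`.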

### Example

```bash
curl https://api.anthropic.com/v1/organizations/rate_limits \
    -H 'anthropic-version: 2026-10-21' \
    -H "Authorization: Bearer $ANTHROPIC_API_KEY"
```

#### Response (200)

```json
{
  "data": [
    {
      "id": "id",
      "group": {
        "id": "id",
        "display_name": "display_name",
        "type": "model_group"
      },
      "limits": [
        {
          "type": "type",
          "value": 0
        }
      ],
      "models": [
        "string"
      ],
      "type": "rate_limit"
    }
  ],
  "next_page": "next_page"
}
```

### Example (Claude Platform on AWS)

```bash
curl "https://aws-external-anthropic.$AWS_REGION.api.aws/v1/organizations/rate_limits" \
    -H 'anthropic-version: 2026-10-21' \
    --aws-sigv4 "aws:amz:$AWS_REGION:aws-external-anthropic" \
    --user "$AWS_ACCESS_KEY_ID:$AWS_SECRET_ACCESS_KEY" \
    -H "x-amz-security-token: $AWS_SESSION_TOKEN" \
    -H "anthropic-workspace-id: $ANTHROPIC_AWS_WORKSPACE_ID"
```

### Example (Google Cloud, Anthropic managed)

```bash
curl "https://claude.googleapis.com/v1/projects/$ANTHROPIC_GOOGLE_CLOUD_PROJECT/locations/global/claudeOrganization/invoke/v1/organizations/rate_limits" \
    -H 'anthropic-version: 2026-10-21' \
    -H "Authorization: Bearer $(gcloud auth application-default print-access-token)"
```

## Domain types

### Organization Rate Limit

- `OrganizationRateLimit object`

  - `type: "rate_limit"`

    Object type. Always `rate_limit` for organization rate-limit entries.

    default: rate_limit

  - `id: string`

    Identifier of this rate-limit entry. It is stable within the organization and differs between organizations; the group's own identifier is `group.id`. Pass this entry `id` (not `group.id`) as `rate_limit_id` to set a workspace's overrides for this group.

  - `group: OrganizationRateLimitModelGroup or OrganizationRateLimitBatchGroup or OrganizationRateLimitTokenCountGroup or 3 more`

    The rate-limit group this entry's limits apply to.

    - `OrganizationRateLimitModelGroup object`

      - `type: "model_group"`

        Always `model_group`: a family of models.

        default: model_group

      - `id: string`

        Opaque identifier of the rate-limit group (for example, `rlg_01VPTCmyiu5ZLsWkcxYG2pY8`). It is the same in every organization and never changes, unlike the entry's own identifier, which differs per organization.

      - `display_name: string`

        Human-readable name of the model group (for example, `Claude Sonnet 4.x`). For display only; it may change.

    - `OrganizationRateLimitBatchGroup object`

      - `type: "batch"`

        Always `batch`: the Message Batches API.

        default: batch

      - `id: string`

        Opaque identifier of the rate-limit group (for example, `rlg_01VPTCmyiu5ZLsWkcxYG2pY8`). It is the same in every organization and never changes, unlike the entry's own identifier, which differs per organization.

    - `OrganizationRateLimitTokenCountGroup object`

      - `type: "token_count"`

        Always `token_count`: the Token Count API.

        default: token_count

      - `id: string`

        Opaque identifier of the rate-limit group (for example, `rlg_01VPTCmyiu5ZLsWkcxYG2pY8`). It is the same in every organization and never changes, unlike the entry's own identifier, which differs per organization.

    - `OrganizationRateLimitFilesGroup object`

      - `type: "files"`

        Always `files`: the Files API.

        default: files

      - `id: string`

        Opaque identifier of the rate-limit group (for example, `rlg_01VPTCmyiu5ZLsWkcxYG2pY8`). It is the same in every organization and never changes, unlike the entry's own identifier, which differs per organization.

    - `OrganizationRateLimitSkillsGroup object`

      - `type: "skills"`

        Always `skills`: the Skills API.

        default: skills

      - `id: string`

        Opaque identifier of the rate-limit group (for example, `rlg_01VPTCmyiu5ZLsWkcxYG2pY8`). It is the same in every organization and never changes, unlike the entry's own identifier, which differs per organization.

    - `OrganizationRateLimitWebSearchGroup object`

      - `type: "web_search"`

        Always `web_search`: the Messages API web search tool.

        default: web_search

      - `id: string`

        Opaque identifier of the rate-limit group (for example, `rlg_01VPTCmyiu5ZLsWkcxYG2pY8`). It is the same in every organization and never changes, unlike the entry's own identifier, which differs per organization.

  - `limits: array of OrganizationRateLimitValue`

    The limiter values that apply to this group.

    - `type: string`

      The limiter type (for example, `requests_per_minute` or `input_tokens_per_minute_cache_aware`).

    - `value: number`

      The configured limit value for this limiter type.

  - `models: array of string or null`

    Model names this entry's limits apply to, including aliases. `null` when `group.type` is not `"model_group"`. The list covers the models your organization has access to, so it can differ between organizations.
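
If you already have a full list response, you can find the entry `id` to use as `rate_limit_id` for a given model without another request. A minimal sketch, assuming `jq` is installed; the function name `rate_limit_id_for_model` is hypothetical.

```bash
# Hypothetical helper: read a list response on stdin and print the entry id
# whose `models` array contains the given model name or alias.
rate_limit_id_for_model() {
  jq -r --arg model "$1" '
    .data[]
    # models is null for non-model groups, so treat null as an empty array.
    | select(any((.models // [])[]; . == $model))
    # Print the entry id, not group.id.
    | .id'
}
```

The function prints nothing when no entry lists the model, which can happen because `models` only covers models your organization has access to.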

### Organization Rate Limit Batch Group

- `OrganizationRateLimitBatchGroup object`

  - `type: "batch"`

    Always `batch`: the Message Batches API.

    default: batch

  - `id: string`

    Opaque identifier of the rate-limit group (for example, `rlg_01VPTCmyiu5ZLsWkcxYG2pY8`). It is the same in every organization and never changes, unlike the entry's own identifier, which differs per organization.

### Organization Rate Limit Files Group

- `OrganizationRateLimitFilesGroup object`

  - `type: "files"`

    Always `files`: the Files API.

    default: files

  - `id: string`

    Opaque identifier of the rate-limit group (for example, `rlg_01VPTCmyiu5ZLsWkcxYG2pY8`). It is the same in every organization and never changes, unlike the entry's own identifier, which differs per organization.

### Organization Rate Limit Model Group

- `OrganizationRateLimitModelGroup object`

  - `type: "model_group"`

    Always `model_group`: a family of models.

    default: model_group

  - `id: string`

    Opaque identifier of the rate-limit group (for example, `rlg_01VPTCmyiu5ZLsWkcxYG2pY8`). It is the same in every organization and never changes, unlike the entry's own identifier, which differs per organization.

  - `display_name: string`

    Human-readable name of the model group (for example, `Claude Sonnet 4.x`). For display only; it may change.
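
Since the group `id` is the same in every organization while `display_name` may change, the group `id` is the safer key for matching entries. A minimal sketch that pairs model groups across two organizations, assuming `jq` is installed and each organization's list response is saved to its own file; the function name `match_model_groups` and the output columns are hypothetical.

```bash
# Hypothetical helper: print model groups present in both saved responses as
# tab-separated rows: group id, display name, entry id in file 1, entry id in file 2.
match_model_groups() {
  jq -rn --slurpfile a "$1" --slurpfile b "$2" '
    # Index the second response by the stable group id.
    ($b[0].data | map({key: .group.id, value: .}) | from_entries) as $other
    | $a[0].data[]
    | select(.group.type == "model_group" and $other[.group.id] != null)
    # display_name is printed as a label only and is never used for matching.
    | [.group.id, .group.display_name, .id, $other[.group.id].id]
    | @tsv'
}
```

For example, `match_model_groups org_a.json org_b.json` (assumed file names) still pairs a group whose display name changed between the two saved responses.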

### Organization Rate Limit Skills Group

- `OrganizationRateLimitSkillsGroup object`

  - `type: "skills"`

    Always `skills`: the Skills API.

    default: skills

  - `id: string`

    Opaque identifier of the rate-limit group (for example, `rlg_01VPTCmyiu5ZLsWkcxYG2pY8`). It is the same in every organization and never changes, unlike the entry's own identifier, which differs per organization.

### Organization Rate Limit Token Count Group

- `OrganizationRateLimitTokenCountGroup object`

  - `type: "token_count"`

    Always `token_count`: the Token Count API.

    default: token_count

  - `id: string`

    Opaque identifier of the rate-limit group (for example, `rlg_01VPTCmyiu5ZLsWkcxYG2pY8`). It is the same in every organization and never changes, unlike the entry's own identifier, which differs per organization.

### Organization Rate Limit Value

- `OrganizationRateLimitValue object`

  - `type: string`

    The limiter type (for example, `requests_per_minute` or `input_tokens_per_minute_cache_aware`).

  - `value: number`

    The configured limit value for this limiter type.
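
Limiter values are stored as `type` and `value` pairs, so reading one means selecting by `type`. A minimal sketch that reads `requests_per_minute` from a single entry and converts it to an even delay between requests, assuming `jq` is installed and the value is a positive integer. Both function names are hypothetical, and even spacing is a client-side choice, not a description of how the API enforces the limit.

```bash
# Hypothetical helper: read one rate-limit entry on stdin and print the value
# of the limiter whose type matches the first argument.
limit_value() {
  jq -r --arg limiter "$1" '.limits[] | select(.type == $limiter) | .value'
}

# Hypothetical helper: read one entry on stdin and print the delay in
# milliseconds that spreads requests evenly over one minute.
request_interval_ms() {
  local rpm
  rpm=$(limit_value requests_per_minute) || return 1

  # Assumption: the value is a positive integer; reject anything else.
  case "$rpm" in
    '' | 0 | *[!0-9]*)
      echo "No usable requests_per_minute value" >&2
      return 1
      ;;
  esac

  # Integer ceiling of 60000 / rpm, so rounding never shortens the delay.
  echo $(( (60000 + rpm - 1) / rpm ))
}
```

With an illustrative `requests_per_minute` value of 50, the delay is 60000 / 50 = 1200 ms.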

### Organization Rate Limit Web Search Group

- `OrganizationRateLimitWebSearchGroup object`

  - `type: "web_search"`

    Always `web_search`: the Messages API web search tool.

    default: web_search

  - `id: string`

    Opaque identifier of the rate-limit group (for example, `rlg_01VPTCmyiu5ZLsWkcxYG2pY8`). It is the same in every organization and never changes, unlike the entry's own identifier, which differs per organization.