---
title: RBAC Groups
url: https://platform.claude.com/docs/en/api/organization/rbac_groups
---

# RBAC Groups

## Create RBAC Group

**POST** `/v1/organizations/rbac_groups`

Create an RBAC Group in the Claude Enterprise tenant. Groups created via the API have source type `"direct"`.

The RBAC Groups API is available to Claude Enterprise organizations only.

### Headers

- `"anthropic-version": optional string`

  The version of the Claude API you want to use.

  Read more in the [versioning and version history documentation](https://platform.claude.com/docs/en/api/versioning?sdk=http).

### Body parameters

- `name: string`

  Name of the RBAC Group. Names are not required to be unique.

  minLength: 1, maxLength: 255

### Returns

- `RBACGroup object`

  - `type: "rbac_group"`

    Object type.

    For RBAC Groups, this is always `"rbac_group"`.

    default: rbac_group

  - `id: string`

    ID of the RBAC Group.

  - `created_at: string`

    RFC 3339 timestamp of when the RBAC Group was created.

    format: date-time

  - `name: string`

    Name of the RBAC Group. Names are not required to be unique.

  - `role_ids: array of string or null`

    RBAC Role IDs attached to this RBAC Group. Role attachment is managed in the admin settings and is read-only in this API. `null` means role data was temporarily unavailable, not that the group has no roles; retry to get the actual list, which may be empty.

  - `source_type: "direct" or "scim"`

    How the RBAC Group was created: `"direct"` for groups created directly (for example, in the organization's admin settings), `"scim"` for groups provisioned by the identity provider.

    - `"direct"`

    - `"scim"`

  - `updated_at: string`

    RFC 3339 timestamp of when the RBAC Group was last updated.

    format: date-time

### Errors

Any method can also return the general [HTTP errors](https://platform.claude.com/docs/en/api/errors?sdk=http).

Each code below is the value of `error.details.error_code` in the response body.

- `sandbox_egress_restricted` (HTTP status 403)

  The request came from a Claude sandbox with restricted network access, and such sandboxes are not allowed to make this request. Send it from outside the sandbox, or from a sandbox with unrestricted network access.

### Example

```bash
curl https://api.anthropic.com/v1/organizations/rbac_groups \
    -H 'Content-Type: application/json' \
    -H 'anthropic-version: 2026-10-21' \
    -H "Authorization: Bearer $ANTHROPIC_API_KEY" \
    -d '{
          "name": "Engineering"
        }'
```

#### Response (200)

```json
{
  "id": "rbac_group_012rppKaSVsmTo6NqRDXQXNF",
  "created_at": "2024-10-30T23:58:27.427722Z",
  "name": "Engineering",
  "role_ids": [
    "rbac_role_016J8xVtKpDq3Wy9ZmN2hR4s"
  ],
  "source_type": "direct",
  "type": "rbac_group",
  "updated_at": "2024-10-30T23:58:27.427722Z"
}
```
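
A minimal sketch of creating a group from a script and capturing its `id` for later calls. It checks the documented `name` length limits before sending the request. The function name `create_rbac_group` is hypothetical, and the `grep`/`cut` extraction is a lightweight stand-in for a real JSON parser that assumes the response shape shown above.

```bash
# Hypothetical helper: create a group and print its ID.
create_rbac_group() {
  local name="$1" escaped response
  # Check the documented limits (minLength: 1, maxLength: 255).
  if [ "${#name}" -lt 1 ] || [ "${#name}" -gt 255 ]; then
    echo "name must be 1 to 255 characters" >&2
    return 1
  fi
  # Escape backslashes and double quotes for JSON (assumes no control characters).
  escaped=$(printf '%s' "$name" | sed 's/\\/\\\\/g; s/"/\\"/g')
  response=$(curl -sS --fail https://api.anthropic.com/v1/organizations/rbac_groups \
      -H 'Content-Type: application/json' \
      -H 'anthropic-version: 2026-10-21' \
      -H "Authorization: Bearer $ANTHROPIC_API_KEY" \
      -d "{\"name\": \"$escaped\"}") || return 1
  # Print the value of the "id" field.
  printf '%s\n' "$response" | grep -o '"id": *"[^"]*"' | cut -d'"' -f4
}
```

For example, `RBAC_GROUP_ID=$(create_rbac_group Engineering)`. Because names need not be unique, store the returned ID rather than looking the group up by name later.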

## List RBAC Groups

**GET** `/v1/organizations/rbac_groups`

List RBAC Groups in the Claude Enterprise tenant.

The RBAC Groups API is available to Claude Enterprise organizations only.

### Query parameters

- `limit: optional number`

  Number of items to return per page.

  Defaults to `20`. Ranges from `1` to `1000`.

  default: 20, minimum: 1, maximum: 1000

- `page: optional string`

  Optionally set to the `next_page` token from the previous response.

### Headers

- `"anthropic-version": optional string`

  The version of the Claude API you want to use.

  Read more in the [versioning and version history documentation](https://platform.claude.com/docs/en/api/versioning?sdk=http).

### Returns

- `data: array of RBACGroup`

  - `type: "rbac_group"`

    Object type.

    For RBAC Groups, this is always `"rbac_group"`.

    default: rbac_group

  - `id: string`

    ID of the RBAC Group.

  - `created_at: string`

    RFC 3339 timestamp of when the RBAC Group was created.

    format: date-time

  - `name: string`

    Name of the RBAC Group. Names are not required to be unique.

  - `role_ids: array of string or null`

    RBAC Role IDs attached to this RBAC Group. Role attachment is managed in the admin settings and is read-only in this API. `null` means role data was temporarily unavailable, not that the group has no roles; retry to get the actual list, which may be empty.

  - `source_type: "direct" or "scim"`

    How the RBAC Group was created: `"direct"` for groups created directly (for example, in the organization's admin settings), `"scim"` for groups provisioned by the identity provider.

    - `"direct"`

    - `"scim"`

  - `updated_at: string`

    RFC 3339 timestamp of when the RBAC Group was last updated.

    format: date-time

- `has_more: boolean`

  Indicates whether there are more results in the requested page direction.

- `next_page: string or null`

  Token to provide as `page` in the subsequent request to retrieve the next page of data.

### Example

```bash
curl https://api.anthropic.com/v1/organizations/rbac_groups \
    -H 'anthropic-version: 2026-10-21' \
    -H "Authorization: Bearer $ANTHROPIC_API_KEY"
```

#### Response (200)

```json
{
  "data": [
    {
      "id": "rbac_group_012rppKaSVsmTo6NqRDXQXNF",
      "created_at": "2024-10-30T23:58:27.427722Z",
      "name": "Engineering",
      "role_ids": [
        "rbac_role_016J8xVtKpDq3Wy9ZmN2hR4s"
      ],
      "source_type": "direct",
      "type": "rbac_group",
      "updated_at": "2024-10-30T23:58:27.427722Z"
    }
  ],
  "has_more": false,
  "next_page": "eyJjdXJzb3IiOiAicmJhY19ncm91cF8wMSJ9"
}
```
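
One way to walk every page is to pass each response's `next_page` token back as `page`. The sketch below prints every group ID; `list_rbac_group_ids` is a hypothetical name, the `grep`/`cut` extraction stands in for a JSON parser, and stopping on either `has_more` being false or a missing token is an assumption about how to detect the last page.

```bash
# Hypothetical helper: print the ID of every RBAC Group, one per line.
list_rbac_group_ids() {
  local page="" response
  while :; do
    # Build the query string; add "page" only after the first request.
    set -- --data-urlencode 'limit=1000'
    if [ -n "$page" ]; then
      set -- "$@" --data-urlencode "page=$page"
    fi
    # -G sends the encoded data as query parameters on a GET request.
    response=$(curl -sS --fail -G https://api.anthropic.com/v1/organizations/rbac_groups \
        "$@" \
        -H 'anthropic-version: 2026-10-21' \
        -H "Authorization: Bearer $ANTHROPIC_API_KEY") || return 1
    printf '%s\n' "$response" | grep -o '"id": *"[^"]*"' | cut -d'"' -f4
    # Assumption: has_more false, or no next_page token, marks the last page.
    printf '%s\n' "$response" | grep -q '"has_more": *true' || break
    page=$(printf '%s\n' "$response" | grep -o '"next_page": *"[^"]*"' | cut -d'"' -f4)
    [ -n "$page" ] || break
  done
}
```

Requesting the maximum `limit` of `1000` keeps the number of round trips low.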

## Get RBAC Group

**GET** `/v1/organizations/rbac_groups/{rbac_group_id}`

Retrieve an RBAC Group by ID.

The RBAC Groups API is available to Claude Enterprise organizations only.

### Path parameters

- `rbac_group_id: string`

  ID of the RBAC Group.

### Headers

- `"anthropic-version": optional string`

  The version of the Claude API you want to use.

  Read more in the [versioning and version history documentation](https://platform.claude.com/docs/en/api/versioning?sdk=http).

### Returns

- `RBACGroup object`

  - `type: "rbac_group"`

    Object type.

    For RBAC Groups, this is always `"rbac_group"`.

    default: rbac_group

  - `id: string`

    ID of the RBAC Group.

  - `created_at: string`

    RFC 3339 timestamp of when the RBAC Group was created.

    format: date-time

  - `name: string`

    Name of the RBAC Group. Names are not required to be unique.

  - `role_ids: array of string or null`

    RBAC Role IDs attached to this RBAC Group. Role attachment is managed in the admin settings and is read-only in this API. `null` means role data was temporarily unavailable, not that the group has no roles; retry to get the actual list, which may be empty.

  - `source_type: "direct" or "scim"`

    How the RBAC Group was created: `"direct"` for groups created directly (for example, in the organization's admin settings), `"scim"` for groups provisioned by the identity provider.

    - `"direct"`

    - `"scim"`

  - `updated_at: string`

    RFC 3339 timestamp of when the RBAC Group was last updated.

    format: date-time

### Example

```bash
curl "https://api.anthropic.com/v1/organizations/rbac_groups/$RBAC_GROUP_ID" \
    -H 'anthropic-version: 2026-10-21' \
    -H "Authorization: Bearer $ANTHROPIC_API_KEY"
```

#### Response (200)

```json
{
  "id": "rbac_group_012rppKaSVsmTo6NqRDXQXNF",
  "created_at": "2024-10-30T23:58:27.427722Z",
  "name": "Engineering",
  "role_ids": [
    "rbac_role_016J8xVtKpDq3Wy9ZmN2hR4s"
  ],
  "source_type": "direct",
  "type": "rbac_group",
  "updated_at": "2024-10-30T23:58:27.427722Z"
}
```
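
Since a `null` value for `role_ids` signals temporarily unavailable data, a client may want to retry until it gets an array. A minimal sketch follows; the function name `get_rbac_group_with_roles`, the three attempts, and the delay schedule are assumptions, not documented recommendations.

```bash
# Hypothetical helper: print the group JSON once role_ids is not null.
get_rbac_group_with_roles() {
  local id="$1" attempt response
  # Assumption: three attempts, sleeping 1s then 2s between them.
  for attempt in 1 2 3; do
    response=$(curl -sS --fail "https://api.anthropic.com/v1/organizations/rbac_groups/$id" \
        -H 'anthropic-version: 2026-10-21' \
        -H "Authorization: Bearer $ANTHROPIC_API_KEY") || return 1
    # An array (even an empty one) is a real answer; null is not.
    if ! printf '%s\n' "$response" | grep -q '"role_ids": *null'; then
      printf '%s\n' "$response"
      return 0
    fi
    if [ "$attempt" -lt 3 ]; then
      sleep "$attempt"
    fi
  done
  echo "role data still unavailable for $id" >&2
  return 1
}
```

Failing after the last attempt keeps callers from mistaking missing role data for a group with no roles.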

## Update RBAC Group

**POST** `/v1/organizations/rbac_groups/{rbac_group_id}`

Update an RBAC Group's name. Groups provisioned by an identity provider (source type `"scim"`) cannot be modified via the API.

The RBAC Groups API is available to Claude Enterprise organizations only.

### Path parameters

- `rbac_group_id: string`

  ID of the RBAC Group.

### Headers

- `"anthropic-version": optional string`

  The version of the Claude API you want to use.

  Read more in the [versioning and version history documentation](https://platform.claude.com/docs/en/api/versioning?sdk=http).

### Body parameters

- `name: optional string or null`

  Name of the RBAC Group. Names are not required to be unique.

  minLength: 1, maxLength: 255

### Returns

- `RBACGroup object`

  - `type: "rbac_group"`

    Object type.

    For RBAC Groups, this is always `"rbac_group"`.

    default: rbac_group

  - `id: string`

    ID of the RBAC Group.

  - `created_at: string`

    RFC 3339 timestamp of when the RBAC Group was created.

    format: date-time

  - `name: string`

    Name of the RBAC Group. Names are not required to be unique.

  - `role_ids: array of string or null`

    RBAC Role IDs attached to this RBAC Group. Role attachment is managed in the admin settings and is read-only in this API. `null` means role data was temporarily unavailable, not that the group has no roles; retry to get the actual list, which may be empty.

  - `source_type: "direct" or "scim"`

    How the RBAC Group was created: `"direct"` for groups created directly (for example, in the organization's admin settings), `"scim"` for groups provisioned by the identity provider.

    - `"direct"`

    - `"scim"`

  - `updated_at: string`

    RFC 3339 timestamp of when the RBAC Group was last updated.

    format: date-time

### Errors

Any method can also return the general [HTTP errors](https://platform.claude.com/docs/en/api/errors?sdk=http).

Each code below is the value of `error.details.error_code` in the response body.

- `sandbox_egress_restricted` (HTTP status 403)

  The request came from a Claude sandbox with restricted network access, and such sandboxes are not allowed to make this request. Send it from outside the sandbox, or from a sandbox with unrestricted network access.

### Example

```bash
curl "https://api.anthropic.com/v1/organizations/rbac_groups/$RBAC_GROUP_ID" \
    -H 'Content-Type: application/json' \
    -H 'anthropic-version: 2026-10-21' \
    -H "Authorization: Bearer $ANTHROPIC_API_KEY" \
    -d '{
          "name": "Engineering"
        }'
```

#### Response (200)

```json
{
  "id": "rbac_group_012rppKaSVsmTo6NqRDXQXNF",
  "created_at": "2024-10-30T23:58:27.427722Z",
  "name": "Engineering",
  "role_ids": [
    "rbac_role_016J8xVtKpDq3Wy9ZmN2hR4s"
  ],
  "source_type": "direct",
  "type": "rbac_group",
  "updated_at": "2024-10-30T23:58:27.427722Z"
}
```
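
Because `"scim"` groups cannot be modified via the API, a script can check `source_type` before attempting a rename. This is a minimal sketch; `rename_rbac_group` is a hypothetical name, and the `grep` check stands in for a JSON parser.

```bash
# Hypothetical helper: rename a group only if its source type is "direct".
rename_rbac_group() {
  local url="https://api.anthropic.com/v1/organizations/rbac_groups/$1"
  local name="$2" current escaped
  current=$(curl -sS --fail "$url" \
      -H 'anthropic-version: 2026-10-21' \
      -H "Authorization: Bearer $ANTHROPIC_API_KEY") || return 1
  if ! printf '%s\n' "$current" | grep -q '"source_type": *"direct"'; then
    echo "group is not a direct group; skipping rename" >&2
    return 1
  fi
  # Escape backslashes and double quotes for JSON (assumes no control characters).
  escaped=$(printf '%s' "$name" | sed 's/\\/\\\\/g; s/"/\\"/g')
  # -d makes this a POST; the updated group JSON is printed to stdout.
  curl -sS --fail "$url" \
      -H 'Content-Type: application/json' \
      -H 'anthropic-version: 2026-10-21' \
      -H "Authorization: Bearer $ANTHROPIC_API_KEY" \
      -d "{\"name\": \"$escaped\"}"
}
```

For example, `rename_rbac_group "$RBAC_GROUP_ID" Platform`, where `Platform` is an illustrative name.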

## Delete RBAC Group

**DELETE** `/v1/organizations/rbac_groups/{rbac_group_id}`

Delete an RBAC Group. Groups provisioned by an identity provider (source type `"scim"`) cannot be deleted via the API while a directory is connected.

The RBAC Groups API is available to Claude Enterprise organizations only.

### Path parameters

- `rbac_group_id: string`

  ID of the RBAC Group.

### Headers

- `"anthropic-version": optional string`

  The version of the Claude API you want to use.

  Read more in the [versioning and version history documentation](https://platform.claude.com/docs/en/api/versioning?sdk=http).

### Returns

- `DeletedRBACGroup object`

  - `type: "rbac_group_deleted"`

    Deleted object type.

    For RBAC Groups, this is always `"rbac_group_deleted"`.

    default: rbac_group_deleted

  - `rbac_group_id: string`

    ID of the RBAC Group.

  - `id: string`

    **Deprecated**: Use `rbac_group_id` instead; `id` always has the same value.

    ID of the RBAC Group.

### Errors

Any method can also return the general [HTTP errors](https://platform.claude.com/docs/en/api/errors?sdk=http).

Each code below is the value of `error.details.error_code` in the response body.

- `rbac_group_grants_owner_access` (HTTP status 400)

  A role attached to an RBAC Group in the request grants owner access, so this API does not add members to that group (directly or through an invite), remove its members, or delete it. Make the change in the organization's admin settings in Claude.

- `rbac_group_owner_access_unconfirmed` (HTTP status 400)

  The API could not finish checking whether an RBAC Group in the request grants owner access, so it made no change. Retrying the same request will not help. Make the change in the organization's admin settings in Claude.

- `sandbox_egress_restricted` (HTTP status 403)

  The request came from a Claude sandbox with restricted network access, and such sandboxes are not allowed to make this request. Send it from outside the sandbox, or from a sandbox with unrestricted network access.

### Example

```bash
curl "https://api.anthropic.com/v1/organizations/rbac_groups/$RBAC_GROUP_ID" \
    -X DELETE \
    -H 'anthropic-version: 2026-10-21' \
    -H "Authorization: Bearer $ANTHROPIC_API_KEY"
```

#### Response (200)

```json
{
  "id": "rbac_group_012rppKaSVsmTo6NqRDXQXNF",
  "rbac_group_id": "rbac_group_012rppKaSVsmTo6NqRDXQXNF",
  "type": "rbac_group_deleted"
}
```
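
A minimal sketch of confirming a deletion from a script. It treats the `"rbac_group_deleted"` type as the success signal and reads `rbac_group_id` rather than the deprecated `id`. The name `delete_rbac_group` is hypothetical, and the `grep`/`cut` extraction stands in for a JSON parser.

```bash
# Hypothetical helper: delete a group and print the confirmed ID.
delete_rbac_group() {
  local id="$1" response
  # No --fail here, so an error body is kept for the message below.
  response=$(curl -sS "https://api.anthropic.com/v1/organizations/rbac_groups/$id" \
      -X DELETE \
      -H 'anthropic-version: 2026-10-21' \
      -H "Authorization: Bearer $ANTHROPIC_API_KEY") || return 1
  if printf '%s\n' "$response" | grep -q '"type": *"rbac_group_deleted"'; then
    # Prefer rbac_group_id; the id field is deprecated.
    printf '%s\n' "$response" | grep -o '"rbac_group_id": *"[^"]*"' | cut -d'"' -f4
  else
    printf 'delete failed: %s\n' "$response" >&2
    return 1
  fi
}
```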

## Domain types

### Deleted RBAC Group

- `DeletedRBACGroup object`

  - `type: "rbac_group_deleted"`

    Deleted object type.

    For RBAC Groups, this is always `"rbac_group_deleted"`.

    default: rbac_group_deleted

  - `rbac_group_id: string`

    ID of the RBAC Group.

  - `id: string`

    **Deprecated**: Use `rbac_group_id` instead; `id` always has the same value.

    ID of the RBAC Group.

### RBAC Group

- `RBACGroup object`

  - `type: "rbac_group"`

    Object type.

    For RBAC Groups, this is always `"rbac_group"`.

    default: rbac_group

  - `id: string`

    ID of the RBAC Group.

  - `created_at: string`

    RFC 3339 timestamp of when the RBAC Group was created.

    format: date-time

  - `name: string`

    Name of the RBAC Group. Names are not required to be unique.

  - `role_ids: array of string or null`

    RBAC Role IDs attached to this RBAC Group. Role attachment is managed in the admin settings and is read-only in this API. `null` means role data was temporarily unavailable, not that the group has no roles; retry to get the actual list, which may be empty.

  - `source_type: "direct" or "scim"`

    How the RBAC Group was created: `"direct"` for groups created directly (for example, in the organization's admin settings), `"scim"` for groups provisioned by the identity provider.

    - `"direct"`

    - `"scim"`

  - `updated_at: string`

    RFC 3339 timestamp of when the RBAC Group was last updated.

    format: date-time

### RBAC Group Grants Owner Access Error Details

- `RBACGroupGrantsOwnerAccessErrorDetails object`

  - `error_code: "rbac_group_grants_owner_access"`

### RBAC Group Owner Access Unconfirmed Error Details

- `RBACGroupOwnerAccessUnconfirmedErrorDetails object`

  - `error_code: "rbac_group_owner_access_unconfirmed"`

## Errors

### rbac_group_grants_owner_access

HTTP status 400

- `error_code: "rbac_group_grants_owner_access"`

  A role attached to an RBAC Group in the request grants owner access, so this API does not add members to that group (directly or through an invite), remove its members, or delete it. Make the change in the organization's admin settings in Claude.

  - `details: RBACGroupGrantsOwnerAccessErrorDetails`

    - `error_code: "rbac_group_grants_owner_access"`

### rbac_group_owner_access_unconfirmed

HTTP status 400

- `error_code: "rbac_group_owner_access_unconfirmed"`

  The API could not finish checking whether an RBAC Group in the request grants owner access, so it made no change. Retrying the same request will not help. Make the change in the organization's admin settings in Claude.

  - `details: RBACGroupOwnerAccessUnconfirmedErrorDetails`

    - `error_code: "rbac_group_owner_access_unconfirmed"`
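
A client can branch on `error.details.error_code` to decide what to do next. The sketch below maps the codes on this page to a follow-up action; the function name `rbac_error_action` and its output labels are hypothetical, and the sample body is abbreviated to the one field being read.

```bash
# Hypothetical helper: read an error body on stdin and print a follow-up label.
rbac_error_action() {
  local code
  code=$(grep -o '"error_code": *"[^"]*"' | head -n 1 | cut -d'"' -f4)
  case "$code" in
    rbac_group_grants_owner_access|rbac_group_owner_access_unconfirmed)
      # Both codes direct you to the organization's admin settings.
      echo "admin-settings" ;;
    sandbox_egress_restricted)
      # Resend from outside the restricted sandbox.
      echo "change-network" ;;
    *)
      # Any other code, or none: fall back to general HTTP error handling.
      echo "general" ;;
  esac
}

# Abbreviated sample body (assumption: other fields omitted).
echo '{"error": {"details": {"error_code": "rbac_group_owner_access_unconfirmed"}}}' \
  | rbac_error_action   # prints: admin-settings
```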

## RBAC Groups › Members

### List RBAC Group Members

**GET** `/v1/organizations/rbac_groups/{rbac_group_id}/members`

List members of an RBAC Group.

The RBAC Groups API is available to Claude Enterprise organizations only.

#### Path parameters

- `rbac_group_id: string`

  ID of the RBAC Group.

#### Query parameters

- `limit: optional number`

  Number of items to return per page.

  Defaults to `20`. Ranges from `1` to `1000`.

  default: 20, minimum: 1, maximum: 1000

- `page: optional string`

  Optionally set to the `next_page` token from the previous response.

#### Headers

- `"anthropic-version": optional string`

  The version of the Claude API you want to use.

  Read more in the [versioning and version history documentation](https://platform.claude.com/docs/en/api/versioning?sdk=http).

#### Returns

- `data: array of RBACGroupMember`

  - `type: "rbac_group_member"`

    Object type.

    For RBAC Group Members, this is always `"rbac_group_member"`.

    default: rbac_group_member

  - `created_at: string`

    RFC 3339 timestamp of when the User was added to the RBAC Group.

    format: date-time

  - `email: string`

    Email of the User.

  - `rbac_group_id: string`

    ID of the RBAC Group.

  - `user_id: string`

    ID of the User.

- `has_more: boolean`

  Indicates whether there are more results in the requested page direction.

- `next_page: string or null`

  Token to provide as `page` in the subsequent request to retrieve the next page of data.

#### Example

```bash
curl "https://api.anthropic.com/v1/organizations/rbac_groups/$RBAC_GROUP_ID/members" \
    -H 'anthropic-version: 2026-10-21' \
    -H "Authorization: Bearer $ANTHROPIC_API_KEY"
```

##### Response (200)

```json
{
  "data": [
    {
      "created_at": "2024-10-30T23:58:27.427722Z",
      "email": "user@example.com",
      "rbac_group_id": "rbac_group_012rppKaSVsmTo6NqRDXQXNF",
      "type": "rbac_group_member",
      "user_id": "user_01WxYzAbCdEfGhJkMnPqRsTu"
    }
  ],
  "has_more": false,
  "next_page": "eyJjdXJzb3IiOiAicmJhY19ncm91cF8wMSJ9"
}
```
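
One way to check whether a User belongs to a group is to page through the member list and compare `user_id` values. In this minimal sketch, the name `is_rbac_group_member`, its exit codes, and the last-page check are assumptions, and `grep`/`cut` stand in for a JSON parser.

```bash
# Hypothetical helper. Exit codes: 0 member, 1 not a member, 2 request failed.
is_rbac_group_member() {
  local group_id="$1" user_id="$2" page="" response
  while :; do
    # Build the query string; add "page" only after the first request.
    set -- --data-urlencode 'limit=1000'
    if [ -n "$page" ]; then
      set -- "$@" --data-urlencode "page=$page"
    fi
    response=$(curl -sS --fail -G \
        "https://api.anthropic.com/v1/organizations/rbac_groups/$group_id/members" \
        "$@" \
        -H 'anthropic-version: 2026-10-21' \
        -H "Authorization: Bearer $ANTHROPIC_API_KEY") || return 2
    # Exact, whole-line match against each user_id on this page.
    if printf '%s\n' "$response" | grep -o '"user_id": *"[^"]*"' \
        | cut -d'"' -f4 | grep -qxF -- "$user_id"; then
      return 0
    fi
    # Assumption: has_more false, or no next_page token, marks the last page.
    printf '%s\n' "$response" | grep -q '"has_more": *true' || return 1
    page=$(printf '%s\n' "$response" | grep -o '"next_page": *"[^"]*"' | cut -d'"' -f4)
    [ -n "$page" ] || return 1
  done
}
```

The separate exit code for request failures keeps a network error from being read as "not a member".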

### Add RBAC Group Member

**POST** `/v1/organizations/rbac_groups/{rbac_group_id}/members`

Add a User to an RBAC Group. Membership of groups provisioned by an identity provider (source type `"scim"`) cannot be modified via the API.

The RBAC Groups API is available to Claude Enterprise organizations only.

#### Path parameters

- `rbac_group_id: string`

  ID of the RBAC Group.

#### Headers

- `"anthropic-version": optional string`

  The version of the Claude API you want to use.

  Read more in the [versioning and version history documentation](https://platform.claude.com/docs/en/api/versioning?sdk=http).

#### Body parameters

- `user_id: string`

  ID of the User.

#### Returns

- `RBACGroupMember object`

  - `type: "rbac_group_member"`

    Object type.

    For RBAC Group Members, this is always `"rbac_group_member"`.

    default: rbac_group_member

  - `created_at: string`

    RFC 3339 timestamp of when the User was added to the RBAC Group.

    format: date-time

  - `email: string`

    Email of the User.

  - `rbac_group_id: string`

    ID of the RBAC Group.

  - `user_id: string`

    ID of the User.

#### Errors

Any method can also return the general [HTTP errors](https://platform.claude.com/docs/en/api/errors?sdk=http).

Each code below is the value of `error.details.error_code` in the response body.

- `rbac_group_grants_owner_access` (HTTP status 400)

  A role attached to an RBAC Group in the request grants owner access, so this API does not add members to that group (directly or through an invite), remove its members, or delete it. Make the change in the organization's admin settings in Claude.

- `rbac_group_owner_access_unconfirmed` (HTTP status 400)

  The API could not finish checking whether an RBAC Group in the request grants owner access, so it made no change. Retrying the same request will not help. Make the change in the organization's admin settings in Claude.

- `sandbox_egress_restricted` (HTTP status 403)

  The request came from a Claude sandbox with restricted network access, and such sandboxes are not allowed to make this request. Send it from outside the sandbox, or from a sandbox with unrestricted network access.

#### Example

```bash
curl "https://api.anthropic.com/v1/organizations/rbac_groups/$RBAC_GROUP_ID/members" \
    -H 'Content-Type: application/json' \
    -H 'anthropic-version: 2026-10-21' \
    -H "Authorization: Bearer $ANTHROPIC_API_KEY" \
    -d '{
          "user_id": "user_01WxYzAbCdEfGhJkMnPqRsTu"
        }'
```

##### Response (200)

```json
{
  "created_at": "2024-10-30T23:58:27.427722Z",
  "email": "user@example.com",
  "rbac_group_id": "rbac_group_012rppKaSVsmTo6NqRDXQXNF",
  "type": "rbac_group_member",
  "user_id": "user_01WxYzAbCdEfGhJkMnPqRsTu"
}
```
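
The request body takes a single `user_id`, so adding several Users means one call per User. A minimal sketch follows; `add_rbac_group_members` is a hypothetical name, and stopping at the first failure is a design assumption.

```bash
# Hypothetical helper. Usage: add_rbac_group_members GROUP_ID USER_ID...
add_rbac_group_members() {
  local group_id="$1" user_id
  shift
  for user_id in "$@"; do
    # Assumption: user IDs contain no characters that need JSON escaping.
    if ! curl -sS --fail -o /dev/null \
        "https://api.anthropic.com/v1/organizations/rbac_groups/$group_id/members" \
        -H 'Content-Type: application/json' \
        -H 'anthropic-version: 2026-10-21' \
        -H "Authorization: Bearer $ANTHROPIC_API_KEY" \
        -d "{\"user_id\": \"$user_id\"}"; then
      echo "failed to add $user_id; stopping" >&2
      return 1
    fi
    # Report each User as soon as the add succeeds.
    echo "added $user_id"
  done
}
```

Stopping early makes sense for the errors listed above, which concern the group or the request's origin rather than an individual User and so would likely recur on every remaining call.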

### Remove RBAC Group Member

**DELETE** `/v1/organizations/rbac_groups/{rbac_group_id}/members/{user_id}`

Remove a User from an RBAC Group. Membership of groups provisioned by an identity provider (source type `"scim"`) cannot be modified via the API.

The RBAC Groups API is available to Claude Enterprise organizations only.

#### Path parameters

- `rbac_group_id: string`

  ID of the RBAC Group.

- `user_id: string`

  ID of the User.

#### Headers

- `"anthropic-version": optional string`

  The version of the Claude API you want to use.

  Read more in the [versioning and version history documentation](https://platform.claude.com/docs/en/api/versioning?sdk=http).

#### Returns

- `DeletedRBACGroupMember object`

  - `type: "rbac_group_member_deleted"`

    Deleted object type.

    For RBAC Group Members, this is always `"rbac_group_member_deleted"`.

    default: rbac_group_member_deleted

  - `rbac_group_id: string`

    ID of the RBAC Group.

  - `user_id: string`

    ID of the User.

#### Errors

Any method can also return the general [HTTP errors](https://platform.claude.com/docs/en/api/errors?sdk=http).

Each code below is the value of `error.details.error_code` in the response body.

- `rbac_group_grants_owner_access` (HTTP status 400)

  A role attached to an RBAC Group in the request grants owner access, so this API does not add members to that group (directly or through an invite), remove its members, or delete it. Make the change in the organization's admin settings in Claude.

- `rbac_group_owner_access_unconfirmed` (HTTP status 400)

  The API could not finish checking whether an RBAC Group in the request grants owner access, so it made no change. Retrying the same request will not help. Make the change in the organization's admin settings in Claude.

- `sandbox_egress_restricted` (HTTP status 403)

  The request came from a Claude sandbox with restricted network access, and such sandboxes are not allowed to make this request. Send it from outside the sandbox, or from a sandbox with unrestricted network access.

#### Example

```bash
curl "https://api.anthropic.com/v1/organizations/rbac_groups/$RBAC_GROUP_ID/members/$USER_ID" \
    -X DELETE \
    -H 'anthropic-version: 2026-10-21' \
    -H "Authorization: Bearer $ANTHROPIC_API_KEY"
```

##### Response (200)

```json
{
  "rbac_group_id": "rbac_group_012rppKaSVsmTo6NqRDXQXNF",
  "type": "rbac_group_member_deleted",
  "user_id": "user_01WxYzAbCdEfGhJkMnPqRsTu"
}
```
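
The add and remove endpoints can be combined to move a User between two `"direct"` groups. This is a minimal sketch, not a documented operation; `move_rbac_group_member` is a hypothetical name, and the two calls are not atomic.

```bash
# Hypothetical helper. Usage: move_rbac_group_member USER_ID FROM_GROUP_ID TO_GROUP_ID
move_rbac_group_member() {
  local user_id="$1" from_id="$2" to_id="$3"
  local base="https://api.anthropic.com/v1/organizations/rbac_groups"
  # Add to the destination first; stop here if that call fails.
  # Assumption: user IDs contain no characters that need JSON escaping.
  curl -sS --fail -o /dev/null "$base/$to_id/members" \
      -H 'Content-Type: application/json' \
      -H 'anthropic-version: 2026-10-21' \
      -H "Authorization: Bearer $ANTHROPIC_API_KEY" \
      -d "{\"user_id\": \"$user_id\"}" || return 1
  # Then remove from the source group.
  curl -sS --fail -o /dev/null "$base/$from_id/members/$user_id" \
      -X DELETE \
      -H 'anthropic-version: 2026-10-21' \
      -H "Authorization: Bearer $ANTHROPIC_API_KEY"
}
```

Adding before removing means a partial failure leaves the User in both groups rather than in neither; reverse the order if briefly holding both memberships is the greater risk.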