---
title: RBAC Roles
url: https://platform.claude.com/docs/en/api/organization/rbac_roles
---

# RBAC Roles

## List RBAC Roles

**GET** `/v1/organizations/rbac_roles`

List RBAC Roles in the organization.

The RBAC Roles API is available to Claude Enterprise organizations only.

### Query parameters

- `limit: optional number`

  Number of items to return per page.

  Defaults to `20`. Ranges from `1` to `1000`.

  default: 20, minimum: 1, maximum: 1000

- `page: optional string`

  To fetch the next page, set this to the `next_page` token from the previous response.
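
A minimal sketch of sending both query parameters, assuming `curl` is installed and `limit` is a whole number. The function name `list_roles_page` is hypothetical. The URL and headers match this page's request examples.

```bash
# Hypothetical helper. Usage: list_roles_page [LIMIT] [PAGE_TOKEN]
list_roles_page() {
  local limit="${1:-20}" # 20 is the documented default
  local page="${2:-}"

  # Assumption: limit is a whole number, so reject any non-digit character.
  case $limit in
    *[!0-9]*) echo "limit must be a whole number" >&2; return 2 ;;
  esac
  # Enforce the documented range locally instead of spending a request on it.
  if ! { [ "$limit" -ge 1 ] && [ "$limit" -le 1000 ]; }; then
    echo "limit must be between 1 and 1000" >&2
    return 2
  fi

  # Reuse the positional parameters as the list of query arguments.
  set -- --data-urlencode "limit=$limit"
  if [ -n "$page" ]; then
    set -- "$@" --data-urlencode "page=$page"
  fi

  # --get moves the --data-urlencode values into the query string.
  curl --silent --show-error --get \
    https://api.anthropic.com/v1/organizations/rbac_roles "$@" \
    -H 'anthropic-version: 2026-10-21' \
    -H "Authorization: Bearer $ANTHROPIC_API_KEY"
}
```

The page token is URL-encoded rather than pasted into the URL because it is opaque, so a client should not rely on which characters it contains.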

### Headers

- `"anthropic-version": optional string`

  The version of the Claude API you want to use.

  For details, see [versioning and version history](https://platform.claude.com/docs/en/api/versioning?sdk=http).

### Returns

- `data: array of RBACRole`

  - `type: "rbac_role"`

    Object type.

    For RBAC Roles, this is always `"rbac_role"`.

    default: rbac_role

  - `id: string`

    ID of the RBAC Role.

  - `created_at: string`

    RFC 3339 datetime string indicating when the RBAC Role was created.

    format: date-time

  - `display_name: string`

    Name of the RBAC Role. For a built-in role, this is Anthropic's name for the access that the role grants. Anthropic may change this name, so store the role's `id` if you need a lasting reference.

  - `source: RBACRoleSource`

    Whether the RBAC Role is built-in or custom. More values of `type` may be added, so do not treat every role that is not `built_in` as `custom`.

    - `RBACRoleSourceBuiltIn object`

      - `type: "built_in"`

        Anthropic provisions the RBAC Role, and the organization's administrators cannot change or delete it.

        default: built_in

    - `RBACRoleSourceCustom object`

      - `type: "custom"`

        The organization's administrators can change and delete the RBAC Role.

        default: custom

  - `updated_at: string`

    RFC 3339 datetime string indicating when the RBAC Role was last updated.

    format: date-time

- `has_more: boolean`

  Indicates whether there are more results beyond this page.

- `next_page: string or null`

  Opaque cursor for the next page. Pass as the `page` parameter on the next
  request.

### Errors

In addition to the codes below, any method can return the general [HTTP errors](https://platform.claude.com/docs/en/api/errors?sdk=http).

Each code below is the value of `error.details.error_code` in the response body.

- `organization_type_not_supported` (HTTP status 400)

  The endpoint does not support the organization's type. Each endpoint's description says which organization types it supports.

- `parent_organization_required` (HTTP status 400)

  The endpoint serves only organizations that belong to a parent organization, and this organization belongs to none.
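
Both codes share HTTP status 400, so the status alone cannot tell them apart. One way to branch on `error.details.error_code` is sketched here, assuming `jq` is installed. The function names and message strings are hypothetical.

```bash
# Hypothetical helper: read an error body on stdin and print its error code,
# or print nothing when the body has no error.details.error_code.
error_code_of() {
  jq -r '.error.details.error_code? // empty'
}

# Hypothetical helper: map an error code to a short hint (wording is illustrative).
explain_error_code() {
  case ${1:-} in
    organization_type_not_supported)
      echo "this endpoint does not support the organization type" ;;
    parent_organization_required)
      echo "the organization has no parent organization" ;;
    "")
      echo "no error code; check the general HTTP errors" ;;
    *)
      echo "unrecognized error code: $1" ;;
  esac
}
```

With a failed response saved to a hypothetical `error.json`, run `explain_error_code "$(error_code_of < error.json)"`.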

### Example

```bash
curl https://api.anthropic.com/v1/organizations/rbac_roles \
    -H 'anthropic-version: 2026-10-21' \
    -H "Authorization: Bearer $ANTHROPIC_API_KEY"
```

#### Response (200)

```json
{
  "data": [
    {
      "id": "rbac_role_016J8xVtKpDq3Wy9ZmN2hR4s",
      "created_at": "2024-10-30T23:58:27.427722Z",
      "display_name": "Project Editor",
      "source": {
        "type": "built_in"
      },
      "type": "rbac_role",
      "updated_at": "2024-10-30T23:58:27.427722Z"
    }
  ],
  "has_more": true,
  "next_page": "eyJjdXJzb3IiOiAicmJhY19yb2xlXzAxIn0"
}
```
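
Because `has_more` is `true` in this response, the list is incomplete until the client follows `next_page`. A minimal pagination sketch, assuming `curl` and `jq` are installed; `fetch_all_pages` is a hypothetical name.

```bash
# Hypothetical helper: print every item of a paginated endpoint, one JSON object per line.
# Usage: fetch_all_pages /v1/organizations/rbac_roles
fetch_all_pages() {
  local url="https://api.anthropic.com$1"
  local page="" body

  while :; do
    # Send the page parameter only once a cursor is known.
    if [ -n "$page" ]; then
      set -- --data-urlencode "page=$page"
    else
      set --
    fi

    # --fail makes curl exit non-zero on HTTP status 400 and above.
    body=$(curl --silent --show-error --fail --get "$url" \
      --data-urlencode "limit=1000" "$@" \
      -H 'anthropic-version: 2026-10-21' \
      -H "Authorization: Bearer $ANTHROPIC_API_KEY") || return 1

    printf '%s\n' "$body" | jq -c '.data[]'

    # Stop when has_more is false or next_page is null.
    page=$(printf '%s\n' "$body" |
      jq -r 'if .has_more then (.next_page // empty) else empty end')
    [ -n "$page" ] || break
  done
}
```

The permissions endpoint returns the same `data`, `has_more`, and `next_page` fields, so the helper should also work with `"/v1/organizations/rbac_roles/$RBAC_ROLE_ID/permissions"`.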

## Get RBAC Role

**GET** `/v1/organizations/rbac_roles/{rbac_role_id}`

Retrieve an RBAC Role by ID.

The RBAC Roles API is available to Claude Enterprise organizations only.

### Path parameters

- `rbac_role_id: string`

  ID of the RBAC Role.

### Headers

- `"anthropic-version": optional string`

  The version of the Claude API you want to use.

  For details, see [versioning and version history](https://platform.claude.com/docs/en/api/versioning?sdk=http).

### Returns

- `RBACRole object`

  - `type: "rbac_role"`

    Object type.

    For RBAC Roles, this is always `"rbac_role"`.

    default: rbac_role

  - `id: string`

    ID of the RBAC Role.

  - `created_at: string`

    RFC 3339 datetime string indicating when the RBAC Role was created.

    format: date-time

  - `display_name: string`

    Name of the RBAC Role. For a built-in role, this is Anthropic's name for the access that the role grants. Anthropic may change this name, so store the role's `id` if you need a lasting reference.

  - `source: RBACRoleSource`

    Whether the RBAC Role is built-in or custom. More values of `type` may be added, so do not treat every role that is not `built_in` as `custom`.

    - `RBACRoleSourceBuiltIn object`

      - `type: "built_in"`

        Anthropic provisions the RBAC Role, and the organization's administrators cannot change or delete it.

        default: built_in

    - `RBACRoleSourceCustom object`

      - `type: "custom"`

        The organization's administrators can change and delete the RBAC Role.

        default: custom

  - `updated_at: string`

    RFC 3339 datetime string indicating when the RBAC Role was last updated.

    format: date-time

### Errors

In addition to the codes below, any method can return the general [HTTP errors](https://platform.claude.com/docs/en/api/errors?sdk=http).

Each code below is the value of `error.details.error_code` in the response body.

- `organization_type_not_supported` (HTTP status 400)

  The endpoint does not support the organization's type. Each endpoint's description says which organization types it supports.

- `parent_organization_required` (HTTP status 400)

  The endpoint serves only organizations that belong to a parent organization, and this organization belongs to none.

- `rbac_role_not_found` (HTTP status 404)

  No RBAC Role with this ID was found.

### Example

```bash
curl "https://api.anthropic.com/v1/organizations/rbac_roles/$RBAC_ROLE_ID" \
    -H 'anthropic-version: 2026-10-21' \
    -H "Authorization: Bearer $ANTHROPIC_API_KEY"
```

#### Response (200)

```json
{
  "id": "rbac_role_016J8xVtKpDq3Wy9ZmN2hR4s",
  "created_at": "2024-10-30T23:58:27.427722Z",
  "display_name": "Project Editor",
  "source": {
    "type": "built_in"
  },
  "type": "rbac_role",
  "updated_at": "2024-10-30T23:58:27.427722Z"
}
```
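
Since a built-in role's `display_name` can change, a client can store the `id` and look the name up when it needs one. A sketch of that pattern, assuming `curl` and `jq` are installed; the function name `role_display_name` and its exit codes are hypothetical.

```bash
# Hypothetical helper: print the current display name for a stored role ID.
# Illustrative exit codes: 0 found, 3 role not found, 1 any other failure.
role_display_name() {
  local response code body

  # Append the HTTP status on its own line so the error body stays readable.
  response=$(curl --silent --show-error --write-out '\n%{http_code}' \
    "https://api.anthropic.com/v1/organizations/rbac_roles/$1" \
    -H 'anthropic-version: 2026-10-21' \
    -H "Authorization: Bearer $ANTHROPIC_API_KEY") || return 1
  code=$(printf '%s\n' "$response" | tail -n 1) # last line: status
  body=$(printf '%s\n' "$response" | sed '$d')  # everything else: body

  if [ "$code" = 200 ]; then
    printf '%s\n' "$body" | jq -r '.display_name'
  elif [ "$(printf '%s\n' "$body" | jq -r '.error.details.error_code? // empty')" = rbac_role_not_found ]; then
    echo "role $1 was not found" >&2
    return 3
  else
    echo "unexpected HTTP status $code" >&2
    return 1
  fi
}
```

A separate exit code for `rbac_role_not_found` lets the caller handle a stale stored ID (for example, a custom role that administrators deleted) differently from other failures.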

## Domain types

### RBAC Role

- `RBACRole object`

  - `type: "rbac_role"`

    Object type.

    For RBAC Roles, this is always `"rbac_role"`.

    default: rbac_role

  - `id: string`

    ID of the RBAC Role.

  - `created_at: string`

    RFC 3339 datetime string indicating when the RBAC Role was created.

    format: date-time

  - `display_name: string`

    Name of the RBAC Role. For a built-in role, this is Anthropic's name for the access that the role grants. Anthropic may change this name, so store the role's `id` if you need a lasting reference.

  - `source: RBACRoleSource`

    Whether the RBAC Role is built-in or custom. More values of `type` may be added, so do not treat every role that is not `built_in` as `custom`.

    - `RBACRoleSourceBuiltIn object`

      - `type: "built_in"`

        Anthropic provisions the RBAC Role, and the organization's administrators cannot change or delete it.

        default: built_in

    - `RBACRoleSourceCustom object`

      - `type: "custom"`

        The organization's administrators can change and delete the RBAC Role.

        default: custom

  - `updated_at: string`

    RFC 3339 datetime string indicating when the RBAC Role was last updated.

    format: date-time

### RBAC Role Source

- `RBACRoleSource = RBACRoleSourceBuiltIn or RBACRoleSourceCustom`

  - `RBACRoleSourceBuiltIn object`

    - `type: "built_in"`

      Anthropic provisions the RBAC Role, and the organization's administrators cannot change or delete it.

      default: built_in

  - `RBACRoleSourceCustom object`

    - `type: "custom"`

      The organization's administrators can change and delete the RBAC Role.

      default: custom
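
More values of `type` may be added, so a two-way "built-in or else custom" check could misclassify a future role as editable. A minimal sketch of a three-way check; the function name `role_editability` and its output labels are hypothetical.

```bash
# Hypothetical helper: classify a role from its source.type value.
# The output labels are illustrative, not API values.
role_editability() {
  case ${1:-} in
    built_in) echo "read-only" ;; # administrators cannot change or delete it
    custom)   echo "editable" ;;  # administrators can change and delete it
    *)        echo "unknown" ;;   # unrecognized type: do not assume custom
  esac
}
```

Assuming `jq` is installed and a role is saved to a hypothetical `role.json`, call it as `role_editability "$(jq -r '.source.type' role.json)"`.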

### RBAC Role Source Built In

- `RBACRoleSourceBuiltIn object`

  - `type: "built_in"`

    Anthropic provisions the RBAC Role, and the organization's administrators cannot change or delete it.

    default: built_in

### RBAC Role Source Custom

- `RBACRoleSourceCustom object`

  - `type: "custom"`

    The organization's administrators can change and delete the RBAC Role.

    default: custom

## RBAC Roles › Permissions

### List RBAC Role Permissions

**GET** `/v1/organizations/rbac_roles/{rbac_role_id}/permissions`

List the permissions an RBAC Role grants.

The RBAC Roles API is available to Claude Enterprise organizations only.

#### Path parameters

- `rbac_role_id: string`

  ID of the RBAC Role.

#### Query parameters

- `limit: optional number`

  Number of items to return per page.

  Defaults to `20`. Ranges from `1` to `1000`.

  default: 20, minimum: 1, maximum: 1000

- `page: optional string`

  To fetch the next page, set this to the `next_page` token from the previous response.

#### Headers

- `"anthropic-version": optional string`

  The version of the Claude API you want to use.

  For details, see [versioning and version history](https://platform.claude.com/docs/en/api/versioning?sdk=http).

#### Returns

- `data: array of RBACRolePermission`

  - `type: "rbac_role_permission"`

    Object type.

    For RBAC Role Permissions, this is always `"rbac_role_permission"`.

    default: rbac_role_permission

  - `action: string`

    Action the permission grants on the resource.

    The possible values depend on the resource type.

    An `organization` grant carries a product-feature entitlement (for example
    `chat`), an admin-panel permission entitlement (`permission_*`), or a
    blanket capability-access mode. The `capability_access_all` mode grants
    every product-feature entitlement except `inference_hooks_inspection`,
    which a role holds only through its own row. The `capability_access_all_ga`
    mode grants the subset of those entitlements that cover stable features, as
    that subset stands at permission-check time. Neither mode grants
    model-access entitlements. A consumer enumerating a role's per-feature
    grants should treat a blanket row as granting every product-feature
    entitlement it covers; otherwise it will under-report the role's effective
    access.

    A `connector_tool` grant carries a tool-access action (`use` or
    `always_allow`).

    A `connector_scope` grant carries the scope action `grant`, meaning the
    role may receive the named OAuth scope when tokens are minted for the
    connector.

    A `connector` or `all_connectors` grant carries a tool-access action, the
    scope action, or an authentication-method action (`interactive` or
    `managed`).

  - `resource: RBACOrganizationPermissionResource or RBACConnectorToolPermissionResource or RBACConnectorScopePermissionResource or 2 more`

    What the permission applies to.

    A tagged union: `type` names the kind of resource and determines which
    identifier fields are present.

    - `RBACOrganizationPermissionResource object`

      - `type: "organization"`

        Kind of resource the permission applies to.

        default: organization

      - `organization_id: string`

        UUID of the organization the permission applies to.

    - `RBACConnectorToolPermissionResource object`

      - `type: "connector_tool"`

        Kind of resource the permission applies to.

        default: connector_tool

      - `connector_id: string`

        ID of the connector the permission applies to.

      - `tool_name: string`

        Published name of the connector tool the permission applies to.

        When the published name contains characters outside `[a-zA-Z0-9_-]` (or
        collides with a reserved form), the server encodes it into a stable
        `{prefix}_{32-hex}` form: a shortened, readable prefix of the name plus
        a hash. The published name cannot be recovered from the encoded form.

    - `RBACConnectorScopePermissionResource object`

      - `type: "connector_scope"`

        Kind of resource the permission applies to.

        default: connector_scope

      - `connector_id: string`

        ID of the connector the permission applies to.

      - `scope: string`

        OAuth scope the permission names. The role may receive this scope when
        tokens are minted for the connector.

        Subject to the same encoding rule as `tool_name`: a scope containing
        characters outside `[a-zA-Z0-9_-]` (or colliding with a reserved form)
        appears server-encoded in a stable `{prefix}_{32-hex}` form. OAuth
        scopes routinely contain `:` and `/`, so most appear encoded.

    - `RBACConnectorPermissionResource object`

      - `type: "connector"`

        Kind of resource the permission applies to.

        default: connector

      - `connector_id: string`

        ID of the connector the permission applies to.

    - `RBACAllConnectorsPermissionResource object`

      - `type: "all_connectors"`

        Kind of resource the permission applies to.

        default: all_connectors

- `has_more: boolean`

  Indicates whether there are more results beyond this page.

- `next_page: string or null`

  Opaque cursor for the next page. Pass as the `page` parameter on the next
  request.
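
The blanket-row rule under `action` can be sketched as follows. This page does not list the product-feature entitlements, so the sketch assumes the caller supplies two space-separated catalogs (all product features and stable product features, neither containing model-access entitlements). The function name `effective_features` is hypothetical.

```bash
# Hypothetical helper: read the actions of a role's organization grants on stdin,
# one per line, and print them with blanket modes expanded into features.
# Assumption: $1 (all features) and $2 (stable features) come from the caller.
effective_features() {
  local all="$1" stable="$2" action covered feature

  while IFS= read -r action; do
    case $action in
      capability_access_all)    covered=$all ;;
      capability_access_all_ga) covered=$stable ;;
      permission_* | "")        continue ;; # admin-panel entitlement or blank line
      *)                        printf '%s\n' "$action"; continue ;; # explicit row
    esac

    # $covered is unquoted on purpose so it splits into individual names.
    for feature in $covered; do
      # Blanket modes never grant this entitlement; only its own row does.
      [ "$feature" = inference_hooks_inspection ] || printf '%s\n' "$feature"
    done
  done | sort -u
}
```

Assuming `jq` is installed, the filter `.data[] | select(.resource.type == "organization") | .action` with `jq -r` produces the input. The result for `capability_access_all_ga` is only as current as the supplied catalog, because the stable set is evaluated at permission-check time.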

#### Errors

In addition to the codes below, any method can return the general [HTTP errors](https://platform.claude.com/docs/en/api/errors?sdk=http).

Each code below is the value of `error.details.error_code` in the response body.

- `organization_type_not_supported` (HTTP status 400)

  The endpoint does not support the organization's type. Each endpoint's description says which organization types it supports.

- `parent_organization_required` (HTTP status 400)

  The endpoint serves only organizations that belong to a parent organization, and this organization belongs to none.

- `rbac_role_not_found` (HTTP status 404)

  No RBAC Role with this ID was found.

#### Example

```bash
curl "https://api.anthropic.com/v1/organizations/rbac_roles/$RBAC_ROLE_ID/permissions" \
    -H 'anthropic-version: 2026-10-21' \
    -H "Authorization: Bearer $ANTHROPIC_API_KEY"
```

##### Response (200)

```json
{
  "data": [
    {
      "action": "use",
      "resource": {
        "organization_id": "3c4f5e6d-7a8b-49c0-9d1e-2f3a4b5c6d7e",
        "type": "organization"
      },
      "type": "rbac_role_permission"
    }
  ],
  "has_more": true,
  "next_page": "eyJjdXJzb3IiOiAicmJhY19yb2xlXzAxIn0"
}
```
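
Because `resource` is a tagged union, a client should read `type` first and then access only the fields that variant carries. A minimal sketch, assuming `jq` with regular-expression support; `describe_permissions` and its output wording are hypothetical, and the `{prefix}_{32-hex}` check is a heuristic rather than an API guarantee.

```bash
# Hypothetical helper: read a permissions response on stdin and print one line per grant.
describe_permissions() {
  jq -r '
    # Assumption: a trailing underscore plus 32 hex digits suggests an encoded value.
    def flag_encoded:
      if test("_[0-9a-fA-F]{32}$") then "\(.) (possibly encoded)" else . end;

    .data[]
    | .action as $action
    | .resource
    | if .type == "organization" then "organization \(.organization_id)"
      elif .type == "connector_tool" then
        "tool \(.tool_name | flag_encoded) of connector \(.connector_id)"
      elif .type == "connector_scope" then
        "scope \(.scope | flag_encoded) of connector \(.connector_id)"
      elif .type == "connector" then "connector \(.connector_id)"
      elif .type == "all_connectors" then "all connectors"
      else "unrecognized resource type \(.type)"
      end
    | "\($action) on \(.)"
  '
}
```

The sketch flags encoded values instead of decoding them, since the published name is not recoverable from the encoded form.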