---
title: Remove a Telemetry Destination Workspace
url: https://platform.claude.com/docs/en/api/organization/telemetry_destinations/workspaces/remove
---

# Remove a Telemetry Destination Workspace

**DELETE** `/v1/organizations/telemetry_destinations/{destination_id}/workspaces/{workspace_id}`

Remove one workspace from a destination's workspace list.

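If the list is an `include` list, removing the workspace stops its spans from going to the destination. If the list is an `exclude` list, removing the workspace starts sending its spans to the destination. You can also remove an archived workspace.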
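
Because the same request has opposite effects on the two list types, a small local model can make the rule concrete. This is a minimal sketch that makes no API calls; the `exports_spans` function and the IDs `wrkspc_a` and `wrkspc_b` are hypothetical.

```bash
# Hypothetical helper (not part of the API): prints "yes" if the workspace's
# spans go to the destination, "no" otherwise.
# Usage: exports_spans <include|exclude> <workspace_id> [listed_workspace_id...]
exports_spans() {
  local list_type=$1 workspace=$2 listed=no id
  shift 2
  # Check whether the workspace appears in the remaining arguments (the list).
  for id in "$@"; do
    if [ "$id" = "$workspace" ]; then listed=yes; fi
  done
  case $list_type in
    include) echo "$listed" ;; # only listed workspaces send spans
    exclude) if [ "$listed" = yes ]; then echo no; else echo yes; fi ;; # listed workspaces are skipped
    *) echo "unsupported list type: $list_type" >&2; return 2 ;;
  esac
}

# Hypothetical IDs: remove wrkspc_a from the list [wrkspc_a, wrkspc_b].
exports_spans include wrkspc_a wrkspc_a wrkspc_b # before removal: yes
exports_spans include wrkspc_a wrkspc_b          # after removal: no
exports_spans exclude wrkspc_a wrkspc_a wrkspc_b # before removal: no
exports_spans exclude wrkspc_a wrkspc_b          # after removal: yes
```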

The API returns 404 if the workspace isn't on the list. It returns 400 if the destination's `workspaces.type` is `all`, because such a destination has no list to remove from.
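
A script can branch on these status codes. The following is a minimal sketch: the `remove_workspace` wrapper is hypothetical, and treating 404 as "nothing to remove" is an assumption that holds only if the destination ID is already known to be valid.

```bash
# Hypothetical wrapper around the DELETE request.
# Usage: remove_workspace <destination_id> <workspace_id>
remove_workspace() {
  local status
  # Discard the body and capture only the HTTP status code.
  status=$(curl -sS -o /dev/null -w '%{http_code}' -X DELETE \
    "https://api.anthropic.com/v1/organizations/telemetry_destinations/$1/workspaces/$2" \
    -H 'anthropic-version: 2026-10-21' \
    -H "Authorization: Bearer $ANTHROPIC_API_KEY") || return 2
  case $status in
    200) echo "removed" ;;
    # Assumption: the destination ID is valid, so 404 means the workspace isn't listed.
    404) echo "not on list" ;;
    400) echo "bad request: check whether workspaces.type is all" >&2; return 1 ;;
    *) echo "unexpected status: $status" >&2; return 1 ;;
  esac
}
```

For example, `remove_workspace "$DESTINATION_ID" "$WORKSPACE_ID"` exits successfully on both 200 and 404, so under that assumption a cleanup script can be rerun without failing on workspaces it already removed.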

To learn more about choosing workspaces for a destination, see the [OpenTelemetry export guide](https://platform.claude.com/docs/en/manage-claude/opentelemetry/api?sdk=http#choose-workspaces-for-a-destination).

## Path parameters

- `destination_id: string`

  ID of the destination (`tdst_...`).

- `workspace_id: string`

  ID of the workspace to remove (`wrkspc_...`).

## Headers

- `"anthropic-version": optional string`

  The version of the Claude API you want to use.

  Read more about [versioning and our version history](https://platform.claude.com/docs/en/api/versioning?sdk=http).

## Returns

- `DeletedTelemetryDestinationWorkspace object`

  Confirmation that a workspace was removed from a destination's list.

  - `type: "telemetry_destination_workspace_deleted"`

  - `telemetry_destination_id: string`

    ID of the telemetry destination (`tdst_...`).

  - `workspace_id: string`

    ID of the workspace that was removed (`wrkspc_...`).
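
A caller can use these fields to confirm that the expected workspace was removed. This is a minimal sketch: the `confirm_removed` function and the sample IDs are hypothetical, and it assumes each key sits on the same line as its value and that IDs contain no regular-expression metacharacters.

```bash
# Hypothetical check: succeeds if the response body has the expected type and workspace ID.
# Assumptions: each key and its value share a line, and the ID has no regex metacharacters.
# Usage: confirm_removed <response_body> <workspace_id>
confirm_removed() {
  printf '%s\n' "$1" | grep -Eq '"type":[[:space:]]*"telemetry_destination_workspace_deleted"' &&
    printf '%s\n' "$1" | grep -Eq "\"workspace_id\":[[:space:]]*\"$2\""
}

# Sample body with hypothetical IDs.
body='{"telemetry_destination_id": "tdst_example", "type": "telemetry_destination_workspace_deleted", "workspace_id": "wrkspc_example"}'

if confirm_removed "$body" wrkspc_example; then
  echo "confirmed" # prints "confirmed"
fi
```

Matching with `grep` avoids extra dependencies; a JSON parser such as `jq` is more robust where it is available.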

## Example

```bash
# Set DESTINATION_ID, WORKSPACE_ID, and ANTHROPIC_API_KEY before running.
curl "https://api.anthropic.com/v1/organizations/telemetry_destinations/$DESTINATION_ID/workspaces/$WORKSPACE_ID" \
    -X DELETE \
    -H 'anthropic-version: 2026-10-21' \
    -H "Authorization: Bearer $ANTHROPIC_API_KEY"
```

### Response (200)

```json
{
  "telemetry_destination_id": "telemetry_destination_id",
  "type": "telemetry_destination_workspace_deleted",
  "workspace_id": "workspace_id"
}
```

## Example (Claude Platform on AWS)

```bash
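# Signs the request with AWS Signature Version 4 (--aws-sigv4 requires curl 7.75.0 or later).
# The x-amz-security-token header carries the session token for temporary AWS credentials.
curl "https://aws-external-anthropic.$AWS_REGION.api.aws/v1/organizations/telemetry_destinations/$DESTINATION_ID/workspaces/$WORKSPACE_ID" \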
    -X DELETE \
    -H 'anthropic-version: 2026-10-21' \
    --aws-sigv4 "aws:amz:$AWS_REGION:aws-external-anthropic" \
    --user "$AWS_ACCESS_KEY_ID:$AWS_SECRET_ACCESS_KEY" \
    -H "x-amz-security-token: $AWS_SESSION_TOKEN" \
    -H "anthropic-workspace-id: $ANTHROPIC_AWS_WORKSPACE_ID"
```

## Example (Google Cloud, Anthropic managed)

```bash
# Authenticates with an access token from Application Default Credentials.
curl "https://claude.googleapis.com/v1/projects/$ANTHROPIC_GOOGLE_CLOUD_PROJECT/locations/global/claudeOrganization/invoke/v1/organizations/telemetry_destinations/$DESTINATION_ID/workspaces/$WORKSPACE_ID" \
    -X DELETE \
    -H 'anthropic-version: 2026-10-21' \
    -H "Authorization: Bearer $(gcloud auth application-default print-access-token)"
```