---
title: Remove Federation Rule Workspace
url: https://platform.claude.com/docs/en/api/organization/federation/rules/workspaces/remove
---

# Remove Federation Rule Workspace

**DELETE** `/v1/organizations/federation_rules/{federation_rule_id}/workspaces/{workspace_id}`

**Requires an OAuth access token with the `org:admin` scope**, obtained from `ant auth login --scope org:admin` or a workload identity federation (WIF) rule; Admin API keys are not accepted. See [Manage WIF with the Admin API](https://platform.claude.com/docs/en/manage-claude/wif-admin-api?sdk=http).

Disable a federation rule for a workspace.

This operation is idempotent: it succeeds even if the rule was already disabled for the workspace. With an OAuth token, you can manage rules whose `oauth_scope` is `workspace:developer` or `workspace:inference`. For other scopes, you may need a Console session. See [Permissions and constraints](https://platform.claude.com/docs/en/manage-claude/wif-admin-api?sdk=http#permissions-and-constraints).
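
Because the removal is idempotent, repeating the request after a transient failure should be safe. The following is a minimal sketch using curl's built-in retry option. The function name `remove_rule_workspace` and the retry count are assumptions for illustration, not part of the API.

```bash
# Hypothetical helper: disable rule $1 for workspace $2.
# ANTHROPIC_AUTH_TOKEN holds an OAuth access token with the org:admin scope.
remove_rule_workspace() {
  rule_id="$1"
  workspace_id="$2"
  # --retry 3 (an assumed count) repeats the request on transient errors,
  # such as a timeout or HTTP 503.
  # --fail makes curl exit nonzero on HTTP errors and suppresses the error body.
  curl --silent --show-error --fail --retry 3 \
    -X DELETE \
    -H 'anthropic-version: 2026-10-21' \
    -H "Authorization: Bearer $ANTHROPIC_AUTH_TOKEN" \
    "https://api.anthropic.com/v1/organizations/federation_rules/$rule_id/workspaces/$workspace_id"
}
```

Call it as `remove_rule_workspace "$FEDERATION_RULE_ID" "$WORKSPACE_ID"`. If the first attempt reached the server but its response was lost, the retry still succeeds.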

## Path parameters

- `federation_rule_id: string`

  ID of the federation rule.

- `workspace_id: string`

  ID of the workspace for which to disable the rule.
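
Both parameters are path segments, so an empty value produces a malformed URL. This sketch builds the URL and rejects empty IDs. The helper name `rule_workspace_url` and the sample IDs are hypothetical, and it assumes the IDs contain only URL-safe characters.

```bash
# Hypothetical helper: print the request URL for rule $1 and workspace $2.
# Assumption: both IDs are URL-safe, so no percent-encoding is applied.
rule_workspace_url() {
  if [ -z "${1:-}" ] || [ -z "${2:-}" ]; then
    echo "usage: rule_workspace_url FEDERATION_RULE_ID WORKSPACE_ID" >&2
    return 1
  fi
  printf 'https://api.anthropic.com/v1/organizations/federation_rules/%s/workspaces/%s\n' "$1" "$2"
}

# Placeholder IDs, not the real ID format.
rule_workspace_url "example_rule" "example_workspace"
```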

## Headers

- `"anthropic-version": optional string`

  The version of the Claude API you want to use.

  Read more in the [versioning and version history](https://platform.claude.com/docs/en/api/versioning?sdk=http) documentation.

## Returns

- `type: "federation_rule_workspace_deleted"`

  default: federation_rule_workspace_deleted

- `federation_rule_id: string`

  Tagged ID of the federation rule.

- `workspace_id: string`

  Tagged ID of the workspace named in the delete request. Removal is idempotent.
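
A script can compare these three fields against the request before treating the removal as done. The helpers `json_field` and `confirm_removal` and the sample body are hypothetical. The sketch assumes the request used the same tagged IDs that the response returns, and its `sed` extraction is a simplification that only handles string values without escaped quotes.

```bash
# Hypothetical helper: print the string value of key $2 from JSON text $1.
# Simplification: handles only string values with no escaped quotes.
json_field() {
  printf '%s\n' "$1" |
    sed -n "s/.*\"$2\"[[:space:]]*:[[:space:]]*\"\([^\"]*\)\".*/\1/p" |
    head -n 1
}

# Hypothetical helper: succeed if body $1 confirms removal of rule $2 from workspace $3.
# Assumption: the response IDs match the IDs sent in the request path.
confirm_removal() {
  [ "$(json_field "$1" type)" = "federation_rule_workspace_deleted" ] &&
    [ "$(json_field "$1" federation_rule_id)" = "$2" ] &&
    [ "$(json_field "$1" workspace_id)" = "$3" ]
}

# Sample body with placeholder IDs.
body='{"federation_rule_id": "example_rule", "type": "federation_rule_workspace_deleted", "workspace_id": "example_workspace"}'
if confirm_removal "$body" example_rule example_workspace; then
  echo "removed"  # prints "removed"
fi
```

A matching response confirms that the rule is disabled for the workspace. Because removal is idempotent, it does not show whether the rule was enabled beforehand. A JSON parser such as `jq` is a sturdier choice for production scripts.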

## Errors

Any method can also return the general [HTTP errors](https://platform.claude.com/docs/en/api/errors?sdk=http).

Each code below is the value of `error.details.error_code` in the response body.

- `sandbox_egress_restricted` (HTTP status 403)

  The request came from a Claude sandbox with restricted network access, which is not allowed to make this request. Send it from outside the sandbox, or from a sandbox with unrestricted network access.
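
One way to handle this case is to branch on the HTTP status together with the error code. In this sketch, the function name `classify_response`, its output labels, and the trimmed sample body are hypothetical. The `sed` extraction assumes `error_code` appears as a key only under `error.details`.

```bash
# Hypothetical helper: map HTTP status $1 and response body $2 to a label.
classify_response() {
  http_status="$1"
  # Assumption: the "error_code" key appears only at error.details.error_code.
  error_code=$(printf '%s\n' "$2" |
    sed -n 's/.*"error_code"[[:space:]]*:[[:space:]]*"\([^"]*\)".*/\1/p' |
    head -n 1)
  case "$http_status:$error_code" in
    200:*) echo "removed" ;;
    # Retrying from the same restricted sandbox will not help.
    403:sandbox_egress_restricted) echo "rerun-outside-sandbox" ;;
    # Anything else is treated as a general HTTP error.
    *) echo "http-error" ;;
  esac
}

# Trimmed sample body; prints "rerun-outside-sandbox".
classify_response 403 '{"error": {"details": {"error_code": "sandbox_egress_restricted"}}}'
```

Checking the code as well as the status keeps this error separate from other 403 responses.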

## Example

```bash
curl https://api.anthropic.com/v1/organizations/federation_rules/$FEDERATION_RULE_ID/workspaces/$WORKSPACE_ID \
    -X DELETE \
    -H 'anthropic-version: 2026-10-21' \
    -H "Authorization: Bearer $ANTHROPIC_API_KEY"
```

### Response (200)

```json
{
  "federation_rule_id": "federation_rule_id",
  "type": "federation_rule_workspace_deleted",
  "workspace_id": "workspace_id"
}
```