---
title: Remove Plugin Installation Setting
url: https://platform.claude.com/docs/en/api/organization/plugins/installation_settings/remove
---

# Remove Plugin Installation Setting

**DELETE** `/v1/organizations/plugins/{plugin_id}/installation_settings/{target}`

Remove an organization-owned Plugin's own installation setting for the whole
organization or for one RBAC Group.

Removing the `organization` target returns the Plugin to its marketplace's default
installation setting and leaves the groups' settings in place. Removing a group's
setting makes the group's members fall back to the Plugin's organization-wide setting
or to the settings of their other groups.
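
Because removing the `organization` target leaves group settings in place, clearing every setting on a Plugin takes one request per target. A minimal sketch, assuming you already know the group IDs and that `ANTHROPIC_API_KEY` holds an Admin API key. The helper names `remove_setting` and `reset_plugin` are hypothetical; the URL and headers are the ones in this page's example.

```bash
# Hypothetical helper: send one DELETE and print the response body.
# $1 = plugin ID, $2 = target ("organization" or an RBAC Group ID)
remove_setting() {
  curl -sS -X DELETE -w '\n' \
    "https://api.anthropic.com/v1/organizations/plugins/$1/installation_settings/$2" \
    -H 'anthropic-version: 2026-10-21' \
    -H "Authorization: Bearer $ANTHROPIC_API_KEY"
}

# Hypothetical helper: remove the organization setting, then each listed group's
# setting, one request at a time. HTTP errors such as 404 do not stop the loop.
# $1 = plugin ID, remaining arguments = RBAC Group IDs
reset_plugin() {
  plugin=$1
  shift
  remove_setting "$plugin" organization
  for group in "$@"; do
    remove_setting "$plugin" "$group"
  done
}
```

For example, `reset_plugin "$PLUGIN_ID" "$GROUP_A" "$GROUP_B"` sends three requests in sequence (the variable names are placeholders).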

The request returns `404` if the target holds no setting of its own or if the Plugin is
member-owned. For example, a Plugin that already inherits its marketplace's default
holds no `organization` setting, so removing that target returns `404`.

A removal counts as one of the Plugin's installation-setting writes, and you should send
those writes one at a time. If several arrive for the same Plugin at once, the server
handles them one after another and can answer some of them with `503` and
`x-should-retry: true` instead of applying them. In that case, wait a second or two and
send the removal again. A `404` on the retry means the setting is already gone.
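
One way to follow these rules is sketched below: retry only on `503` with `x-should-retry: true`, and treat a `404` as success only on a retry. The function name `remove_with_retry`, the five-attempt cap, and the fixed two-second wait are assumptions, not API requirements.

```bash
# Hypothetical helper. $1 = plugin ID, $2 = target.
# Returns 0 once the setting is gone, 1 otherwise.
remove_with_retry() {
  url="https://api.anthropic.com/v1/organizations/plugins/$1/installation_settings/$2"
  headers=$(mktemp)   # curl writes the response headers here
  max_attempts=5      # assumption: pick a cap that suits your job
  attempt=1
  result=1
  while [ "$attempt" -le "$max_attempts" ]; do
    code=$(curl -sS -X DELETE -o /dev/null -D "$headers" -w '%{http_code}' "$url" \
      -H 'anthropic-version: 2026-10-21' \
      -H "Authorization: Bearer $ANTHROPIC_API_KEY")
    if [ "$code" = 200 ]; then
      echo "removed"
      result=0
      break
    elif [ "$code" = 404 ] && [ "$attempt" -gt 1 ]; then
      # A 404 on a retry means the setting is already gone.
      echo "already removed"
      result=0
      break
    elif [ "$code" = 503 ] && grep -qi '^x-should-retry: *true' "$headers"; then
      sleep 2   # assumption: within the "second or two" the API suggests
      attempt=$((attempt + 1))
    else
      # Includes a first-attempt 404: no setting held, or a member-owned Plugin.
      echo "failed with HTTP $code" >&2
      break
    fi
  done
  if [ "$attempt" -gt "$max_attempts" ]; then
    echo "gave up after $max_attempts attempts" >&2
  fi
  rm -f "$headers"
  return "$result"
}
```

The sketch reports a first-attempt `404` as a failure because the status alone does not tell you whether the target held no setting or the Plugin is member-owned.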

**Accepted credentials:** an Admin API key with the `write:plugins` scope.

**Rate limit:** 60 requests per minute per organization, shared by all Plugins API requests that create, change, or delete something.
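
Sixty requests per minute averages to one per second, so a bulk cleanup can stay under the limit by pausing between removals. A minimal sketch, assuming no other client in the organization is sending Plugins API writes at the same time. The name `paced_remove` and the `plugin_id target` input format are hypothetical.

```bash
# Hypothetical helper: read "plugin_id target" pairs from stdin and remove each
# setting, pausing after every request.
paced_remove() {
  while read -r plugin target; do
    curl -sS -X DELETE -w '\n' \
      "https://api.anthropic.com/v1/organizations/plugins/$plugin/installation_settings/$target" \
      -H 'anthropic-version: 2026-10-21' \
      -H "Authorization: Bearer $ANTHROPIC_API_KEY"
    # 60 s / 60 requests = 1 s. Assumption: this job has the whole budget;
    # raise the pause if other writers share it.
    sleep 1
  done
}
```

Run it as `paced_remove < pairs.txt`, where `pairs.txt` is a placeholder file with one newline-terminated pair per line.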

The `anthropic-beta: ce-plugins-2026-09-01` header is accepted but not required. A request without it must send `anthropic-version`.

The Plugins API is available to Claude Enterprise organizations only. It is not available to Claude Platform (Claude Console) organizations, or to organizations with HIPAA readiness enabled.
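
The header rule can be sketched as a helper that always sends `anthropic-version` and adds the optional beta header when asked. The function name `remove_with_header` and its `beta` argument are hypothetical.

```bash
# Hypothetical helper. $1 = plugin ID, $2 = target, $3 = "beta" (optional).
remove_with_header() {
  # Without the beta header, anthropic-version is required.
  headers=(-H 'anthropic-version: 2026-10-21')
  case "${3:-}" in
    # The beta header is accepted but not required.
    beta) headers+=(-H 'anthropic-beta: ce-plugins-2026-09-01') ;;
  esac
  curl -sS -X DELETE \
    "https://api.anthropic.com/v1/organizations/plugins/$1/installation_settings/$2" \
    "${headers[@]}" \
    -H "Authorization: Bearer $ANTHROPIC_API_KEY"
}
```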

## Path parameters

- `plugin_id: string`

  ID of the Plugin (prefixed `plugin_`).

- `target: string`

  The target whose own setting is removed: the literal `organization` for the Plugin's organization-wide setting, or an RBAC Group's ID (prefixed `rbac_group_`) for that group's own setting. Removing the `organization` setting returns the Plugin to its marketplace's default.
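
The documented prefixes allow a cheap client-side check before sending the request. A minimal sketch that validates both parameters and builds the path; the name `setting_path` is hypothetical, and it checks only the prefixes, not whether the IDs exist.

```bash
# Hypothetical helper: print the request path, or return 1 on a malformed argument.
setting_path() {
  case "$1" in
    plugin_?*) ;;   # "plugin_" followed by at least one character
    *) echo "plugin_id must start with plugin_" >&2; return 1 ;;
  esac
  case "$2" in
    organization | rbac_group_?*) ;;
    *) echo "target must be organization or start with rbac_group_" >&2; return 1 ;;
  esac
  printf '/v1/organizations/plugins/%s/installation_settings/%s\n' "$1" "$2"
}

setting_path plugin_01JyHfbRkZvD1gW7oTqXc3Ne organization
# prints /v1/organizations/plugins/plugin_01JyHfbRkZvD1gW7oTqXc3Ne/installation_settings/organization
```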

## Headers

- `"anthropic-version": optional string`

  The version of the Claude API you want to use. Required if the request does not send the `anthropic-beta: ce-plugins-2026-09-01` header.

  Read more about [versioning and our version history](https://platform.claude.com/docs/en/api/versioning?sdk=http).

## Returns

- `DeletedPluginInstallationSetting object`

  Confirmation that one target's installation setting was removed. The object has no
  ID of its own; it names the Plugin and the target instead.

  - `type: "plugin_installation_setting_deleted"`

    Always `plugin_installation_setting_deleted`.

    default: plugin_installation_setting_deleted

  - `plugin_id: string`

    The Plugin's ID.

  - `target: PluginInstallationTarget`

    The target whose setting was removed. One of:

    - `PluginTargetOrganization object`

      - `type: "organization"`

        Every member of the organization.

        default: organization

    - `PluginTargetRBACGroup object`

      - `type: "rbac_group"`

        An RBAC Group.

        default: rbac_group

      - `rbac_group_id: string`

        The RBAC Group's ID.
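
`target.type` tells the two target shapes apart, and only the `rbac_group` shape carries `rbac_group_id`. A minimal sketch that branches on it; the name `describe_target` and the ID `rbac_group_example` are hypothetical. It uses `sed` to avoid extra dependencies, which works for this small, flat object, but a real JSON parser is the safer choice in production.

```bash
# Hypothetical helper: read the response body on stdin and describe the target.
describe_target() {
  body=$(tr -d ' \t\r\n')   # strip whitespace so the patterns stay simple
  kind=$(printf '%s' "$body" | sed -n 's/.*"target":{[^}]*"type":"\([^"]*\)".*/\1/p')
  case "$kind" in
    organization)
      echo "organization-wide setting removed" ;;
    rbac_group)
      group=$(printf '%s' "$body" | sed -n 's/.*"rbac_group_id":"\([^"]*\)".*/\1/p')
      echo "setting removed for $group" ;;
    *)
      echo "unexpected target type" >&2
      return 1 ;;
  esac
}

# Hypothetical group ID, trimmed to the fields the helper reads.
echo '{"target": {"type": "rbac_group", "rbac_group_id": "rbac_group_example"}}' | describe_target
# prints "setting removed for rbac_group_example"
```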

## Errors

Any method can also return the general [HTTP errors](https://platform.claude.com/docs/en/api/errors?sdk=http).

Each code below is the value of `error.details.error_code` in the response body.

- `sandbox_egress_restricted` (HTTP status 403)

  The request came from a Claude sandbox with restricted network access, which is not allowed to make this request. Send it from outside the sandbox, or from a sandbox with unrestricted network access.
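
To tell this error apart from other `403` responses, read `error.details.error_code` from the body. A minimal sketch, assuming `error_code` appears once in the body; the name `error_code_of` is hypothetical, and the sample body is trimmed to the one documented path rather than copied from a real response.

```bash
# Hypothetical helper: read a response body on stdin and print its error_code
# (nothing if the field is absent). Assumption: the key appears only once.
error_code_of() {
  tr -d '\r\n' | sed -n 's/.*"error_code" *: *"\([^"]*\)".*/\1/p'
}

# Illustrative body containing only error.details.error_code.
body='{"error": {"details": {"error_code": "sandbox_egress_restricted"}}}'
if [ "$(printf '%s\n' "$body" | error_code_of)" = sandbox_egress_restricted ]; then
  echo "resend from outside the restricted sandbox"
fi
```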

## Example

```bash
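# ANTHROPIC_API_KEY: an Admin API key with the write:plugins scope
# TARGET: "organization" or an RBAC Group ID (prefixed rbac_group_)
curl "https://api.anthropic.com/v1/organizations/plugins/$PLUGIN_ID/installation_settings/$TARGET" \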
    -X DELETE \
    -H 'anthropic-version: 2026-10-21' \
    -H "Authorization: Bearer $ANTHROPIC_API_KEY"
```

### Response (200)

```json
{
  "plugin_id": "plugin_01JyHfbRkZvD1gW7oTqXc3Ne",
  "target": {
    "type": "organization"
  },
  "type": "plugin_installation_setting_deleted"
}
```