---
title: Remove RBAC Group Member
url: https://platform.claude.com/docs/en/api/organization/rbac_groups/members/remove
---

# Remove RBAC Group Member

**DELETE** `/v1/organizations/rbac_groups/{rbac_group_id}/members/{user_id}`

Remove a User from an RBAC Group. The API cannot modify the membership of groups provisioned by an identity provider (source type `"scim"`).

The RBAC Groups API is available to Claude Enterprise organizations only.

## Path parameters

- `rbac_group_id: string`

  ID of the RBAC Group to remove the User from.

- `user_id: string`

  ID of the User to remove.
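
A minimal sketch of how the two path parameters fill the endpoint template. The helper name `member_path` is hypothetical, the IDs are the sample values from this page, and the sketch assumes IDs contain only URL-safe characters, so it does no percent-encoding.

```bash
# member_path is a hypothetical helper, not part of the API.
# Assumption: IDs are URL-safe, so no percent-encoding is applied.
member_path() {
  local rbac_group_id="${1:-}" user_id="${2:-}"

  # Reject empty IDs so an unset variable cannot produce a truncated path.
  if [ -z "$rbac_group_id" ] || [ -z "$user_id" ]; then
    echo "rbac_group_id and user_id are both required" >&2
    return 1
  fi

  printf '/v1/organizations/rbac_groups/%s/members/%s\n' "$rbac_group_id" "$user_id"
}

member_path "rbac_group_012rppKaSVsmTo6NqRDXQXNF" "user_01WxYzAbCdEfGhJkMnPqRsTu"
```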

## Headers

- `"anthropic-version": optional string`

  The version of the Claude API you want to use.

  See [versioning and version history](https://platform.claude.com/docs/en/api/versioning?sdk=http) for details.

## Returns

- `DeletedRBACGroupMember object`

  - `type: "rbac_group_member_deleted"`

    Deleted object type. For RBAC Group Members, this is always `"rbac_group_member_deleted"`.

    default: `"rbac_group_member_deleted"`

  - `rbac_group_id: string`

    ID of the RBAC Group.

  - `user_id: string`

    ID of the User.
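
One way to confirm that a response describes the removal you requested is to check all three fields, as in this sketch. The helpers `json_field` and `is_member_deleted` are hypothetical. `json_field` is a simple text match that assumes string values without escaped quotes; a real JSON parser is safer in production.

```bash
# json_field is a hypothetical helper: it prints the first string value for a key.
# Assumption: values are plain strings with no escaped quotes.
json_field() {
  printf '%s\n' "$1" \
    | grep -o "\"$2\"[[:space:]]*:[[:space:]]*\"[^\"]*\"" \
    | head -n 1 \
    | sed 's/.*"\([^"]*\)"$/\1/'
}

# is_member_deleted is a hypothetical helper: it succeeds only when the type
# and both IDs in the body match the request.
is_member_deleted() {
  local body="$1" rbac_group_id="$2" user_id="$3"
  [ "$(json_field "$body" type)" = "rbac_group_member_deleted" ] &&
    [ "$(json_field "$body" rbac_group_id)" = "$rbac_group_id" ] &&
    [ "$(json_field "$body" user_id)" = "$user_id" ]
}

# Sample values taken from this page's example response.
body='{"rbac_group_id": "rbac_group_012rppKaSVsmTo6NqRDXQXNF", "type": "rbac_group_member_deleted", "user_id": "user_01WxYzAbCdEfGhJkMnPqRsTu"}'

if is_member_deleted "$body" rbac_group_012rppKaSVsmTo6NqRDXQXNF user_01WxYzAbCdEfGhJkMnPqRsTu; then
  echo "member removed"
fi
```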

## Errors

Like any method, this one can return the general [HTTP errors](https://platform.claude.com/docs/en/api/errors?sdk=http) in addition to the codes below.

Each code below appears as the value of `error.details.error_code` in the response body.

- `rbac_group_grants_owner_access` (HTTP status 400)

  A role attached to an RBAC Group in the request grants owner access. For such a group, this API does not add members (directly or through an invite), remove members, or delete the group. Make the change in the organization's admin settings in Claude.

- `rbac_group_owner_access_unconfirmed` (HTTP status 400)

  The API could not finish checking whether an RBAC Group in the request grants owner access, so it made no change. Retrying the same request will not help. Make the change in the organization's admin settings in Claude.

- `sandbox_egress_restricted` (HTTP status 403)

  The request came from a Claude sandbox with restricted network access, and such sandboxes are not allowed to make this request. Send it from outside the sandbox, or from a sandbox with unrestricted network access.
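
The codes above can be mapped to a next step, as in this minimal sketch. The helper `explain_error` and its messages are hypothetical, and the sample body is trimmed to the documented `error.details.error_code` field rather than being a full error response.

```bash
# explain_error is a hypothetical helper: it suggests a next step for an error body.
# Assumption: the body is single-line JSON with at most one "error_code" key.
explain_error() {
  local code
  code=$(printf '%s\n' "$1" \
    | sed -n 's/.*"error_code"[[:space:]]*:[[:space:]]*"\([^"]*\)".*/\1/p')

  case "$code" in
    rbac_group_grants_owner_access | rbac_group_owner_access_unconfirmed)
      # Both 400 codes direct you to the admin settings instead of the API.
      echo "make the change in the admin settings" ;;
    sandbox_egress_restricted)
      # 403: the network environment must change before resending.
      echo "resend from outside the restricted sandbox" ;;
    *)
      # No recognized code: fall back to the general HTTP error handling.
      echo "see the general HTTP errors" ;;
  esac
}

# Illustrative body, trimmed to the documented field.
explain_error '{"error": {"details": {"error_code": "sandbox_egress_restricted"}}}'
```

None of the three codes is resolved by resending the identical request from the same place, so the sketch does not retry.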

## Example

```bash
# Set RBAC_GROUP_ID, USER_ID, and ANTHROPIC_API_KEY before running.
curl "https://api.anthropic.com/v1/organizations/rbac_groups/$RBAC_GROUP_ID/members/$USER_ID" \
    -X DELETE \
    -H 'anthropic-version: 2026-10-21' \
    -H "Authorization: Bearer $ANTHROPIC_API_KEY"
```

### Response (200)

```json
{
  "rbac_group_id": "rbac_group_012rppKaSVsmTo6NqRDXQXNF",
  "type": "rbac_group_member_deleted",
  "user_id": "user_01WxYzAbCdEfGhJkMnPqRsTu"
}
```
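
By default, `curl` exits successfully even when the server returns a 400 or 403, so a script needs to check the status itself. This sketch wraps the example request in a hypothetical `remove_member` function and treats status 200, the status of the example response, as success.

```bash
# remove_member is a hypothetical wrapper around the example request.
# Usage: remove_member "$RBAC_GROUP_ID" "$USER_ID"
remove_member() {
  local response http_status body

  # -w appends the HTTP status code on its own final line.
  response=$(curl -sS -X DELETE \
    -H 'anthropic-version: 2026-10-21' \
    -H "Authorization: Bearer $ANTHROPIC_API_KEY" \
    -w '\n%{http_code}' \
    "https://api.anthropic.com/v1/organizations/rbac_groups/$1/members/$2") || return 1

  # Split the output into the status (last line) and the body (everything else).
  http_status=$(printf '%s\n' "$response" | tail -n 1)
  body=$(printf '%s\n' "$response" | sed '$d')

  # Treat 200, the status of the example response, as success.
  if [ "$http_status" = "200" ]; then
    printf '%s\n' "$body"
  else
    printf 'HTTP %s: %s\n' "$http_status" "$body" >&2
    return 1
  fi
}
```

Printing the error body to stderr keeps `error.details.error_code` visible while the nonzero return value lets callers stop on failure.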