---
title: Remove User
url: https://platform.claude.com/docs/en/api/organization/users/remove
---

# Remove User

**DELETE** `/v1/organizations/users/{user_id}`

Remove a member from the organization.

## Path parameters

- `user_id: string`

  ID of the User to remove.

## Headers

- `"anthropic-version": optional string`

  The version of the Claude API to use.

  See [versioning and version history](https://platform.claude.com/docs/en/api/versioning?sdk=http) for details.

## Returns

- `type: "user_deleted"`

  Deleted object type.

  For Users, this is always `"user_deleted"`.

  Default: `"user_deleted"`

- `user_id: string`

  ID of the User.

- `id: string`

  **Deprecated**: Use `user_id` instead; `id` always has the same value.

  ID of the User.
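
A minimal sketch of consuming these fields: it checks that `type` is `"user_deleted"` and then reads `user_id` rather than the deprecated `id`. The helpers `json_field` and `removed_user_id` are hypothetical names. The `sed` extraction assumes a flat object with unescaped string values, like this response.

```bash
# Hypothetical helper: print a string field from a flat JSON object on stdin.
# Assumption: no nesting and no escaped quotes inside values.
json_field() {
  sed -n "s/.*\"$1\"[[:space:]]*:[[:space:]]*\"\([^\"]*\)\".*/\1/p"
}

# Hypothetical helper: print the removed user's ID, or return 1 if the body
# on stdin is not a "user_deleted" object.
removed_user_id() {
  body=$(cat)
  [ "$(printf '%s\n' "$body" | json_field type)" = "user_deleted" ] || return 1
  # Read user_id, since id is deprecated.
  printf '%s\n' "$body" | json_field user_id
}

response='{"id": "user_01WxYzAbCdEfGhJkMnPqRsTu", "type": "user_deleted", "user_id": "user_01WxYzAbCdEfGhJkMnPqRsTu"}'
printf '%s\n' "$response" | removed_user_id
# prints user_01WxYzAbCdEfGhJkMnPqRsTu
```

A real JSON parser such as `jq` is the safer choice in production scripts; `sed` only keeps the sketch free of extra dependencies.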

## Errors

Each code below is the value of `error.details.error_code` in the response body.

Like any method, this one can also return the general [HTTP errors](https://platform.claude.com/docs/en/api/errors?sdk=http).

- `cannot_remove_last_member` (HTTP status 400)

  The user is the organization's only member. Add another member before removing this one.

- `api_key_requester_unconfirmed` (HTTP status 403)

  The API could not confirm that this request came from your organization, so it refused a change to an API key.

  - If you were updating an API key, the key did not change.
  - If you were archiving a service account, it is archived, but some of its API keys are not.
  - If you were removing a user, they are still a member, but they may be signed out and some of their API keys may be turned off.

  It is safe to send the same request again. If the error continues, contact Anthropic support and give them the `request_id` from this response.

- `sandbox_egress_restricted` (HTTP status 403)

  The request came from a Claude sandbox with restricted network access, which is not allowed to make this request. Send it from outside the sandbox, or from a sandbox with unrestricted network access.

- `concurrent_membership_change` (HTTP status 409)

  Another change to the organization's members is in progress. Retry the request once it completes.
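
The four codes above call for different follow-ups. This sketch maps each status and code pair to a next step. The function name `next_action` and the labels it prints are hypothetical and not part of the API.

```bash
# Hypothetical helper: map "<HTTP status> <error_code>" to a follow-up label.
# The labels are illustrative assumptions, not values returned by the API.
next_action() {
  case "$1:$2" in
    400:cannot_remove_last_member)     echo "add-member-first" ;;
    403:api_key_requester_unconfirmed) echo "retry" ;;
    403:sandbox_egress_restricted)     echo "change-environment" ;;
    409:concurrent_membership_change)  echo "retry-later" ;;
    # Anything else falls back to the general HTTP error handling.
    *)                                 echo "general-error" ;;
  esac
}

next_action 409 concurrent_membership_change  # prints retry-later
next_action 403 sandbox_egress_restricted     # prints change-environment
```

The status alone is not enough to decide: both 403 codes share it, but only `api_key_requester_unconfirmed` is worth resending unchanged.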

## Example

```bash
# Requires USER_ID and ANTHROPIC_API_KEY to be set in the environment.
curl "https://api.anthropic.com/v1/organizations/users/$USER_ID" \
    -X DELETE \
    -H 'anthropic-version: 2026-10-21' \
    -H "Authorization: Bearer $ANTHROPIC_API_KEY"
```
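
One possible way to wrap the same request with bounded retries for the two error codes documented as retryable (`concurrent_membership_change` and `api_key_requester_unconfirmed`). The function name `remove_user`, the limit of three attempts, and the linear backoff are assumptions chosen for illustration.

```bash
# Hypothetical wrapper: remove a user, retrying only on the retryable codes.
# Prints the response body to stdout on success and to stderr on failure.
remove_user() {
  user_id=$1
  attempt=1
  max_attempts=3  # Assumption: illustrative limit, not prescribed by the API.
  while :; do
    # -w appends the HTTP status as the last line of output.
    response=$(curl -sS "https://api.anthropic.com/v1/organizations/users/$user_id" \
        -X DELETE \
        -H 'anthropic-version: 2026-10-21' \
        -H "Authorization: Bearer $ANTHROPIC_API_KEY" \
        -w '\n%{http_code}') || return 1
    http_status=$(printf '%s\n' "$response" | tail -n 1)
    body=$(printf '%s\n' "$response" | sed '$d')

    if [ "$http_status" = "200" ]; then
      printf '%s\n' "$body"
      return 0
    fi

    # Simplification: match the quoted error code anywhere in the body.
    case "$body" in
      *'"concurrent_membership_change"'* | *'"api_key_requester_unconfirmed"'*) ;;
      *) printf '%s\n' "$body" >&2; return 1 ;;
    esac

    if [ "$attempt" -ge "$max_attempts" ]; then
      printf '%s\n' "$body" >&2
      return 1
    fi
    sleep $((attempt * 2))  # Assumption: linear backoff of 2s, then 4s.
    attempt=$((attempt + 1))
  done
}
```

Call it as `remove_user "$USER_ID"`. Keeping the final error body on stderr preserves the `request_id` needed when contacting support.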

### Response (200)

```json
{
  "id": "user_01WxYzAbCdEfGhJkMnPqRsTu",
  "type": "user_deleted",
  "user_id": "user_01WxYzAbCdEfGhJkMnPqRsTu"
}
```