---
title: Remove Workspace From Service Account
url: https://platform.claude.com/docs/en/api/organization/service_accounts/workspaces/remove
---

# Remove Workspace From Service Account

**DELETE** `/v1/organizations/service_accounts/{service_account_id}/workspaces/{workspace_id}`

**Requires an OAuth access token with the `org:admin` scope**, obtained from `ant auth login --scope org:admin` or from a workload identity federation (WIF) rule. Admin API keys are not accepted. See [Manage WIF with the Admin API](https://platform.claude.com/docs/en/manage-claude/wif-admin-api?sdk=http).

Remove a service account from a workspace.

This endpoint mirrors `DELETE /workspaces/{workspace_id}/service_accounts/{service_account_id}`,
addressed from the service-account side. Removal is idempotent: the request
returns 200 even if the membership was already removed.

The default workspace is a special case. Deleting the implicit
default-workspace membership returns 200 but is a no-op, so the membership
persists. Deleting an explicit default-workspace membership reverts the
service account to the implicit `workspace_user` membership.

Requests that target an archived workspace return 400.
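
The cases above can be summarized as a lookup from the starting state to the expected outcome. This is a minimal offline sketch, not part of the API: the function `describe_removal` and its state names are hypothetical.

```bash
# Hypothetical helper: prints "<HTTP status> <effect>" for a starting state.
# The state names are illustrative labels, not API values.
describe_removal() {
  case "$1" in
    member)           echo "200 membership removed" ;;
    already-removed)  echo "200 no change (idempotent)" ;;
    default-implicit) echo "200 no-op, implicit membership persists" ;;
    default-explicit) echo "200 reverts to implicit workspace_user membership" ;;
    archived)         echo "400 request rejected" ;;
    *)                echo "unknown state: $1" >&2; return 1 ;;
  esac
}

describe_removal default-implicit  # prints: 200 no-op, implicit membership persists
```

Because several states share the same status, a 200 alone does not show that the service account lost access to the default workspace.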

## Path parameters

- `service_account_id: string`

  ID of the service account.

- `workspace_id: string`

  ID of the workspace.

## Headers

- `"anthropic-version": optional string`

  The version of the Claude API you want to use.

  Read more about [versioning and the version history](https://platform.claude.com/docs/en/api/versioning?sdk=http).

## Returns

- `type: "service_account_workspace_member_deleted"`

  default: `service_account_workspace_member_deleted`

- `service_account_id: string`

  Tagged service account ID (`svac_...`) named in the delete request. Removal is idempotent; see the endpoint description for the implicit-membership no-op.

- `workspace_id: string`

  Tagged workspace ID (`wrkspc_...`) named in the delete request.
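
A client can check that these three fields match the request it sent. The following is a minimal sketch, assuming a flat JSON body whose string values contain no escaped quotes; the helpers `json_field` and `response_matches` and the sample IDs are hypothetical.

```bash
# Hypothetical helper: prints the string value of key $2 in JSON text $1.
# Assumption: each key and its value share a line, with no escaped quotes.
json_field() {
  printf '%s\n' "$1" |
    sed -n "s/.*\"$2\"[[:space:]]*:[[:space:]]*\"\([^\"]*\)\".*/\1/p"
}

# Hypothetical helper: succeeds if body $1 has the expected type and names
# service account $2 and workspace $3.
response_matches() {
  [ "$(json_field "$1" type)" = "service_account_workspace_member_deleted" ] &&
    [ "$(json_field "$1" service_account_id)" = "$2" ] &&
    [ "$(json_field "$1" workspace_id)" = "$3" ]
}

# Hypothetical sample body and IDs.
body='{"service_account_id": "svac_example", "type": "service_account_workspace_member_deleted", "workspace_id": "wrkspc_example"}'

if response_matches "$body" svac_example wrkspc_example; then
  echo "response matches request"
fi
```

The IDs are the ones named in the request, so a match confirms which membership was targeted, not that one existed beforehand. A real JSON parser is more robust than this `sed` pattern.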

## Errors

Any method can also return the general [HTTP errors](https://platform.claude.com/docs/en/api/errors?sdk=http).

Each code below is the value of `error.details.error_code` in the response body.

- `sandbox_egress_restricted` (HTTP status 403)

  The request came from a Claude sandbox with restricted network access, and such sandboxes cannot call this endpoint. Send the request from outside the sandbox, or from a sandbox with unrestricted network access.
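
To tell this error apart from other 403 responses, a client can check both the status and the error code. This is a minimal sketch: `is_sandbox_restricted` is a hypothetical name, the sample body shows only the `error.details.error_code` path, and the text match assumes no other field is named `error_code`.

```bash
# Hypothetical helper: succeeds if status $1 is 403 and body $2 carries the
# sandbox_egress_restricted code.
# Assumption: "error_code" appears only under error.details.
is_sandbox_restricted() {
  [ "$1" = "403" ] &&
    printf '%s\n' "$2" |
    grep -q '"error_code"[[:space:]]*:[[:space:]]*"sandbox_egress_restricted"'
}

# Hypothetical, abbreviated error body.
error_body='{"error": {"details": {"error_code": "sandbox_egress_restricted"}}}'

if is_sandbox_restricted 403 "$error_body"; then
  echo "resend from outside the restricted sandbox"
fi
```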

## Example

```bash
curl https://api.anthropic.com/v1/organizations/service_accounts/$SERVICE_ACCOUNT_ID/workspaces/$WORKSPACE_ID \
    -X DELETE \
    -H 'anthropic-version: 2026-10-21' \
    -H "Authorization: Bearer $ANTHROPIC_API_KEY"
```

### Response (200)

```json
{
  "service_account_id": "service_account_id",
  "type": "service_account_workspace_member_deleted",
  "workspace_id": "workspace_id"
}
```
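
In a script, it can help to capture the HTTP status alongside the body and branch on it. The following is a minimal sketch, not an official client: the function name `remove_from_workspace`, the variable `OAUTH_ACCESS_TOKEN`, and the return codes are assumptions.

```bash
# Hypothetical wrapper: remove_from_workspace <service_account_id> <workspace_id>
# Assumption: OAUTH_ACCESS_TOKEN holds an OAuth token with the org:admin scope.
# Returns 0 on HTTP 200, 1 on any other status, and 2 if curl itself fails.
remove_from_workspace() {
  local base response status body
  base="https://api.anthropic.com/v1/organizations/service_accounts"

  # -w appends the status code on its own line after the response body.
  response=$(curl -sS -X DELETE -w '\n%{http_code}' \
    -H 'anthropic-version: 2026-10-21' \
    -H "Authorization: Bearer $OAUTH_ACCESS_TOKEN" \
    "$base/$1/workspaces/$2") || return 2

  status=$(printf '%s\n' "$response" | tail -n 1)  # last line: status code
  body=$(printf '%s\n' "$response" | sed '$d')     # all earlier lines: body

  if [ "$status" = "200" ]; then
    printf '%s\n' "$body"
  else
    printf 'HTTP %s: %s\n' "$status" "$body" >&2
    return 1
  fi
}
```

Call it as `remove_from_workspace "$SERVICE_ACCOUNT_ID" "$WORKSPACE_ID"`. Since removal is idempotent, retrying after a transport failure (return code 2) should be safe.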