---
title: Retrieve a Telemetry Destination
url: https://platform.claude.com/docs/en/api/organization/telemetry_destinations/retrieve
---

# Retrieve a Telemetry Destination

**GET** `/v1/organizations/telemetry_destinations/{destination_id}`

Read a destination's configuration, state, and most recent delivery results.

See the [OpenTelemetry export guide](https://platform.claude.com/docs/en/manage-claude/opentelemetry/api?sdk=http#delivery-and-health) to learn how the API delivers spans and when it disables a destination.

## Path parameters

- `destination_id: string`

  ID of the destination (`tdst_...`).

## Headers

- `"anthropic-version": optional string`

  The version of the Claude API you want to use.

  Read more in the [versioning and version history guide](https://platform.claude.com/docs/en/api/versioning?sdk=http).

## Returns

- `TelemetryDestination object`

  An OpenTelemetry destination: an OTLP/HTTP endpoint, the request headers sent with every delivery to it, what the exported spans contain, and which workspaces it covers. A destination belongs to an organization. A workspace's spans go to every enabled destination that covers it.

  - `type: "telemetry_destination"`

  - `id: string`

    The unique ID of the destination (`tdst_...`).

  - `created_at: string`

    Time the destination was created.

    format: date-time

  - `delivery_health: TelemetryDestinationDeliveryHealth`

    The most recent delivery results for this destination.

    - `traces: TelemetryDestinationSignalDeliveryHealth`

      The most recent results of span deliveries to this destination.

      - `last_error: string or null`

        A message that describes the most recent failed delivery to the destination, or `null` if no delivery has failed yet.

        Examples include `temporary DNS failure`, `TLS failure`, `timeout`, `connection failure`, `invalid address`, `HTTP error (status 503)`, and `redirect (status 301)`. The message is `invalid address` both for a hostname that doesn't exist and for an address that isn't publicly routable. The message never contains the endpoint's response body, a header value, a network address, or TLS details.

        `last_error` and `last_error_at` always change together. A later successful delivery doesn't clear them. If `last_success_at` is later than `last_error_at`, a delivery has succeeded since this failure.

        See the [OpenTelemetry export guide](https://platform.claude.com/docs/en/manage-claude/opentelemetry/api?sdk=http#delivery-errors) to learn the likely cause of each error.

      - `last_error_at: string or null`

        Time of the failure that `last_error` describes, or `null` if no delivery has failed yet. Changes together with `last_error`.

        format: date-time

      - `last_success_at: string or null`

        Time of the most recent successful delivery to the destination, or `null` if no delivery has succeeded yet.

        format: date-time

  - `display_name: string or null`

    Human-readable name for the destination, or `null` if none was set.

  - `endpoint_url: string`

    The base URL of the destination's OTLP/HTTP endpoint, exactly as registered.

    On delivery, the API appends the per-signal path, such as `/v1/traces`, unless `traces.endpoint_url` is set.

  - `header_names: array of string`

    Names of the registered request headers. Header values are write-only and are never returned.

  - `state: TelemetryDestinationState`

    Whether the destination receives deliveries.

    - `TelemetryDestinationStateEnabled object`

      The telemetry destination receives the spans of the workspaces that it covers.

      - `type: "enabled"`

    - `TelemetryDestinationStateDisabled object`

      The API doesn't deliver anything to the telemetry destination.

      Spans produced while it is disabled aren't delivered later.

      - `type: "disabled"`

      - `reason: TelemetryDestinationDisabledReason`

        Whether a caller or the API disabled the destination and, when the API did, why. Read-only.

        - `TelemetryDestinationDisabledReasonCaller object`

          A caller disabled the destination with an update that set `state` to `disabled`.

          - `type: "caller"`

        - `TelemetryDestinationDisabledReasonSustainedFailure object`

          The API disabled the destination because deliveries to it kept failing, with no successful delivery in between, for longer than a threshold. Anthropic configures the threshold, and its value is not part of this contract. If the most recent failure was an invalid address, the reason is `invalid_address` instead.

          - `type: "sustained_failure"`

        - `TelemetryDestinationDisabledReasonInvalidAddress object`

          The API disabled the destination because deliveries to it failed for longer than the `sustained_failure` threshold, and the most recent failure was an invalid address.

          An address is invalid when the DNS answer says that the endpoint's hostname doesn't exist or doesn't have an address, or when the address that the API would connect to is reserved or isn't publicly routable, for example a loopback, link-local, private-network, or cloud-metadata address. The API doesn't connect to such an address, and it retries the delivery a bounded number of times, as it does after a timeout. A DNS lookup that times out or ends in a server failure counts as a temporary DNS failure, not an invalid address.

          - `type: "invalid_address"`

        - `TelemetryDestinationDisabledReasonRedirect object`

          The API disabled the destination because the endpoint answered a delivery with a 3xx status. The API never follows redirects, and a single 3xx response disables the destination immediately.

          - `type: "redirect"`

  - `traces: TelemetryDestinationTraces`

    The destination's settings for the traces it receives.

    - `content_mode: TelemetryDestinationContentMode`

      What the exported spans contain.

      - `"metadata_only"`

        The spans contain identifiers, timing, status, token counts, and similar metadata. They don't contain prompt text, completion text, or tool inputs and outputs.

      - `"content"`

        The spans contain the same metadata as `metadata_only`, plus message and tool content.

        An organization with a data-handling restriction, such as one under HIPAA, can't choose this mode. The API exports only metadata for such an organization, even to a destination whose `content_mode` is already `content`.

    - `enabled: boolean`

      Whether the destination receives traces. When `enabled` is `false`, the destination keeps its other settings.

    - `endpoint_url: string or null`

      The full URL that the API posts traces to, exactly as registered, or `null` if the destination doesn't have one.

      When it is `null`, the API posts traces to the destination's `endpoint_url` with `/v1/traces` appended.

    - `max_content_bytes: number or null`

      The maximum number of content bytes that one exported span can contain, or `null` if only the API's maximum applies.

      Content means model prompts and responses, and tool inputs and outputs. The API shortens longer content to this size before it delivers the span. A destination whose `content_mode` is `metadata_only` keeps this value, which takes effect once `content_mode` is `content`.

      format: int32

  - `updated_at: string`

    Time of the last change to the destination's configuration or state. Changes to `delivery_health` don't affect it.

    An update that sets a header value always changes `updated_at`, even when the value is the same as before. Adding or removing a single workspace on the destination's list doesn't change it, but an update to the destination that changes the list does.

    format: date-time

  - `workspaces: TelemetryDestinationWorkspaces`

    Which of the organization's workspaces the destination covers.

    - `TelemetryDestinationWorkspacesAll object`

      The destination covers every workspace of the organization, including the default workspace, archived workspaces, and workspaces created later. It doesn't have a workspace list.

      - `type: "all"`

    - `TelemetryDestinationWorkspacesInclude object`

      The destination covers the workspaces on its list, and no others.

      - `type: "include"`

    - `TelemetryDestinationWorkspacesExclude object`

      The destination covers every workspace of the organization except the workspaces on its list. A workspace created later is covered until it is added to the list.

      - `type: "exclude"`
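
The `state`, `traces`, and `workspaces` fields together decide whether a workspace's spans reach this destination, where they are posted, and how much content they carry. The following is a minimal sketch of those rules, not the API's implementation. The function names, the `otel.example.com` URL, and the workspace IDs are hypothetical. It assumes that you supply the workspace list and the organization's data-handling restriction yourself (this response includes neither), that `endpoint_url` has no trailing slash, and that JSON `null` is passed as the string `null`.

```bash
# Hypothetical helper: succeeds if the destination covers the workspace.
# Arguments: workspaces.type, workspace ID, then the destination's list.
covers_workspace() {
  local mode="$1" workspace="$2" listed="no" entry
  shift 2
  for entry in "$@"; do
    if [ "$entry" = "$workspace" ]; then
      listed="yes"
    fi
  done
  case "$mode" in
    all) return 0 ;;                 # every workspace, no list
    include) [ "$listed" = "yes" ] ;; # only workspaces on the list
    exclude) [ "$listed" = "no" ] ;;  # everything except the list
    *) return 1 ;;                   # assumption: unknown type is not covered
  esac
}

# Hypothetical helper: prints the URL that the workspace's spans go to,
# or returns 1 if this destination doesn't receive them.
# Arguments: state.type, traces.enabled, endpoint_url, traces.endpoint_url,
# then the arguments of covers_workspace.
trace_target() {
  local state="$1" enabled="$2" base="$3" override="$4"
  shift 4
  if [ "$state" != "enabled" ] || [ "$enabled" != "true" ]; then
    return 1
  fi
  covers_workspace "$@" || return 1
  if [ "$override" != "null" ]; then
    printf '%s\n' "$override"         # full URL, used as registered
  else
    printf '%s/v1/traces\n' "$base"   # assumption: no trailing slash on base
  fi
}

# Hypothetical helper: describes how much content one span can carry.
# Arguments: content_mode, max_content_bytes, restricted (true or false).
content_limit() {
  if [ "$1" != "content" ] || [ "$3" = "true" ]; then
    echo "metadata only"
  elif [ "$2" = "null" ]; then
    echo "API maximum"
  else
    echo "$2 bytes"
  fi
}

# Hypothetical IDs: ws-a is covered because only ws-b is excluded.
trace_target enabled true https://otel.example.com null exclude ws-a ws-b
# prints https://otel.example.com/v1/traces
content_limit content 4096 true
# prints metadata only
```

Both `state.type` and `traces.enabled` are checked because either one can stop trace delivery on its own.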

## Example

```bash
curl https://api.anthropic.com/v1/organizations/telemetry_destinations/$DESTINATION_ID \
    -H 'anthropic-version: 2026-10-21' \
    -H "Authorization: Bearer $ANTHROPIC_API_KEY"
```

### Response (200)

```json
{
  "id": "id",
  "created_at": "2019-12-27T18:11:19.117Z",
  "delivery_health": {
    "traces": {
      "last_error": "last_error",
      "last_error_at": "2019-12-27T18:11:19.117Z",
      "last_success_at": "2019-12-27T18:11:19.117Z"
    }
  },
  "display_name": "display_name",
  "endpoint_url": "endpoint_url",
  "header_names": [
    "string"
  ],
  "state": {
    "type": "enabled"
  },
  "traces": {
    "content_mode": "metadata_only",
    "enabled": true,
    "endpoint_url": "endpoint_url",
    "max_content_bytes": 0
  },
  "type": "telemetry_destination",
  "updated_at": "2019-12-27T18:11:19.117Z",
  "workspaces": {
    "type": "all"
  }
}
```
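
Because a successful delivery doesn't clear `last_error`, a non-null error alone doesn't mean the destination is failing now. One possible way to summarize this response is sketched here: report `state` first, then compare `last_success_at` with `last_error_at`. The function names and the status labels are hypothetical, not values that the API returns. The sketch assumes that `jq` is installed and that both timestamps use the same UTC format as the sample response, so that comparing them as strings matches comparing them as times.

```bash
# Hypothetical helper: summarizes state.type and state.reason.type.
describe_state() {
  if [ "$1" = "enabled" ]; then
    echo "enabled"
    return 0
  fi
  case "$2" in
    caller) echo "disabled by a caller" ;;
    sustained_failure) echo "disabled by the API: deliveries kept failing" ;;
    invalid_address) echo "disabled by the API: invalid address" ;;
    redirect) echo "disabled by the API: endpoint answered with a 3xx" ;;
    *) echo "disabled: $2" ;;
  esac
}

# Hypothetical helper: labels delivery health from last_error_at and
# last_success_at. jq -r prints JSON null as the string "null".
delivery_status() {
  local error_at="$1" success_at="$2"
  if [ "$error_at" = "null" ] && [ "$success_at" = "null" ]; then
    echo "no deliveries yet"
  elif [ "$error_at" = "null" ]; then
    echo "healthy"
  elif [ "$success_at" = "null" ]; then
    echo "failing"
  elif [ "$success_at" \> "$error_at" ]; then
    # Assumption: same UTC format, so string order equals time order.
    echo "recovered"
  else
    echo "failing"
  fi
}

# Hypothetical helper: fetches a destination and prints both summaries.
# curl -f makes an HTTP error status return a nonzero exit code.
check_destination() {
  local body
  body=$(curl -fsS "https://api.anthropic.com/v1/organizations/telemetry_destinations/$1" \
    -H 'anthropic-version: 2026-10-21' \
    -H "Authorization: Bearer $ANTHROPIC_API_KEY") || return 1
  describe_state \
    "$(printf '%s' "$body" | jq -r '.state.type')" \
    "$(printf '%s' "$body" | jq -r '.state.reason.type')"
  delivery_status \
    "$(printf '%s' "$body" | jq -r '.delivery_health.traces.last_error_at')" \
    "$(printf '%s' "$body" | jq -r '.delivery_health.traces.last_success_at')"
}

# Illustrative timestamps: the success is one minute after the failure.
delivery_status 2019-12-27T18:11:19.117Z 2019-12-27T18:12:19.117Z
# prints recovered
```

To query a live destination, run `check_destination "$DESTINATION_ID"`. The sketch labels equal timestamps as `failing`, since only a later `last_success_at` shows that a delivery succeeded after the failure.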

## Example (Claude Platform on AWS)

```bash
curl https://aws-external-anthropic.$AWS_REGION.api.aws/v1/organizations/telemetry_destinations/$DESTINATION_ID \
    -H 'anthropic-version: 2026-10-21' \
    --aws-sigv4 "aws:amz:$AWS_REGION:aws-external-anthropic" \
    --user "$AWS_ACCESS_KEY_ID:$AWS_SECRET_ACCESS_KEY" \
    -H "x-amz-security-token: $AWS_SESSION_TOKEN" \
    -H "anthropic-workspace-id: $ANTHROPIC_AWS_WORKSPACE_ID"
```

## Example (Google Cloud, Anthropic managed)

```bash
curl https://claude.googleapis.com/v1/projects/$ANTHROPIC_GOOGLE_CLOUD_PROJECT/locations/global/claudeOrganization/invoke/v1/organizations/telemetry_destinations/$DESTINATION_ID \
    -H 'anthropic-version: 2026-10-21' \
    -H "Authorization: Bearer $(gcloud auth application-default print-access-token)"
```