---
title: Retrieve API Key (Admin API)
url: https://platform.claude.com/docs/en/api/organization/api_keys/retrieve
---

# Retrieve API Key (Admin API)

**GET** `/v1/organizations/api_keys/{api_key_id}`

Retrieve information about a single API key in your organization, looked up by its ID. This Admin API endpoint requires an Admin API key, is intended for programmatic key management, and never returns the key's secret value. To view or create your own API keys, go to [API keys](https://platform.claude.com/keys/api-keys) in the Claude Console.

## Path parameters

- `api_key_id: string`

  ID of the API key.

## Headers

- `"anthropic-version": optional string`

  The version of the Claude API you want to use.

  For details, see [versioning and version history](https://platform.claude.com/docs/en/api/versioning?sdk=http).
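
The path parameter and the optional version header can be combined in a small wrapper. This is a minimal sketch: the function name `request_api_key` is hypothetical, and it assumes `ANTHROPIC_API_KEY` holds an Admin API key sent as a bearer token.

```bash
# Hypothetical helper. Usage: request_api_key API_KEY_ID [VERSION]
# Assumption: ANTHROPIC_API_KEY holds an Admin API key.
request_api_key() {
  # ${2:+...} expands to the -H option only when a version argument is given.
  curl -sS "https://api.anthropic.com/v1/organizations/api_keys/$1" \
      ${2:+-H "anthropic-version: $2"} \
      -H "Authorization: Bearer $ANTHROPIC_API_KEY"
}
```

For example, `request_api_key "$API_KEY_ID" 2026-10-21` sends the version header, while `request_api_key "$API_KEY_ID"` omits it.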

## Returns

- `APIKey object`

  - `type: "api_key"`

    Object type.

    For API keys, this is always `"api_key"`.

    default: api_key

  - `id: string`

    ID of the API key.

  - `created_at: string`

    RFC 3339 datetime string indicating when the API key was created.

    format: date-time

  - `created_by: APIKeyCreatedBy or null`

    The ID and type of the actor that created the API key, or `null` when the creator is not recorded (legacy, workload-identity-federated, or system-created keys).

    - `type: "service_account" or "user"`

      Type of the actor that created the API key.

      - `"service_account"`

      - `"user"`

    - `id: string`

      ID of the actor that created the API key.

  - `expires_at: string or null`

    RFC 3339 datetime string indicating when the API key expires, or `null` if it never expires.

    format: date-time

  - `key_type: APIKeyType`

    Type of the API key.

    - `"user"` or `"service_account"`: acts as the user or service account in `principal`.
    - `"legacy_workspace"`: has a Workspace and no `principal`.
    - `"legacy_admin"`: an Admin API key, which has no Workspace and no `principal`.

    No type will ever need more data, because `principal` and `scope` hold it.

    - `"legacy_admin"`

    - `"legacy_workspace"`

    - `"service_account"`

    - `"user"`

  - `name: string`

    Name of the API key.

  - `partial_key_hint: string or null`

    Partially redacted form of the API key (for example, `sk-ant-api03-R2D...igAA`) that helps identify it without exposing the secret value.

  - `principal: APIKeyUserActor or APIKeyServiceAccountActor or null`

    The principal the API key acts as (a User or a Service Account), or `null` if the API key is not bound to a principal.

    - `APIKeyUserActor object`

      - `type: "user_actor"`

        Principal type. Always `"user_actor"` for a User.

        default: user_actor

      - `user_id: string`

        ID of the User the API key acts as.

    - `APIKeyServiceAccountActor object`

      - `type: "service_account_actor"`

        Principal type. Always `"service_account_actor"` for a Service Account.

        default: service_account_actor

      - `service_account_id: string`

        ID of the Service Account the API key acts as.

  - `scope: APIKeyOrganizationScope or APIKeyWorkspaceScope`

    Where the API key belongs. A key that has a Workspace returns `{"type": "workspace", "workspace_id": "wrkspc_..."}`, with the Workspace's real ID even when it is the organization's default Workspace. An Admin API key, or a principal-bound API key that has no Workspace, returns `{"type": "organization"}`.

    - `APIKeyOrganizationScope object`

      - `type: "organization"`

        Scope type. Always `"organization"`: the API key has no Workspace. Only a principal-bound API key or an Admin API key can have this scope.

        default: organization

    - `APIKeyWorkspaceScope object`

      - `type: "workspace"`

        Scope type. Always `"workspace"`: the API key belongs to one Workspace.

        default: workspace

      - `workspace_id: string`

        ID of the Workspace the API key belongs to, including when it is the organization's default Workspace.

  - `status: "active" or "archived" or "expired" or "inactive"`

    Status of the API key.

    - `"active"`

    - `"archived"`

    - `"expired"`

    - `"inactive"`
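
The descriptions of `key_type`, `principal`, and `scope` imply a small set of valid combinations, which can be sketched as a lookup. The function name `describe_key` and its output strings are hypothetical, and the sketch assumes that a `"user"` key always pairs with `"user_actor"` and a `"service_account"` key with `"service_account_actor"`.

```bash
# Hypothetical helper. Usage: describe_key KEY_TYPE PRINCIPAL_TYPE SCOPE_TYPE
# Pass the literal string "null" as PRINCIPAL_TYPE when principal is null.
describe_key() {
  case "$1:$2:$3" in
    # Principal-bound keys can be Workspace- or organization-scoped.
    # Assumption: key_type always matches the principal's type.
    user:user_actor:workspace | user:user_actor:organization)
      echo "acts as a User ($3 scope)" ;;
    service_account:service_account_actor:workspace | service_account:service_account_actor:organization)
      echo "acts as a Service Account ($3 scope)" ;;
    # A legacy Workspace key has a Workspace and no principal.
    legacy_workspace:null:workspace)
      echo "legacy Workspace key" ;;
    # An Admin API key has no Workspace and no principal.
    legacy_admin:null:organization)
      echo "Admin API key" ;;
    # Any other combination is not described on this page.
    *)
      echo "unexpected combination: $1, $2, $3" >&2
      return 1 ;;
  esac
}
```

If `jq` is available, `jq -r '.key_type'`, `jq -r '.principal.type'`, and `jq -r '.scope.type'` extract the three arguments from a response; the second prints `null` when `principal` is `null`.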

## Example

```bash
# API_KEY_ID is the ID of the key to retrieve; ANTHROPIC_API_KEY must hold an Admin API key.
curl "https://api.anthropic.com/v1/organizations/api_keys/$API_KEY_ID" \
    -H 'anthropic-version: 2026-10-21' \
    -H "Authorization: Bearer $ANTHROPIC_API_KEY"
```
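
By default, `curl` exits with status 0 even when the server returns an HTTP error, so a script needs to check the status code itself. The sketch below wraps the same request; the function name `retrieve_api_key` is hypothetical, and it assumes that any status other than 200 should be treated as a failure.

```bash
# Hypothetical helper. Usage: retrieve_api_key API_KEY_ID
# Prints the JSON body on success; prints the error to stderr and returns 1 otherwise.
retrieve_api_key() {
  local response code body
  # -w appends the HTTP status code on its own line after the body.
  response=$(curl -sS -w '\n%{http_code}' \
      "https://api.anthropic.com/v1/organizations/api_keys/$1" \
      -H 'anthropic-version: 2026-10-21' \
      -H "Authorization: Bearer $ANTHROPIC_API_KEY") || return 1
  code=$(printf '%s\n' "$response" | tail -n 1)  # last line: status code
  body=$(printf '%s\n' "$response" | sed '$d')   # everything before it: body
  # Assumption: only 200 counts as success.
  if [ "$code" = "200" ]; then
    printf '%s\n' "$body"
  else
    printf 'HTTP %s: %s\n' "$code" "$body" >&2
    return 1
  fi
}
```

Sending errors to stderr keeps stdout limited to the key object, so `retrieve_api_key "$API_KEY_ID" > key.json` does not write an error body into the file.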

### Response (200)

```json
{
  "id": "apikey_01BcDeFgHjKmNpQrStUvWxYz",
  "created_at": "2024-10-30T23:58:27.427722Z",
  "created_by": {
    "id": "user_01WxYzAbCdEfGhJkMnPqRsTu",
    "type": "user"
  },
  "expires_at": "2024-10-30T23:58:27.427722Z",
  "key_type": "user",
  "name": "Developer Key",
  "partial_key_hint": "sk-ant-api03-R2D...igAA",
  "principal": {
    "type": "user_actor",
    "user_id": "user_01WxYzAbCdEfGhJkMnPqRsTu"
  },
  "scope": {
    "type": "workspace",
    "workspace_id": "wrkspc_01AbCdEfGhJkLmNpQrStUvWx"
  },
  "status": "active",
  "type": "api_key"
}
```
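
A key-management script can combine `status` and `expires_at` from this response to decide whether a key is still usable. This is a minimal sketch: the function name `key_is_usable` is hypothetical, and it assumes that only `"active"` keys are usable and that timestamps are in UTC with a `Z` suffix, as `created_at` is in the response.

```bash
# Hypothetical helper. Usage: key_is_usable STATUS EXPIRES_AT
# Pass the literal string "null" as EXPIRES_AT when the key never expires.
key_is_usable() {
  local expires now
  # Assumption: archived, expired, and inactive keys are not usable.
  [ "$1" = "active" ] || return 1
  if [ "$2" = "null" ]; then
    return 0
  fi
  # Assumption: the timestamp is UTC. Keep YYYY-MM-DDTHH:MM:SS, then digits only.
  expires=$(printf '%s\n' "$2" | cut -c1-19 | tr -cd '0-9')
  now=$(date -u +%Y%m%d%H%M%S)
  # Succeeds only if the expiry lies in the future, to one-second precision.
  [ "$expires" -gt "$now" ]
}
```

With the response saved as a hypothetical `key.json` and `jq` installed, `key_is_usable "$(jq -r '.status' key.json)" "$(jq -r '.expires_at' key.json)"` runs the check. Comparing digit strings avoids `date` parsing flags that differ between GNU and BSD systems.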