---
title: Revoke API Key
url: https://platform.claude.com/docs/en/api/organization/api_keys/revoke
---

# Revoke API Key

**POST** `/v1/organizations/api_keys/{api_key_id}/revoke`

Permanently revoke an API key. This can't be undone.

The key's `status` becomes `archived`, and requests that use it are refused. If this
request returns a 5xx error, the API key might still work, so send the request again.
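
A minimal sketch of that retry behavior, using the same URL and headers as the `curl` example on this page. The function name `revoke_api_key`, the default of five attempts, and the linear backoff are assumptions for illustration, not values the API prescribes.

```bash
# Hypothetical helper: revoke a key, resending the request while the API returns 5xx.
# Prints the last response body and succeeds only if the last status was 200.
revoke_api_key() {
  api_key_id="$1"
  max_attempts="${2:-5}" # Assumption: five attempts is an arbitrary default.
  body_file=$(mktemp)
  attempt=1

  while :; do
    # Write the body to a file and capture only the HTTP status code.
    http_status=$(curl -s -o "$body_file" -w '%{http_code}' -X POST \
      "https://api.anthropic.com/v1/organizations/api_keys/$api_key_id/revoke" \
      -H 'Content-Length: 0' \
      -H 'anthropic-version: 2026-10-21' \
      -H "Authorization: Bearer $ANTHROPIC_API_KEY")

    case "$http_status" in
      5??)
        # The key might still work, so try again unless attempts are used up.
        [ "$attempt" -lt "$max_attempts" ] || break
        sleep "$attempt" # Assumption: wait 1s, 2s, 3s, and so on.
        attempt=$((attempt + 1))
        ;;
      *) break ;; # Success or a non-5xx result: stop retrying.
    esac
  done

  cat "$body_file"
  rm -f "$body_file"
  [ "$http_status" = "200" ]
}
```

Call it as `revoke_api_key "$API_KEY_ID"`. A non-zero exit status means the revocation was not confirmed, so treat the key as possibly still usable.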

## Path parameters

- `api_key_id: string`

  ID of the API key.

## Headers

- `"anthropic-version": optional string`

  The version of the Claude API you want to use.

  Read more about [versioning and our version history](https://platform.claude.com/docs/en/api/versioning?sdk=http).

## Returns

- `APIKey object`

  - `type: "api_key"`

    Object type.

    For API keys, this is always `"api_key"`.

    default: api_key

  - `id: string`

    ID of the API key.

  - `created_at: string`

    RFC 3339 datetime string indicating when the API key was created.

    format: date-time

  - `created_by: APIKeyCreatedBy or null`

    The ID and type of the actor that created the API key, or `null` when the
    creator is not recorded (legacy, workload-identity-federated, or
    system-created keys).

    - `type: "service_account" or "user"`

      Type of the actor that created the object.

      - `"service_account"`

      - `"user"`

    - `id: string`

      ID of the actor that created the object.

  - `expires_at: string or null`

    RFC 3339 datetime string indicating when the API key expires, or `null` if it never expires.

    format: date-time

  - `key_type: APIKeyType`

    Type of the API key.

    - `"user"` or `"service_account"`: acts as the user or service account in `principal`.
    - `"legacy_workspace"`: has a Workspace and no `principal`.
    - `"legacy_admin"`: an Admin API key, which has no Workspace and no `principal`.

    No key type will ever need additional fields, because `principal` and `scope` already hold the type-specific data.

    - `"legacy_admin"`

    - `"legacy_workspace"`

    - `"service_account"`

    - `"user"`

  - `name: string`

    Name of the API key.

  - `partial_key_hint: string or null`

    Partially redacted hint for the API key.

  - `principal: APIKeyUserActor or APIKeyServiceAccountActor or null`

    The principal the API key acts as (a User or a Service Account), or `null` if the API key is not bound to a principal.

    - `APIKeyUserActor object`

      - `type: "user_actor"`

        Principal type. Always `"user_actor"` for a User.

        default: user_actor

      - `user_id: string`

        ID of the User the API key acts as.

    - `APIKeyServiceAccountActor object`

      - `type: "service_account_actor"`

        Principal type. Always `"service_account_actor"` for a Service Account.

        default: service_account_actor

      - `service_account_id: string`

        ID of the Service Account the API key acts as.

  - `scope: APIKeyOrganizationScope or APIKeyWorkspaceScope`

    Where the API key belongs: its Workspace (`{"type": "workspace", "workspace_id": "wrkspc_..."}`, with the Workspace's real ID even when it is the organization's default Workspace), or the organization (`{"type": "organization"}`) for an Admin API key or a principal-bound API key that has no Workspace.

    - `APIKeyOrganizationScope object`

      - `type: "organization"`

        Scope type. Always `"organization"`: the API key has no Workspace. Only a principal-bound API key or an Admin API key can have this scope.

        default: organization

    - `APIKeyWorkspaceScope object`

      - `type: "workspace"`

        Scope type. Always `"workspace"`: the API key belongs to one Workspace.

        default: workspace

      - `workspace_id: string`

        ID of the Workspace the API key belongs to, including when it is the organization's default Workspace.

  - `status: "active" or "archived" or "expired" or "inactive"`

    Status of the API key.

    - `"active"`

    - `"archived"`

    - `"expired"`

    - `"inactive"`
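
The sketch below shows one way to combine `key_type`, `principal`, and `scope` to report who a revoked key acted as and where it belonged. The helpers `json_string` and `describe_api_key` are hypothetical. The `sed` lookup is a dependency-free shortcut that assumes each field name it reads appears only once in the object.

```bash
# Hypothetical helper: print the string value of field $1 in the JSON text $2.
# Assumption: the field name appears only once in the object.
json_string() {
  printf '%s\n' "$2" |
    sed -n "s/.*\"$1\"[[:space:]]*:[[:space:]]*\"\([^\"]*\)\".*/\1/p" |
    head -n 1
}

# Hypothetical helper: read an APIKey object on stdin and summarize it.
describe_api_key() {
  json=$(cat)

  # key_type tells you which kind of principal to expect, if any.
  case "$(json_string key_type "$json")" in
    user) actor="user $(json_string user_id "$json")" ;;
    service_account) actor="service account $(json_string service_account_id "$json")" ;;
    legacy_workspace | legacy_admin) actor="no principal" ;;
    *) actor="unrecognized key type" ;;
  esac

  # Only a workspace scope has a workspace_id.
  workspace_id=$(json_string workspace_id "$json")
  if [ -n "$workspace_id" ]; then
    scope="workspace $workspace_id"
  else
    scope="organization"
  fi

  printf '%s, %s\n' "$actor" "$scope"
}

# Abbreviated object for an Admin API key.
echo '{"key_type": "legacy_admin", "principal": null, "scope": {"type": "organization"}}' |
  describe_api_key
# prints: no principal, organization
```

For anything beyond a quick script, a real JSON parser such as `jq` is a sturdier choice than pattern matching.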

## Errors

Any method can also return the general [HTTP errors](https://platform.claude.com/docs/en/api/errors?sdk=http).

Each code below is the value of `error.details.error_code` in the response body.

- `api_key_requester_unconfirmed` (HTTP status 403)

  The API could not confirm that this request came from your organization, so it refused a change to an API key.

  - If you were updating an API key, the key did not change.
  - If you were archiving a service account, it is archived, but some of its API keys are not.
  - If you were removing a user, they are still a member, but they may be signed out and some of their API keys may be turned off.

  It is safe to send the same request again. If the error continues, contact Anthropic support and give them the `request_id` from this response.

- `sandbox_egress_restricted` (HTTP status 403)

  The request came from a Claude sandbox with restricted network access, and such sandboxes are not allowed to make this request. Send it from outside the sandbox, or from a sandbox with unrestricted network access.
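
Both codes above share HTTP status 403 but call for different responses, so a client has to branch on `error.details.error_code`. This is a rough sketch: the function name `classify_revoke_error` and its output labels are hypothetical, and the sample body is trimmed to the one field the function reads.

```bash
# Hypothetical helper: read an error body on stdin and print a suggested next step.
classify_revoke_error() {
  # Assumption: "error_code" appears only once in the body.
  error_code=$(sed -n 's/.*"error_code"[[:space:]]*:[[:space:]]*"\([^"]*\)".*/\1/p')

  case "$error_code" in
    # Safe to send the same request again.
    api_key_requester_unconfirmed) echo "retry" ;;
    # The request has to be sent from a different environment.
    sandbox_egress_restricted) echo "send-from-unrestricted-network" ;;
    # No code from this list: consult the general HTTP errors.
    *) echo "check-general-errors" ;;
  esac
}

# Abbreviated error body.
echo '{"error": {"details": {"error_code": "api_key_requester_unconfirmed"}}}' |
  classify_revoke_error
# prints: retry
```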

## Example

```bash
curl "https://api.anthropic.com/v1/organizations/api_keys/$API_KEY_ID/revoke" \
    -X POST \
    -H 'Content-Length: 0' \
    -H 'anthropic-version: 2026-10-21' \
    -H "Authorization: Bearer $ANTHROPIC_API_KEY"
```

### Response (200)

```json
{
  "id": "apikey_01BcDeFgHjKmNpQrStUvWxYz",
  "created_at": "2024-10-30T23:58:27.427722Z",
  "created_by": {
    "id": "user_01WxYzAbCdEfGhJkMnPqRsTu",
    "type": "user"
  },
  "expires_at": "2024-10-30T23:58:27.427722Z",
  "key_type": "user",
  "name": "Developer Key",
  "partial_key_hint": "sk-ant-api03-R2D...igAA",
  "principal": {
    "type": "user_actor",
    "user_id": "user_01WxYzAbCdEfGhJkMnPqRsTu"
  },
  "scope": {
    "type": "workspace",
    "workspace_id": "wrkspc_01AbCdEfGhJkLmNpQrStUvWx"
  },
  "status": "active",
  "type": "api_key"
}
```
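
Because a revoked key's `status` becomes `archived`, a script can check that field before reporting success. A minimal sketch, where `is_revoked` is a hypothetical helper name and the sample input keeps only two fields:

```bash
# Hypothetical helper: succeed if the APIKey object on stdin has status "archived".
is_revoked() {
  grep -Eq '"status"[[:space:]]*:[[:space:]]*"archived"'
}

# Abbreviated response body.
if echo '{"status": "archived", "type": "api_key"}' | is_revoked; then
  echo "revoked"
else
  echo "not confirmed"
fi
# prints: revoked
```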