---
title: Rules
url: https://platform.claude.com/docs/en/api/organization/federation/rules
---

# Rules

## Create Federation Rule

**POST** `/v1/organizations/federation_rules`

**Requires an OAuth access token with the `org:admin` scope**, obtained from `ant auth login --scope org:admin` or a workload identity federation (WIF) rule; Admin API keys are not accepted. See [Manage WIF with the Admin API](https://platform.claude.com/docs/en/manage-claude/wif-admin-api?sdk=http).

Create a federation rule owned by your organization.

The referenced issuer and the target service account must already exist
in the same organization; invalid references are rejected with a 400
error. The workspace reference is also validated.

Workspace membership is not checked at rule creation. Instead, each token
exchange resolves a single enabled workspace and is rejected unless the
target service account is a member of that workspace (it is implicitly a
member of the default workspace).

Rules on well-known shared issuers (GitHub Actions, GitLab, Buildkite,
Terraform Cloud, Google) must constrain tenant identity via an
identity-bearing claim, a tenant-pinning subject prefix (such as
`repo:YOUR_ORG/...`), or a Common Expression Language (CEL) condition
referencing one of those identity claims (e.g. `claims.repository_owner`).

With an OAuth token, you can manage rules whose `oauth_scope` is
`workspace:developer` or `workspace:inference`. For other scopes, you may
need a Console session. See [Permissions and
constraints](https://platform.claude.com/docs/en/manage-claude/wif-admin-api?sdk=http#permissions-and-constraints).
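
The three ways of constraining tenant identity can be sketched as `match` objects for a GitHub Actions issuer. The organization name is hypothetical.

```bash
# Hypothetical tenant value; replace it with your own.
ORG="my-org"

# 1. Identity-bearing claim.
MATCH_CLAIM=$(printf '{"claims": {"repository_owner": "%s"}}' "$ORG")

# 2. Tenant-pinning subject prefix; the trailing * makes it a prefix match.
MATCH_PREFIX=$(printf '{"subject_prefix": "repo:%s/*"}' "$ORG")

# 3. CEL condition; the inner quotes are escaped so the JSON stays valid.
MATCH_CONDITION=$(printf '{"condition": "claims.repository_owner == \\"%s\\""}' "$ORG")

printf '%s\n' "$MATCH_CLAIM" "$MATCH_PREFIX" "$MATCH_CONDITION"
```

Each value is a candidate for the `match` field of the request body. Fields can also be combined in one object, in which case all of them must pass.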

### Headers

- `"anthropic-version": optional string`

  The version of the Claude API you want to use.

  Read more about [versioning and our version history](https://platform.claude.com/docs/en/api/versioning?sdk=http).

### Body parameters

- `issuer_id: string`

  Tagged ID of the federation issuer.

- `match: FederationRuleMatch`

  Conditions the verified JWT must satisfy for this rule to apply. At least one of `subject_prefix` (other than a wildcard-only value like `*`), `claims`, or `condition` is required; `audience` alone is not sufficient, and neither is an `iss` entry in `claims` that equals the issuer's own `issuer_url`.

  - `audience: optional string or null`

    Exact match against the `aud` claim (or any of its elements, if it is an array). When omitted, the JWT's `aud` must still equal Anthropic's expected audience for the issuer; setting this field overrides that default.

    maxLength: 1024

  - `claims: optional map[string] or null`

    Exact-match `{claim: value}` pairs against top-level claims. Only string-valued claims can be matched; use `condition` for non-string claims.

  - `condition: optional string or null`

    CEL expression over claims for logic the structural fields can't express. Must evaluate to a boolean and may reference only the `claims` variable; a constant-true expression (such as `true`) is rejected with 400.

    maxLength: 4096

  - `subject_prefix: optional string or null`

    Match the verified JWT `sub` claim. Exact match unless the value ends with `*`, in which case it is a prefix match. Example: `repo:my-org/my-repo:ref:refs/heads/main`.

    maxLength: 1024

- `name: string`

  Slug identifier (lowercase, digits, hyphens). Unique within the organization; a duplicate name returns 409.

  minLength: 1, maxLength: 255

- `oauth_scope: string`

  Space-separated OAuth scopes. With an OAuth token, you can set `workspace:developer` or `workspace:inference`. To set other scopes, such as `org:admin`, you may need a Console session. See [Permissions and constraints](https://platform.claude.com/docs/en/manage-claude/wif-admin-api?sdk=http#permissions-and-constraints).

  minLength: 1

- `target: ServiceAccountTarget`

  Identity that tokens minted via this rule act as. Currently always a `service_account` target.

  - `type: "service_account"`

  - `service_account_id: string`

    Tagged ID of the service account to mint tokens for.

  - `service_account_name: optional string or null`

    Service account's display name at read time. Ignored on writes.

- `applies_to_all_workspaces: optional boolean`

  When true, enables this rule for every workspace in the org (including workspaces created later).

- `attributes: optional map[string] or null`

  CEL expressions `{name: expr}` extracting named values from claims. Not yet supported; any non-empty value is rejected with 400.

- `description: optional string or null`

  Optional free-text description.

  maxLength: 2000

- `token_lifetime_seconds: optional number`

  Lifetime in seconds for access tokens minted via this rule (60-86400). Defaults to 3600 (1h). Minted tokens are capped at `max(60, min(this value, 2 × remaining assertion validity))` seconds.

  minimum: 60, maximum: 86400

- `workspace_id: optional string or null`

  Tagged ID of the workspace to enable this rule for. Required unless `applies_to_all_workspaces` is true. Additional workspaces can be added via the `/federation_rules/{federation_rule_id}/workspaces` sub-resource.
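
The `subject_prefix` rule (exact match unless the value ends with `*`) can be checked locally before creating a rule. This is a minimal sketch of the behavior described for that field, not the server's implementation; the `subject_matches` function and the subject values are hypothetical.

```bash
# Hypothetical helper: succeed if subject $2 satisfies subject_prefix $1.
subject_matches() {
  pattern=$1
  sub=$2
  case $pattern in
    *\*)
      # Trailing *: drop it and compare the remainder as a literal prefix.
      prefix=${pattern%\*}
      case $sub in
        "$prefix"*) return 0 ;;
        *) return 1 ;;
      esac
      ;;
    *)
      # No trailing *: require an exact match.
      [ "$sub" = "$pattern" ]
      ;;
  esac
}

SUB='repo:my-org/my-repo:ref:refs/heads/main'
subject_matches 'repo:my-org/*' "$SUB" && echo "match"          # prints "match"
subject_matches 'repo:my-org/my-repo' "$SUB" || echo "no match" # prints "no match"
```

The slash before the `*` matters: as a plain prefix, `repo:my-org*` would also cover `repo:my-org-other/...`, while `repo:my-org/*` would not.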

### Returns

- `FederationRule object`

  Authorization rule binding an external OIDC identity to Anthropic.

  At token exchange, the match conditions are evaluated and, if they pass,
  an OAuth access token is minted for the resolved target. The token is
  scoped to a single workspace where the rule is enabled; when the rule is
  enabled for more than one, the caller chooses the workspace at exchange
  time. For rules enabled via `workspace_ids` or
  `applies_to_all_workspaces`, the target service account must be a member
  of that workspace (it is implicitly a member of the default workspace).
  Rules carrying only the legacy `workspace_id` binding do not enforce
  this membership check.

  - `type: "federation_rule"`

    default: federation_rule

  - `id: string`

    Tagged ID of the federation rule.

  - `applies_to_all_workspaces: boolean`

    When true, this rule is enabled for every workspace in the org (including ones created after the rule). `workspace_ids` is ignored at exchange time.

  - `archived_at: string or null`

    If set, this rule is archived and rejects token exchange.

    format: date-time

  - `archived_by_actor_id: string or null`

    Tagged ID (`user_`/`svac_`) of the actor that archived this rule.

  - `attributes: map[string] or null`

    CEL expressions extracting named values from claims. Not yet supported; always null.

  - `created_at: string`

    When this rule was created.

    format: date-time

  - `created_by_actor_id: string or null`

    Tagged ID (`user_`/`svac_`) of the actor that created this rule.

  - `description: string or null`

    Optional free-text description.

  - `issuer_id: string`

    Tagged ID of the issuer whose tokens this rule accepts.

  - `issuer_name: string or null`

    Issuer's display name at read time.

  - `match: FederationRuleMatch`

    Conditions the verified JWT must satisfy for this rule to apply. All populated matcher fields must pass.

    - `audience: optional string or null`

      Exact match against the `aud` claim (or any of its elements, if it is an array). When omitted, the JWT's `aud` must still equal Anthropic's expected audience for the issuer; setting this field overrides that default.

      maxLength: 1024

    - `claims: optional map[string] or null`

      Exact-match `{claim: value}` pairs against top-level claims. Only string-valued claims can be matched; use `condition` for non-string claims.

    - `condition: optional string or null`

      CEL expression over claims for logic the structural fields can't express. Must evaluate to a boolean and may reference only the `claims` variable; a constant-true expression (such as `true`) is rejected with 400.

      maxLength: 4096

    - `subject_prefix: optional string or null`

      Match the verified JWT `sub` claim. Exact match unless the value ends with `*`, in which case it is a prefix match. Example: `repo:my-org/my-repo:ref:refs/heads/main`.

      maxLength: 1024

  - `name: string`

    Admin-chosen slug identifier.

  - `oauth_scope: string`

    Space-separated OAuth scopes granted on the minted token.

  - `target: ServiceAccountTarget`

    What this rule targets. Check `type` before reading the other fields. Tokens minted via a rule whose target `type` is `service_account` act as that service account.

    - `type: "service_account"`

    - `service_account_id: string`

      Tagged ID of the service account to mint tokens for.

    - `service_account_name: optional string or null`

      Service account's display name at read time. Ignored on writes.

  - `token_lifetime_seconds: number`

    Lifetime in seconds of access tokens minted via this rule. Minted tokens are capped at `max(60, min(this value, 2 × remaining assertion validity))` seconds.

  - `updated_at: string`

    When this rule was last updated.

    format: date-time

  - `updated_by_actor_id: string or null`

    Tagged ID (`user_`/`svac_`) of the actor that last updated this rule.

  - `workspace_id: string or null`

    Legacy single-workspace binding. Prefer `workspace_ids` and the `/federation_rules/{federation_rule_id}/workspaces` sub-resource for managing workspace enablement.

  - `workspace_ids: array of string`

    Tagged IDs of the workspaces this rule is enabled for. May be empty for older rules that only carry the legacy `workspace_id` binding. Ignored at exchange time when `applies_to_all_workspaces` is true (the list may still be non-empty).
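
The cap on `token_lifetime_seconds` means a minted token can expire sooner than the configured value. A minimal sketch of the formula follows, assuming "remaining assertion validity" is the number of seconds until the presented JWT expires; `effective_lifetime` is a hypothetical helper.

```bash
# Hypothetical helper: max(60, min(configured, 2 * remaining)) in seconds.
# Assumption: "remaining" is the time left before the presented JWT expires.
effective_lifetime() {
  configured=$1
  remaining=$2
  cap=$((2 * remaining))
  # min(configured, 2 * remaining)
  if [ "$configured" -lt "$cap" ]; then cap=$configured; fi
  # max(60, ...)
  if [ "$cap" -lt 60 ]; then cap=60; fi
  echo "$cap"
}

effective_lifetime 3600 7200  # prints 3600 (the configured value applies)
effective_lifetime 3600 300   # prints 600 (limited by the assertion)
effective_lifetime 3600 10    # prints 60 (the floor applies)
```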

### Errors

Any method can also return the general [HTTP errors](https://platform.claude.com/docs/en/api/errors?sdk=http).

Each code below is the value of `error.details.error_code` in the response body.

- `sandbox_egress_restricted` (HTTP status 403)

  The request came from a Claude sandbox with restricted network access, and such sandboxes are not allowed to make this request. Send it from outside the sandbox, or from a sandbox with unrestricted network access.
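
A script can check the error code to tell this failure apart from other 403 responses. In this sketch, `is_sandbox_egress_error` is a hypothetical helper, and the sample body is trimmed to the `error.details.error_code` path; a real response may carry additional fields.

```bash
# Hypothetical helper: succeed if the JSON body in $1 carries this error code.
# It uses a text match rather than a JSON parser, so it ignores nesting.
is_sandbox_egress_error() {
  printf '%s\n' "$1" |
    grep -Eq '"error_code"[[:space:]]*:[[:space:]]*"sandbox_egress_restricted"'
}

# Assumed, trimmed-down error body for illustration only.
BODY='{"error": {"details": {"error_code": "sandbox_egress_restricted"}}}'

if is_sandbox_egress_error "$BODY"; then
  echo "Send the request from outside the restricted sandbox."
fi
```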

### Example

```bash
curl https://api.anthropic.com/v1/organizations/federation_rules \
    -H 'Content-Type: application/json' \
    -H 'anthropic-version: 2026-10-21' \
    -H "Authorization: Bearer $ANTHROPIC_API_KEY" \
    -d '{
          "issuer_id": "fdis_01SDCCSbTxrXDpWc1phhtcfK",
          "match": {
            "claims": {
              "event_name": "push",
              "ref": "refs/heads/main",
              "repository_id": "123456789",
              "repository_owner_id": "987654321"
            }
          },
          "name": "prod-deploy-pipeline",
          "oauth_scope": "workspace:developer",
          "target": {
            "service_account_id": "svac_01SDCCSbTxrXDpWc1phhtcfK",
            "type": "service_account"
          },
          "workspace_id": "wrkspc_01AbCdEfGhJkLmNpQrStUvWx"
        }'
```

#### Response (200)

```json
{
  "id": "fdrl_01SDCCSbTxrXDpWc1phhtcfK",
  "applies_to_all_workspaces": true,
  "archived_at": "2019-12-27T18:11:19.117Z",
  "archived_by_actor_id": "archived_by_actor_id",
  "attributes": {
    "foo": "string"
  },
  "created_at": "2024-10-30T23:58:27.427722Z",
  "created_by_actor_id": "created_by_actor_id",
  "description": "description",
  "issuer_id": "issuer_id",
  "issuer_name": "issuer_name",
  "match": {
    "audience": "audience",
    "claims": {
      "foo": "string"
    },
    "condition": "condition",
    "subject_prefix": "subject_prefix"
  },
  "name": "prod-deploy-pipeline",
  "oauth_scope": "oauth_scope",
  "target": {
    "service_account_id": "svac_01SDCCSbTxrXDpWc1phhtcfK",
    "type": "service_account",
    "service_account_name": "service_account_name"
  },
  "token_lifetime_seconds": 0,
  "type": "federation_rule",
  "updated_at": "2024-10-30T23:58:27.427722Z",
  "updated_by_actor_id": "updated_by_actor_id",
  "workspace_id": "workspace_id",
  "workspace_ids": [
    "string"
  ]
}
```
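
When `applies_to_all_workspaces` is true, `workspace_id` can be omitted. The sketch below shows one possible request of that shape; the function name, rule name, subject, lifetime, and the `ANTHROPIC_OAUTH_TOKEN` variable (assumed to hold an `org:admin` OAuth access token) are all hypothetical.

```bash
# Hypothetical helper: create a rule enabled for every workspace.
# $1 = issuer ID, $2 = service account ID.
# Assumption: ANTHROPIC_OAUTH_TOKEN holds an org:admin OAuth access token.
create_org_wide_rule() {
  curl -sS https://api.anthropic.com/v1/organizations/federation_rules \
      -H 'Content-Type: application/json' \
      -H 'anthropic-version: 2026-10-21' \
      -H "Authorization: Bearer $ANTHROPIC_OAUTH_TOKEN" \
      -d @- <<EOF
{
  "issuer_id": "$1",
  "match": {"subject_prefix": "repo:my-org/my-repo:ref:refs/heads/main"},
  "name": "org-wide-inference",
  "oauth_scope": "workspace:inference",
  "target": {"type": "service_account", "service_account_id": "$2"},
  "applies_to_all_workspaces": true,
  "token_lifetime_seconds": 900
}
EOF
}

# Usage:
#   create_org_wide_rule fdis_01SDCCSbTxrXDpWc1phhtcfK svac_01SDCCSbTxrXDpWc1phhtcfK
```

The service account still needs to be a member of whichever workspace a given token exchange resolves to.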

## List Federation Rules

**GET** `/v1/organizations/federation_rules`

**Requires an OAuth access token with the `org:admin` scope**, obtained from `ant auth login --scope org:admin` or a workload identity federation (WIF) rule; Admin API keys are not accepted. See [Manage WIF with the Admin API](https://platform.claude.com/docs/en/manage-claude/wif-admin-api?sdk=http).

List federation rules in your organization.

Optionally filter by issuer with `issuer_id`. Archived rules are excluded
unless `include_archived=true`.

### Query parameters

- `include_archived: optional boolean`

  Include archived rules. Defaults to false.

  default: false

- `issuer_id: optional string`

  Filter to rules referencing this federation issuer.

- `limit: optional number`

  Number of results per page.

  default: 20, minimum: 1, maximum: 100

- `page: optional string`

  Opaque cursor from a previous response's `next_page`.
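
These parameters can be combined in one request. As a sketch, the hypothetical function below lists the rules for one issuer, including archived ones, assuming `ANTHROPIC_OAUTH_TOKEN` holds an `org:admin` OAuth access token.

```bash
# Hypothetical helper: first page of rules (up to 100) for issuer $1.
# Assumption: ANTHROPIC_OAUTH_TOKEN holds an org:admin OAuth access token.
list_rules_for_issuer() {
  # -G sends the --data-urlencode values as a GET query string.
  curl -sS -G https://api.anthropic.com/v1/organizations/federation_rules \
      -H 'anthropic-version: 2026-10-21' \
      -H "Authorization: Bearer $ANTHROPIC_OAUTH_TOKEN" \
      --data-urlencode "issuer_id=$1" \
      --data-urlencode 'include_archived=true' \
      --data-urlencode 'limit=100'
}

# Usage:
#   list_rules_for_issuer fdis_01SDCCSbTxrXDpWc1phhtcfK
```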

### Headers

- `"anthropic-version": optional string`

  The version of the Claude API you want to use.

  Read more about [versioning and our version history](https://platform.claude.com/docs/en/api/versioning?sdk=http).

### Returns

- `data: array of FederationRule`

  - `type: "federation_rule"`

    default: federation_rule

  - `id: string`

    Tagged ID of the federation rule.

  - `applies_to_all_workspaces: boolean`

    When true, this rule is enabled for every workspace in the org (including ones created after the rule). `workspace_ids` is ignored at exchange time.

  - `archived_at: string or null`

    If set, this rule is archived and rejects token exchange.

    format: date-time

  - `archived_by_actor_id: string or null`

    Tagged ID (`user_`/`svac_`) of the actor that archived this rule.

  - `attributes: map[string] or null`

    CEL expressions extracting named values from claims. Not yet supported; always null.

  - `created_at: string`

    When this rule was created.

    format: date-time

  - `created_by_actor_id: string or null`

    Tagged ID (`user_`/`svac_`) of the actor that created this rule.

  - `description: string or null`

    Optional free-text description.

  - `issuer_id: string`

    Tagged ID of the issuer whose tokens this rule accepts.

  - `issuer_name: string or null`

    Issuer's display name at read time.

  - `match: FederationRuleMatch`

    Conditions the verified JWT must satisfy for this rule to apply. All populated matcher fields must pass.

    - `audience: optional string or null`

      Exact match against the `aud` claim (or any of its elements, if it is an array). When omitted, the JWT's `aud` must still equal Anthropic's expected audience for the issuer; setting this field overrides that default.

      maxLength: 1024

    - `claims: optional map[string] or null`

      Exact-match `{claim: value}` pairs against top-level claims. Only string-valued claims can be matched; use `condition` for non-string claims.

    - `condition: optional string or null`

      CEL expression over claims for logic the structural fields can't express. Must evaluate to a boolean and may reference only the `claims` variable; a constant-true expression (such as `true`) is rejected with 400.

      maxLength: 4096

    - `subject_prefix: optional string or null`

      Match the verified JWT `sub` claim. Exact match unless the value ends with `*`, in which case it is a prefix match. Example: `repo:my-org/my-repo:ref:refs/heads/main`.

      maxLength: 1024

  - `name: string`

    Admin-chosen slug identifier.

  - `oauth_scope: string`

    Space-separated OAuth scopes granted on the minted token.

  - `target: ServiceAccountTarget`

    What this rule targets. Check `type` before reading the other fields. Tokens minted via a rule whose target `type` is `service_account` act as that service account.

    - `type: "service_account"`

    - `service_account_id: string`

      Tagged ID of the service account to mint tokens for.

    - `service_account_name: optional string or null`

      Service account's display name at read time. Ignored on writes.

  - `token_lifetime_seconds: number`

    Lifetime in seconds of access tokens minted via this rule. Minted tokens are capped at `max(60, min(this value, 2 × remaining assertion validity))` seconds.

  - `updated_at: string`

    When this rule was last updated.

    format: date-time

  - `updated_by_actor_id: string or null`

    Tagged ID (`user_`/`svac_`) of the actor that last updated this rule.

  - `workspace_id: string or null`

    Legacy single-workspace binding. Prefer `workspace_ids` and the `/federation_rules/{federation_rule_id}/workspaces` sub-resource for managing workspace enablement.

  - `workspace_ids: array of string`

    Tagged IDs of the workspaces this rule is enabled for. May be empty for older rules that only carry the legacy `workspace_id` binding. Ignored at exchange time when `applies_to_all_workspaces` is true (the list may still be non-empty).

- `next_page: string or null`

  Opaque cursor for the next page, or `null` if there are no more results.
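
To read every rule, pass each `next_page` value back as `page` until it is `null`. A minimal sketch of that loop follows; `list_all_rules` and `ANTHROPIC_OAUTH_TOKEN` (assumed to hold an `org:admin` OAuth access token) are hypothetical names, and the cursor is assumed to contain no double quotes.

```bash
# Hypothetical helper: print the JSON body of every page of rules.
# Assumption: ANTHROPIC_OAUTH_TOKEN holds an org:admin OAuth access token.
list_all_rules() {
  page=""
  while :; do
    # Send the cursor only after the first page.
    if [ -n "$page" ]; then
      set -- --data-urlencode "page=$page"
    else
      set --
    fi
    body=$(curl -sS --fail -G \
        https://api.anthropic.com/v1/organizations/federation_rules \
        -H 'anthropic-version: 2026-10-21' \
        -H "Authorization: Bearer $ANTHROPIC_OAUTH_TOKEN" \
        --data-urlencode 'limit=100' "$@") || return 1
    printf '%s\n' "$body"
    # Extract a string next_page; a null value yields an empty result.
    # Assumption: the cursor contains no double quotes.
    page=$(printf '%s\n' "$body" |
      sed -n 's/.*"next_page"[[:space:]]*:[[:space:]]*"\([^"]*\)".*/\1/p')
    [ -n "$page" ] || break
  done
}

# Usage:
#   list_all_rules > rules.txt
```

The `sed` extraction keeps the sketch free of extra dependencies; a JSON parser such as `jq` is more robust for production scripts.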

### Example

```bash
curl https://api.anthropic.com/v1/organizations/federation_rules \
    -H 'anthropic-version: 2026-10-21' \
    -H "Authorization: Bearer $ANTHROPIC_API_KEY"
```

#### Response (200)

```json
{
  "data": [
    {
      "id": "fdrl_01SDCCSbTxrXDpWc1phhtcfK",
      "applies_to_all_workspaces": true,
      "archived_at": "2019-12-27T18:11:19.117Z",
      "archived_by_actor_id": "archived_by_actor_id",
      "attributes": {
        "foo": "string"
      },
      "created_at": "2024-10-30T23:58:27.427722Z",
      "created_by_actor_id": "created_by_actor_id",
      "description": "description",
      "issuer_id": "issuer_id",
      "issuer_name": "issuer_name",
      "match": {
        "audience": "audience",
        "claims": {
          "foo": "string"
        },
        "condition": "condition",
        "subject_prefix": "subject_prefix"
      },
      "name": "prod-deploy-pipeline",
      "oauth_scope": "oauth_scope",
      "target": {
        "service_account_id": "svac_01SDCCSbTxrXDpWc1phhtcfK",
        "type": "service_account",
        "service_account_name": "service_account_name"
      },
      "token_lifetime_seconds": 0,
      "type": "federation_rule",
      "updated_at": "2024-10-30T23:58:27.427722Z",
      "updated_by_actor_id": "updated_by_actor_id",
      "workspace_id": "workspace_id",
      "workspace_ids": [
        "string"
      ]
    }
  ],
  "next_page": "next_page"
}
```

## Get Federation Rule

**GET** `/v1/organizations/federation_rules/{federation_rule_id}`

**Requires an OAuth access token with the `org:admin` scope**, obtained from `ant auth login --scope org:admin` or a workload identity federation (WIF) rule; Admin API keys are not accepted. See [Manage WIF with the Admin API](https://platform.claude.com/docs/en/manage-claude/wif-admin-api?sdk=http).

Retrieve a federation rule by its ID (`fdrl_...`).

### Path parameters

- `federation_rule_id: string`

  ID of the federation rule.

### Headers

- `"anthropic-version": optional string`

  The version of the Claude API you want to use.

  Read more about [versioning and our version history](https://platform.claude.com/docs/en/api/versioning?sdk=http).

### Returns

- `FederationRule object`

  Authorization rule binding an external OIDC identity to Anthropic.

  At token exchange, the match conditions are evaluated and, if they pass,
  an OAuth access token is minted for the resolved target. The token is
  scoped to a single workspace where the rule is enabled; when the rule is
  enabled for more than one, the caller chooses the workspace at exchange
  time. For rules enabled via `workspace_ids` or
  `applies_to_all_workspaces`, the target service account must be a member
  of that workspace (it is implicitly a member of the default workspace).
  Rules carrying only the legacy `workspace_id` binding do not enforce
  this membership check.

  - `type: "federation_rule"`

    default: federation_rule

  - `id: string`

    Tagged ID of the federation rule.

  - `applies_to_all_workspaces: boolean`

    When true, this rule is enabled for every workspace in the org (including ones created after the rule). `workspace_ids` is ignored at exchange time.

  - `archived_at: string or null`

    If set, this rule is archived and rejects token exchange.

    format: date-time

  - `archived_by_actor_id: string or null`

    Tagged ID (`user_`/`svac_`) of the actor that archived this rule.

  - `attributes: map[string] or null`

    CEL expressions extracting named values from claims. Not yet supported; always null.

  - `created_at: string`

    When this rule was created.

    format: date-time

  - `created_by_actor_id: string or null`

    Tagged ID (`user_`/`svac_`) of the actor that created this rule.

  - `description: string or null`

    Optional free-text description.

  - `issuer_id: string`

    Tagged ID of the issuer whose tokens this rule accepts.

  - `issuer_name: string or null`

    Issuer's display name at read time.

  - `match: FederationRuleMatch`

    Conditions the verified JWT must satisfy for this rule to apply. All populated matcher fields must pass.

    - `audience: optional string or null`

      Exact match against the `aud` claim (or any of its elements, if it is an array). When omitted, the JWT's `aud` must still equal Anthropic's expected audience for the issuer; setting this field overrides that default.

      maxLength: 1024

    - `claims: optional map[string] or null`

      Exact-match `{claim: value}` pairs against top-level claims. Only string-valued claims can be matched; use `condition` for non-string claims.

    - `condition: optional string or null`

      CEL expression over claims for logic the structural fields can't express. Must evaluate to a boolean and may reference only the `claims` variable; a constant-true expression (such as `true`) is rejected with 400.

      maxLength: 4096

    - `subject_prefix: optional string or null`

      Match the verified JWT `sub` claim. Exact match unless the value ends with `*`, in which case it is a prefix match. Example: `repo:my-org/my-repo:ref:refs/heads/main`.

      maxLength: 1024

  - `name: string`

    Admin-chosen slug identifier.

  - `oauth_scope: string`

    Space-separated OAuth scopes granted on the minted token.

  - `target: ServiceAccountTarget`

    What this rule targets. Check `type` before reading the other fields. Tokens minted via a rule whose target `type` is `service_account` act as that service account.

    - `type: "service_account"`

    - `service_account_id: string`

      Tagged ID of the service account to mint tokens for.

    - `service_account_name: optional string or null`

      Service account's display name at read time. Ignored on writes.

  - `token_lifetime_seconds: number`

    Lifetime in seconds of access tokens minted via this rule. Minted tokens are capped at `max(60, min(this value, 2 × remaining assertion validity))` seconds.

  - `updated_at: string`

    When this rule was last updated.

    format: date-time

  - `updated_by_actor_id: string or null`

    Tagged ID (`user_`/`svac_`) of the actor that last updated this rule.

  - `workspace_id: string or null`

    Legacy single-workspace binding. Prefer `workspace_ids` and the `/federation_rules/{federation_rule_id}/workspaces` sub-resource for managing workspace enablement.

  - `workspace_ids: array of string`

    Tagged IDs of the workspaces this rule is enabled for. May be empty for older rules that only carry the legacy `workspace_id` binding. Ignored at exchange time when `applies_to_all_workspaces` is true (the list may still be non-empty).
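
Three fields together determine where a rule is enabled. The hypothetical function below sketches them for rules enabled through `applies_to_all_workspaces`, through `workspace_ids`, or through only the legacy `workspace_id` binding; it is not the server's implementation, and the workspace IDs are made up.

```bash
# Hypothetical helper: describe how a rule applies to one workspace.
# $1 = workspace to check, $2 = applies_to_all_workspaces (true/false),
# $3 = space-separated workspace_ids, $4 = legacy workspace_id.
workspace_status() {
  workspace=$1
  all=$2
  ids=$3
  legacy=$4
  if [ "$all" = "true" ]; then
    # workspace_ids is ignored when the rule applies everywhere.
    echo "enabled, membership required"
    return 0
  fi
  # $ids is left unquoted on purpose so it splits into individual IDs.
  for id in $ids; do
    if [ "$id" = "$workspace" ]; then
      echo "enabled, membership required"
      return 0
    fi
  done
  # Rules carrying only the legacy binding do not enforce membership.
  if [ -z "$ids" ] && [ "$legacy" = "$workspace" ]; then
    echo "enabled, membership not enforced"
  else
    echo "not enabled"
  fi
}

workspace_status wrkspc_a true  "wrkspc_b" ""   # enabled, membership required
workspace_status wrkspc_a false "" wrkspc_a     # enabled, membership not enforced
workspace_status wrkspc_a false "wrkspc_b" ""   # not enabled
```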

### Example

```bash
curl https://api.anthropic.com/v1/organizations/federation_rules/$FEDERATION_RULE_ID \
    -H 'anthropic-version: 2026-10-21' \
    -H "Authorization: Bearer $ANTHROPIC_API_KEY"
```

#### Response (200)

```json
{
  "id": "fdrl_01SDCCSbTxrXDpWc1phhtcfK",
  "applies_to_all_workspaces": true,
  "archived_at": "2019-12-27T18:11:19.117Z",
  "archived_by_actor_id": "archived_by_actor_id",
  "attributes": {
    "foo": "string"
  },
  "created_at": "2024-10-30T23:58:27.427722Z",
  "created_by_actor_id": "created_by_actor_id",
  "description": "description",
  "issuer_id": "issuer_id",
  "issuer_name": "issuer_name",
  "match": {
    "audience": "audience",
    "claims": {
      "foo": "string"
    },
    "condition": "condition",
    "subject_prefix": "subject_prefix"
  },
  "name": "prod-deploy-pipeline",
  "oauth_scope": "oauth_scope",
  "target": {
    "service_account_id": "svac_01SDCCSbTxrXDpWc1phhtcfK",
    "type": "service_account",
    "service_account_name": "service_account_name"
  },
  "token_lifetime_seconds": 0,
  "type": "federation_rule",
  "updated_at": "2024-10-30T23:58:27.427722Z",
  "updated_by_actor_id": "updated_by_actor_id",
  "workspace_id": "workspace_id",
  "workspace_ids": [
    "string"
  ]
}
```

## Update Federation Rule

**POST** `/v1/organizations/federation_rules/{federation_rule_id}`

**Requires an OAuth access token with the `org:admin` scope**, obtained from `ant auth login --scope org:admin` or a workload identity federation (WIF) rule; Admin API keys are not accepted. See [Manage WIF with the Admin API](https://platform.claude.com/docs/en/manage-claude/wif-admin-api?sdk=http).

Partially update a federation rule.

`issuer_id` is immutable. `match` and `target` are replaced as whole
objects when set. Referenced service accounts and workspaces must exist
in your organization; invalid references are rejected with a 400 error.
Updating an archived rule returns 400; create a new rule instead.

Rules on well-known shared issuers (GitHub Actions, GitLab, Buildkite,
Terraform Cloud, Google) must constrain tenant identity via an
identity-bearing claim, a tenant-pinning subject prefix (such as
`repo:YOUR_ORG/...`), or a CEL condition referencing one of those
identity claims (e.g. `claims.repository_owner`). On these issuers, the
requirement is re-checked on every update: if an existing rule's stored
`match` does not yet constrain tenant identity, any update (even a rename
or description change) must also supply a conforming `match` in the same
request.

With an OAuth token, you can manage rules whose `oauth_scope` is
`workspace:developer` or `workspace:inference`. For other scopes, you may
need a Console session. See [Permissions and
constraints](https://platform.claude.com/docs/en/manage-claude/wif-admin-api?sdk=http#permissions-and-constraints).
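
As a sketch of the re-check on shared issuers, the hypothetical function below renames a rule and supplies a tenant-pinning `match` in the same request. It assumes the stored `match` only checked the `ref` claim, that `my-org` is your organization, and that `ANTHROPIC_OAUTH_TOKEN` holds an `org:admin` OAuth access token.

```bash
# Hypothetical helper: rename rule $1 to $2 and pin it to one tenant.
# Assumptions: the old match only had the ref claim, "my-org" is your org,
# and ANTHROPIC_OAUTH_TOKEN holds an org:admin OAuth access token.
rename_and_pin_rule() {
  curl -sS "https://api.anthropic.com/v1/organizations/federation_rules/$1" \
      -H 'Content-Type: application/json' \
      -H 'anthropic-version: 2026-10-21' \
      -H "Authorization: Bearer $ANTHROPIC_OAUTH_TOKEN" \
      -d @- <<EOF
{
  "name": "$2",
  "match": {
    "subject_prefix": "repo:my-org/*",
    "claims": {"ref": "refs/heads/main"}
  }
}
EOF
}

# Usage:
#   rename_and_pin_rule fdrl_01SDCCSbTxrXDpWc1phhtcfK prod-deploy-main
```

Because `match` is replaced as a whole object, the existing `ref` condition is repeated in the request; leaving it out would drop it from the rule.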

### Path parameters

- `federation_rule_id: string`

  ID of the federation rule to update.

### Headers

- `"anthropic-version": optional string`

  The version of the Claude API you want to use.

  Read more about [versioning and our version history](https://platform.claude.com/docs/en/api/versioning?sdk=http).

### Body parameters

- `applies_to_all_workspaces: optional boolean or null`

  When true, enables this rule for every workspace in the org (including workspaces created later). Setting `false` is rejected with 400 if no workspace would remain enabled; a rule with only a legacy `workspace_id` binding continues to mint tokens.

- `attributes: optional map[string] or null`

  Replaces the CEL expressions `{name: expr}` extracting named values from claims. Send `null` to clear them. Not yet supported; any non-empty value is rejected with 400.

- `description: optional string or null`

  Replaces the description. Omit to leave unchanged; send `null` to clear (the field is stored as an empty string).

  maxLength: 2000

- `match: optional FederationRuleMatch or null`

  Replaces the entire match object. All populated matcher fields must pass.

  - `audience: optional string or null`

    Exact match against the `aud` claim (or any of its elements, if it is an array). When omitted, the JWT's `aud` must still equal Anthropic's expected audience for the issuer; setting this field overrides that default.

    maxLength: 1024

  - `claims: optional map[string] or null`

    Exact-match `{claim: value}` pairs against top-level claims. Only string-valued claims can be matched; use `condition` for non-string claims.

  - `condition: optional string or null`

    CEL expression over claims for logic the structural fields can't express. Must evaluate to a boolean and may reference only the `claims` variable; a constant-true expression (such as `true`) is rejected with 400.

    maxLength: 4096

  - `subject_prefix: optional string or null`

    Match the verified JWT `sub` claim. Exact match unless the value ends with `*`, in which case it is a prefix match. Example: `repo:my-org/my-repo:ref:refs/heads/main`.

    maxLength: 1024

- `name: optional string or null`

  Replaces the slug identifier (lowercase, digits, hyphens). Unique within the organization; a duplicate name returns 409.

  minLength: 1, maxLength: 255

- `oauth_scope: optional string or null`

  Replaces the space-separated OAuth scopes granted on minted tokens. With an OAuth token, you can set `workspace:developer` or `workspace:inference`. To set other scopes, such as `org:admin`, you may need a Console session. See [Permissions and constraints](https://platform.claude.com/docs/en/manage-claude/wif-admin-api?sdk=http#permissions-and-constraints).

  minLength: 1

- `target: optional ServiceAccountTarget or null`

  Replaces the entire target object. Currently always a `service_account` target.

  - `type: "service_account"`

  - `service_account_id: string`

    Tagged ID of the service account to mint tokens for.

  - `service_account_name: optional string or null`

    Service account's display name at read time. Ignored on writes.

- `token_lifetime_seconds: optional number or null`

  Replaces the lifetime in seconds for access tokens minted via this rule (60-86400). Minted tokens are capped at `max(60, min(this value, 2 × remaining assertion validity))` seconds.

  minimum: 60, maximum: 86400

- `workspace_id: optional string or null`

  Replaces the existing single workspace enablement (the previous one is removed). Rejected with 400 if the rule is enabled for more than one workspace; use the `/federation_rules/{federation_rule_id}/workspaces` sub-resource instead.
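
For `description`, omitting the field and sending `null` have different effects. The sketch below clears the description and shortens the token lifetime while omitting every other field; the function name, the 900-second value, and `ANTHROPIC_OAUTH_TOKEN` (assumed to hold an `org:admin` OAuth access token) are hypothetical.

```bash
# Hypothetical helper: partial update of rule $1.
# Assumption: ANTHROPIC_OAUTH_TOKEN holds an org:admin OAuth access token.
tighten_rule() {
  # null clears the description; 900 is an example value within 60-86400.
  curl -sS "https://api.anthropic.com/v1/organizations/federation_rules/$1" \
      -H 'Content-Type: application/json' \
      -H 'anthropic-version: 2026-10-21' \
      -H "Authorization: Bearer $ANTHROPIC_OAUTH_TOKEN" \
      -d '{"description": null, "token_lifetime_seconds": 900}'
}

# Usage:
#   tighten_rule fdrl_01SDCCSbTxrXDpWc1phhtcfK
```

On a shared issuer, this request assumes the stored `match` already constrains tenant identity.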

### Returns

- `FederationRule object`

  Authorization rule binding an external OIDC identity to Anthropic.

  At token exchange, the match conditions are evaluated and, if they pass,
  an OAuth access token is minted for the resolved target. The token is
  scoped to a single workspace where the rule is enabled; when the rule is
  enabled for more than one, the caller chooses the workspace at exchange
  time. For rules enabled via `workspace_ids` or
  `applies_to_all_workspaces`, the target service account must be a member
  of that workspace (it is implicitly a member of the default workspace).
  Rules carrying only the legacy `workspace_id` binding do not enforce
  this membership check.

  - `type: "federation_rule"`

    default: federation_rule

  - `id: string`

    Tagged ID of the federation rule.

  - `applies_to_all_workspaces: boolean`

    When true, this rule is enabled for every workspace in the org (including ones created after the rule). `workspace_ids` is ignored at exchange time.

  - `archived_at: string or null`

    If set, this rule is archived and rejects token exchange.

    format: date-time

  - `archived_by_actor_id: string or null`

    Tagged ID (`user_`/`svac_`) of the actor that archived this rule.

  - `attributes: map[string] or null`

    CEL expressions extracting named values from claims. Not yet supported; always null.

  - `created_at: string`

    When this rule was created.

    format: date-time

  - `created_by_actor_id: string or null`

    Tagged ID (`user_`/`svac_`) of the actor that created this rule.

  - `description: string or null`

    Optional free-text description.

  - `issuer_id: string`

    Tagged ID of the issuer whose tokens this rule accepts.

  - `issuer_name: string or null`

    Issuer's display name at read time.

  - `match: FederationRuleMatch`

    Conditions the verified JWT must satisfy for this rule to apply. All populated matcher fields must pass.

    - `audience: optional string or null`

      Exact match against the `aud` claim (or any of its elements, if it is an array). When omitted, the JWT's `aud` must still equal Anthropic's expected audience for the issuer; setting this field overrides that default.

      maxLength: 1024

    - `claims: optional map[string] or null`

      Exact-match `{claim: value}` pairs against top-level claims. Only string-valued claims can be matched; use `condition` for non-string claims.

    - `condition: optional string or null`

      CEL expression over claims for logic the structural fields can't express. Must evaluate to a boolean and may reference only the `claims` variable; a constant-true expression (such as `true`) is rejected with 400.

      maxLength: 4096

    - `subject_prefix: optional string or null`

      Match the verified JWT `sub` claim. Exact match unless the value ends with `*`, in which case it is a prefix match. Example: `repo:my-org/my-repo:ref:refs/heads/main`.

      maxLength: 1024

  - `name: string`

    Admin-chosen slug identifier.

  - `oauth_scope: string`

    Space-separated OAuth scopes granted on the minted token.

  - `target: ServiceAccountTarget`

    What this rule targets. Check `type` before reading the other fields. Tokens minted via a rule whose target `type` is `service_account` act as that service account.

    - `type: "service_account"`

    - `service_account_id: string`

      Tagged ID of the service account to mint tokens for.

    - `service_account_name: optional string or null`

      Service account's display name at read time. Ignored on writes.

  - `token_lifetime_seconds: number`

    Lifetime in seconds of access tokens minted via this rule. Minted tokens are capped at `max(60, min(this value, 2 × remaining assertion validity))` seconds.

  - `updated_at: string`

    When this rule was last updated.

    format: date-time

  - `updated_by_actor_id: string or null`

    Tagged ID (`user_`/`svac_`) of the actor that last updated this rule.

  - `workspace_id: string or null`

    Legacy single-workspace binding. Prefer `workspace_ids` and the `/federation_rules/{federation_rule_id}/workspaces` sub-resource for managing workspace enablement.

  - `workspace_ids: array of string`

    Tagged IDs of the workspaces this rule is enabled for. May be empty for older rules that only carry the legacy `workspace_id` binding. Ignored at exchange time when `applies_to_all_workspaces` is true (the list may still be non-empty).
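
The cap described under `token_lifetime_seconds` has three regimes: the configured lifetime, twice the remaining assertion validity, and a 60-second floor. A minimal sketch of that arithmetic, assuming both inputs are whole seconds; the helper name `minted_lifetime_cap` and the sample numbers are hypothetical.

```bash
# Hypothetical helper: computes max(60, min(lifetime, 2 * remaining)).
# $1 = token_lifetime_seconds, $2 = remaining assertion validity in seconds
minted_lifetime_cap() {
  local lifetime="$1" remaining="$2"
  local cap=$((remaining * 2))
  # min(): the configured lifetime wins when it is the smaller value
  if [ "$lifetime" -lt "$cap" ]; then cap="$lifetime"; fi
  # max(): never go below the 60-second floor
  if [ "$cap" -lt 60 ]; then cap=60; fi
  echo "$cap"
}

minted_lifetime_cap 3600 3000  # prints 3600 (configured lifetime)
minted_lifetime_cap 3600 300   # prints 600 (2 x remaining validity)
minted_lifetime_cap 3600 10    # prints 60 (floor)
```

A short-lived assertion therefore shortens the minted token even when the rule allows a longer lifetime.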

### Errors

Any method can also return the general [HTTP errors](https://platform.claude.com/docs/en/api/errors?sdk=http).

Each code below is the value of `error.details.error_code` in the response body.

- `sandbox_egress_restricted` (HTTP status 403)

  The request came from a Claude sandbox with restricted network access, which is not allowed to make this request. Send it from outside the sandbox, or from a sandbox with unrestricted network access.
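
A client can branch on this code rather than on the 403 status alone. A minimal sketch, assuming the body contains a single `error_code` key; the helper names are hypothetical, and the sample body shows only the `error.details.error_code` path and omits any other fields a real response may carry.

```bash
# Hypothetical helper: prints the value of the "error_code" key.
# Assumption: the key appears once, with key and value on the same line.
error_code() {
  printf '%s\n' "$1" |
    sed -n 's/.*"error_code"[[:space:]]*:[[:space:]]*"\([^"]*\)".*/\1/p'
}

# Hypothetical helper: $1 = HTTP status, $2 = response body
explain_failure() {
  if [ "$1" = "403" ] && [ "$(error_code "$2")" = "sandbox_egress_restricted" ]; then
    echo "resend from outside the restricted sandbox"
  else
    echo "general HTTP error (status $1)"
  fi
}

# Illustrative, trimmed-down error body
body='{"error": {"details": {"error_code": "sandbox_egress_restricted"}}}'
explain_failure 403 "$body"  # prints "resend from outside the restricted sandbox"
```

The `sed` pattern keeps the sketch dependency-free; a real JSON parser is the safer choice in production scripts.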

### Example

```bash
# The bearer value must be an org:admin OAuth access token, not an Admin API key.
curl "https://api.anthropic.com/v1/organizations/federation_rules/$FEDERATION_RULE_ID" \
    -H 'Content-Type: application/json' \
    -H 'anthropic-version: 2026-10-21' \
    -H "Authorization: Bearer $ANTHROPIC_API_KEY" \
    -d '{}'
```

#### Response (200)

```json
{
  "id": "fdrl_01SDCCSbTxrXDpWc1phhtcfK",
  "applies_to_all_workspaces": true,
  "archived_at": "2019-12-27T18:11:19.117Z",
  "archived_by_actor_id": "archived_by_actor_id",
  "attributes": {
    "foo": "string"
  },
  "created_at": "2024-10-30T23:58:27.427722Z",
  "created_by_actor_id": "created_by_actor_id",
  "description": "description",
  "issuer_id": "issuer_id",
  "issuer_name": "issuer_name",
  "match": {
    "audience": "audience",
    "claims": {
      "foo": "string"
    },
    "condition": "condition",
    "subject_prefix": "subject_prefix"
  },
  "name": "prod-deploy-pipeline",
  "oauth_scope": "oauth_scope",
  "target": {
    "service_account_id": "svac_01SDCCSbTxrXDpWc1phhtcfK",
    "type": "service_account",
    "service_account_name": "service_account_name"
  },
  "token_lifetime_seconds": 0,
  "type": "federation_rule",
  "updated_at": "2024-10-30T23:58:27.427722Z",
  "updated_by_actor_id": "updated_by_actor_id",
  "workspace_id": "workspace_id",
  "workspace_ids": [
    "string"
  ]
}
```

## Archive Federation Rule

**POST** `/v1/organizations/federation_rules/{federation_rule_id}/archive`

**Requires an OAuth access token with the `org:admin` scope**, from `ant auth login --scope org:admin` or a workload identity federation rule; Admin API keys are not accepted. See [Manage WIF with the Admin API](https://platform.claude.com/docs/en/manage-claude/wif-admin-api?sdk=http).

Archive a federation rule.

Token exchange through this rule stops immediately. Idempotent;
re-archiving returns the rule with its original `archived_at`. Archiving
clears the rule's workspace targeting (`workspace_id` and
`workspace_ids` are emptied). Tokens minted before the rule was archived
remain valid until they expire. With an OAuth token, you can
manage rules whose `oauth_scope` is `workspace:developer` or
`workspace:inference`. For other scopes, you may need a Console session. See
[Permissions and
constraints](https://platform.claude.com/docs/en/manage-claude/wif-admin-api?sdk=http#permissions-and-constraints).
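
Because earlier tokens outlive the archive call, it can be useful to bound when the last one expires. The lifetime cap `max(60, min(token_lifetime_seconds, 2 × remaining assertion validity))` never exceeds `max(60, token_lifetime_seconds)`, which gives a worst case. A minimal sketch, assuming `archived_at` has been converted to Unix seconds and that `token_lifetime_seconds` was not lowered shortly before archiving; the helper name and timestamp are hypothetical.

```bash
# Hypothetical helper: latest time a pre-archive token could still be valid.
# $1 = archived_at as Unix seconds, $2 = token_lifetime_seconds
# Assumption: the lifetime was not larger when those tokens were minted.
last_possible_expiry() {
  local archived_epoch="$1" window="$2"
  # The cap has a 60-second floor, so the window is at least 60 seconds
  if [ "$window" -lt 60 ]; then window=60; fi
  echo $((archived_epoch + window))
}

last_possible_expiry 1730000000 3600  # prints 1730003600
last_possible_expiry 1730000000 60    # prints 1730000060
```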

### Path parameters

- `federation_rule_id: string`

  ID of the federation rule to archive.

### Headers

- `"anthropic-version": optional string`

  The version of the Claude API you want to use.

  Read more about versioning and our version history [here](https://platform.claude.com/docs/en/api/versioning?sdk=http).

### Returns

- `FederationRule object`

  Authorization rule binding an external OIDC identity to Anthropic.

  Evaluates the match conditions and mints an OAuth access token for the
  resolved target, scoped to a single workspace where the rule is enabled
  (chosen by the caller at exchange time when the rule is enabled for more
  than one). For rules enabled via `workspace_ids` or
  `applies_to_all_workspaces`, the target service account must be a member
  of that workspace (it is implicitly a member of the default workspace);
  rules carrying only the legacy `workspace_id` binding do not enforce
  this membership requirement.

  - `type: "federation_rule"`

    default: federation_rule

  - `id: string`

    Tagged ID of the federation rule.

  - `applies_to_all_workspaces: boolean`

    When true, this rule is enabled for every workspace in the organization (including ones created after the rule), and `workspace_ids` is ignored at exchange time.

  - `archived_at: string or null`

    If set, this rule is archived and rejects token exchange.

    format: date-time

  - `archived_by_actor_id: string or null`

    Tagged ID (`user_`/`svac_`) of the actor that archived this rule.

  - `attributes: map[string] or null`

    CEL expressions extracting named values from claims. Not yet supported; always null.

  - `created_at: string`

    When this rule was created.

    format: date-time

  - `created_by_actor_id: string or null`

    Tagged ID (`user_`/`svac_`) of the actor that created this rule.

  - `description: string or null`

    Optional free-text description.

  - `issuer_id: string`

    Tagged ID of the issuer whose tokens this rule accepts.

  - `issuer_name: string or null`

    Issuer's display name at read time.

  - `match: FederationRuleMatch`

    Conditions the verified JWT must satisfy for this rule to apply. All populated matcher fields must pass.

    - `audience: optional string or null`

      Exact match against the `aud` claim (any element if array). When omitted, the JWT's `aud` must still equal Anthropic's expected audience for the issuer; setting this field overrides that default.

      maxLength: 1024

    - `claims: optional map[string] or null`

      Exact-match `{claim: value}` pairs against top-level claims. Only string-valued claims can be matched; use `condition` for non-string claims.

    - `condition: optional string or null`

      CEL expression over claims for logic the structural fields can't express. Must evaluate to a boolean and may reference only the `claims` variable; a constant-true expression (such as `true`) is rejected with 400.

      maxLength: 4096

    - `subject_prefix: optional string or null`

      Match the verified JWT `sub` claim. Exact match unless the value ends with `*`, in which case it is a prefix match. Example: `repo:my-org/my-repo:ref:refs/heads/main`.

      maxLength: 1024

  - `name: string`

    Admin-chosen slug identifier.

  - `oauth_scope: string`

    Space-separated OAuth scopes granted on the minted token.

  - `target: ServiceAccountTarget`

    What this rule targets. Check `type` before reading the other fields. Tokens minted via a rule whose target `type` is `service_account` act as that service account.

    - `type: "service_account"`

    - `service_account_id: string`

      Tagged ID of the service account to mint tokens for.

    - `service_account_name: optional string or null`

      Service account's display name at read time. Ignored on writes.

  - `token_lifetime_seconds: number`

    Lifetime in seconds of access tokens minted via this rule. Minted tokens are capped at `max(60, min(this value, 2 × remaining assertion validity))` seconds.

  - `updated_at: string`

    When this rule was last updated.

    format: date-time

  - `updated_by_actor_id: string or null`

    Tagged ID (`user_`/`svac_`) of the actor that last updated this rule.

  - `workspace_id: string or null`

    Legacy single-workspace binding. Prefer `workspace_ids` and the `/federation_rules/{federation_rule_id}/workspaces` sub-resource for managing workspace enablement.

  - `workspace_ids: array of string`

    Tagged IDs of the workspaces this rule is enabled for. May be empty for older rules that only carry the legacy `workspace_id` binding. Ignored at exchange time when `applies_to_all_workspaces` is true (the list may still be non-empty).

### Errors

Any method can also return the general [HTTP errors](https://platform.claude.com/docs/en/api/errors?sdk=http).

Each code below is the value of `error.details.error_code` in the response body.

- `sandbox_egress_restricted` (HTTP status 403)

  The request came from a Claude sandbox with restricted network access, which is not allowed to make this request. Send it from outside the sandbox, or from a sandbox with unrestricted network access.

### Example

```bash
# The bearer value must be an org:admin OAuth access token, not an Admin API key.
curl "https://api.anthropic.com/v1/organizations/federation_rules/$FEDERATION_RULE_ID/archive" \
    -X POST \
    -H 'Content-Length: 0' \
    -H 'anthropic-version: 2026-10-21' \
    -H "Authorization: Bearer $ANTHROPIC_API_KEY"
```

#### Response (200)

```json
{
  "id": "fdrl_01SDCCSbTxrXDpWc1phhtcfK",
  "applies_to_all_workspaces": true,
  "archived_at": "2019-12-27T18:11:19.117Z",
  "archived_by_actor_id": "archived_by_actor_id",
  "attributes": {
    "foo": "string"
  },
  "created_at": "2024-10-30T23:58:27.427722Z",
  "created_by_actor_id": "created_by_actor_id",
  "description": "description",
  "issuer_id": "issuer_id",
  "issuer_name": "issuer_name",
  "match": {
    "audience": "audience",
    "claims": {
      "foo": "string"
    },
    "condition": "condition",
    "subject_prefix": "subject_prefix"
  },
  "name": "prod-deploy-pipeline",
  "oauth_scope": "oauth_scope",
  "target": {
    "service_account_id": "svac_01SDCCSbTxrXDpWc1phhtcfK",
    "type": "service_account",
    "service_account_name": "service_account_name"
  },
  "token_lifetime_seconds": 0,
  "type": "federation_rule",
  "updated_at": "2024-10-30T23:58:27.427722Z",
  "updated_by_actor_id": "updated_by_actor_id",
  "workspace_id": "workspace_id",
  "workspace_ids": [
    "string"
  ]
}
```

## Domain types

### Federation Rule

- `FederationRule object`

  Authorization rule binding an external OIDC identity to Anthropic.

  Evaluates the match conditions and mints an OAuth access token for the
  resolved target, scoped to a single workspace where the rule is enabled
  (chosen by the caller at exchange time when the rule is enabled for more
  than one). For rules enabled via `workspace_ids` or
  `applies_to_all_workspaces`, the target service account must be a member
  of that workspace (it is implicitly a member of the default workspace);
  rules carrying only the legacy `workspace_id` binding do not enforce
  this membership requirement.

  - `type: "federation_rule"`

    default: federation_rule

  - `id: string`

    Tagged ID of the federation rule.

  - `applies_to_all_workspaces: boolean`

    When true, this rule is enabled for every workspace in the organization (including ones created after the rule), and `workspace_ids` is ignored at exchange time.

  - `archived_at: string or null`

    If set, this rule is archived and rejects token exchange.

    format: date-time

  - `archived_by_actor_id: string or null`

    Tagged ID (`user_`/`svac_`) of the actor that archived this rule.

  - `attributes: map[string] or null`

    CEL expressions extracting named values from claims. Not yet supported; always null.

  - `created_at: string`

    When this rule was created.

    format: date-time

  - `created_by_actor_id: string or null`

    Tagged ID (`user_`/`svac_`) of the actor that created this rule.

  - `description: string or null`

    Optional free-text description.

  - `issuer_id: string`

    Tagged ID of the issuer whose tokens this rule accepts.

  - `issuer_name: string or null`

    Issuer's display name at read time.

  - `match: FederationRuleMatch`

    Conditions the verified JWT must satisfy for this rule to apply. All populated matcher fields must pass.

    - `audience: optional string or null`

      Exact match against the `aud` claim (any element if array). When omitted, the JWT's `aud` must still equal Anthropic's expected audience for the issuer; setting this field overrides that default.

      maxLength: 1024

    - `claims: optional map[string] or null`

      Exact-match `{claim: value}` pairs against top-level claims. Only string-valued claims can be matched; use `condition` for non-string claims.

    - `condition: optional string or null`

      CEL expression over claims for logic the structural fields can't express. Must evaluate to a boolean and may reference only the `claims` variable; a constant-true expression (such as `true`) is rejected with 400.

      maxLength: 4096

    - `subject_prefix: optional string or null`

      Match the verified JWT `sub` claim. Exact match unless the value ends with `*`, in which case it is a prefix match. Example: `repo:my-org/my-repo:ref:refs/heads/main`.

      maxLength: 1024

  - `name: string`

    Admin-chosen slug identifier.

  - `oauth_scope: string`

    Space-separated OAuth scopes granted on the minted token.

  - `target: ServiceAccountTarget`

    What this rule targets. Check `type` before reading the other fields. Tokens minted via a rule whose target `type` is `service_account` act as that service account.

    - `type: "service_account"`

    - `service_account_id: string`

      Tagged ID of the service account to mint tokens for.

    - `service_account_name: optional string or null`

      Service account's display name at read time. Ignored on writes.

  - `token_lifetime_seconds: number`

    Lifetime in seconds of access tokens minted via this rule. Minted tokens are capped at `max(60, min(this value, 2 × remaining assertion validity))` seconds.

  - `updated_at: string`

    When this rule was last updated.

    format: date-time

  - `updated_by_actor_id: string or null`

    Tagged ID (`user_`/`svac_`) of the actor that last updated this rule.

  - `workspace_id: string or null`

    Legacy single-workspace binding. Prefer `workspace_ids` and the `/federation_rules/{federation_rule_id}/workspaces` sub-resource for managing workspace enablement.

  - `workspace_ids: array of string`

    Tagged IDs of the workspaces this rule is enabled for. May be empty for older rules that only carry the legacy `workspace_id` binding. Ignored at exchange time when `applies_to_all_workspaces` is true (the list may still be non-empty).
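
The workspace-related fields above interact at exchange time. The following is a local sketch of how they can be read together, not the server's implementation. It assumes the JWT already satisfies `match`, and it covers the legacy `workspace_id` for rules that carry only that binding (the reference does not spell out the case where both are set). The helper name and workspace IDs are hypothetical.

```bash
# Hypothetical model of workspace eligibility at token exchange.
# $1 = archived (true/false)    $2 = applies_to_all_workspaces (true/false)
# $3 = workspace_ids (space-separated)    $4 = legacy workspace_id (may be empty)
# $5 = requested workspace
# $6 = target is a member of it (true/false; always true for the default workspace)
exchange_allowed() {
  local archived="$1" all="$2" ids="$3" legacy="$4" requested="$5" member="$6"
  local enabled=false

  # Archived rules reject token exchange outright
  if [ "$archived" = true ]; then echo deny; return; fi

  # applies_to_all_workspaces takes precedence over workspace_ids
  if [ "$all" = true ]; then
    enabled=true
  else
    case " $ids " in *" $requested "*) enabled=true ;; esac
  fi

  # Both of those paths require service account membership
  if [ "$enabled" = true ]; then
    if [ "$member" = true ]; then echo allow; else echo deny; fi
    return
  fi

  # Rules carrying only the legacy binding do not enforce membership.
  if [ -z "$ids" ] && [ -n "$legacy" ] && [ "$legacy" = "$requested" ]; then
    echo allow
  else
    echo deny
  fi
}

exchange_allowed false true "" "" ws_a true          # prints allow
exchange_allowed false false "ws_a ws_b" "" ws_b false  # prints deny (not a member)
exchange_allowed false false "" ws_a ws_a false      # prints allow (legacy binding)
```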

### Federation Rule Match

- `FederationRuleMatch object`

  Conditions that determine whether an incoming JWT qualifies for the rule.

  All populated fields must pass; omitted fields are skipped. At least one
  of `subject_prefix` (other than a wildcard-only value like `*`), `claims`,
  or `condition` is required; `audience` alone is not sufficient, and neither
  is an `iss` entry in `claims` that equals the issuer's own `issuer_url`,
  which narrows nothing.

  - `audience: optional string or null`

    Exact match against the `aud` claim (any element if array). When omitted, the JWT's `aud` must still equal Anthropic's expected audience for the issuer; setting this field overrides that default.

    maxLength: 1024

  - `claims: optional map[string] or null`

    Exact-match `{claim: value}` pairs against top-level claims. Only string-valued claims can be matched; use `condition` for non-string claims.

  - `condition: optional string or null`

    CEL expression over claims for logic the structural fields can't express. Must evaluate to a boolean and may reference only the `claims` variable; a constant-true expression (such as `true`) is rejected with 400.

    maxLength: 4096

  - `subject_prefix: optional string or null`

    Match the verified JWT `sub` claim. Exact match unless the value ends with `*`, in which case it is a prefix match. Example: `repo:my-org/my-repo:ref:refs/heads/main`.

    maxLength: 1024
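
Despite its name, `subject_prefix` is a prefix match only when the value ends with `*`. A minimal sketch of that rule for checking a value before submitting it, assuming the comparison is case-sensitive and that a `*` anywhere else is literal; the helper name `subject_matches` is hypothetical.

```bash
# Hypothetical helper: $1 = subject_prefix, $2 = the JWT's sub claim
# Assumptions: case-sensitive comparison; only a trailing "*" is special.
subject_matches() {
  local pattern="$1" sub="$2" stem
  case "$pattern" in
    *\*)
      # Trailing "*": drop it and compare as a literal prefix
      stem="${pattern%?}"
      case "$sub" in
        "$stem"*) echo "match" ;;
        *) echo "no match" ;;
      esac
      ;;
    *)
      # No trailing "*": require an exact match
      if [ "$sub" = "$pattern" ]; then echo "match"; else echo "no match"; fi
      ;;
  esac
}

sub='repo:my-org/my-repo:ref:refs/heads/main'
subject_matches "$sub" "$sub"                   # prints "match"
subject_matches 'repo:my-org/*' "$sub"          # prints "match"
subject_matches 'repo:my-org/my-repo' "$sub"    # prints "no match"
```

Ending a prefix at a delimiter matters: `repo:my-org*` would also match a subject from an owner named `my-org-other`, while `repo:my-org/*` would not.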

### Federation Rule Workspace

- `FederationRuleWorkspace object`

  - `type: "federation_rule_workspace"`

    default: federation_rule_workspace

  - `created_at: string`

    When this workspace was enabled for the rule.

    format: date-time

  - `created_by_actor_id: string or null`

    Tagged ID (`user_...` or `svac_...`) of the actor that enabled this workspace for the rule, if known.

  - `federation_rule_id: string`

    Tagged ID of the federation rule.

  - `workspace_id: string`

    Tagged ID of the workspace this rule is enabled for.

  - `workspace_name: string or null`

    Workspace display name. Populated when listing; null in the enable response.

### Service Account Target

- `ServiceAccountTarget object`

  Bind to a fixed service account by ID.

  - `type: "service_account"`

  - `service_account_id: string`

    Tagged ID of the service account to mint tokens for.

  - `service_account_name: optional string or null`

    Service account's display name at read time. Ignored on writes.
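
A target is paired with a `match` object that decides which JWTs may act as the service account. A minimal sketch of those two fields, assuming a GitHub Actions issuer whose tokens carry a `repository_owner` claim; the helper name `rule_fragment` is hypothetical, and the output is a fragment rather than a complete request body.

```bash
# Hypothetical helper: prints the match and target portion of a rule.
# $1 = repository owner, $2 = service account ID
# Assumption: neither argument contains characters that need JSON escaping.
rule_fragment() {
  cat <<EOF
{
  "match": {
    "subject_prefix": "repo:$1/*",
    "claims": {"repository_owner": "$1"}
  },
  "target": {
    "type": "service_account",
    "service_account_id": "$2"
  }
}
EOF
}

rule_fragment my-org svac_01SDCCSbTxrXDpWc1phhtcfK
```

`service_account_name` is left out because it is ignored on writes.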

## Rules › Workspaces

### Add Federation Rule Workspace

**POST** `/v1/organizations/federation_rules/{federation_rule_id}/workspaces`

**Requires an OAuth access token with the `org:admin` scope**, from `ant auth login --scope org:admin` or a workload identity federation rule; Admin API keys are not accepted. See [Manage WIF with the Admin API](https://platform.claude.com/docs/en/manage-claude/wif-admin-api?sdk=http).

Enable a federation rule for a workspace.

Idempotent; re-enabling returns the existing enablement. The rule and
workspace must both belong to your organization. Membership of the
rule's target service account in this workspace is not checked at
enablement; instead, token exchange into this workspace is rejected unless the
target is a member (it is implicitly a member of the default workspace).
Archived rules are rejected with 400. With an OAuth token, you can
manage rules whose `oauth_scope` is `workspace:developer` or
`workspace:inference`. For other scopes, you may need a Console session. See
[Permissions and
constraints](https://platform.claude.com/docs/en/manage-claude/wif-admin-api?sdk=http#permissions-and-constraints).
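
Each call enables one workspace, and idempotency means a batch that fails partway can be rerun from the start. A minimal sketch, assuming `ANTHROPIC_API_KEY` holds an `org:admin` OAuth access token; the helper name `enable_workspaces` is hypothetical.

```bash
# Hypothetical helper: enables one rule for several workspaces in turn.
# $1 = federation rule ID, remaining arguments = workspace IDs
# Assumption: ANTHROPIC_API_KEY holds an org:admin OAuth access token.
enable_workspaces() {
  local rule_id="$1" ws
  shift
  for ws in "$@"; do
    # --fail makes curl exit non-zero on HTTP errors, such as the 400 for an archived rule
    if ! curl --fail --silent --show-error \
        "https://api.anthropic.com/v1/organizations/federation_rules/$rule_id/workspaces" \
        -H 'Content-Type: application/json' \
        -H 'anthropic-version: 2026-10-21' \
        -H "Authorization: Bearer $ANTHROPIC_API_KEY" \
        -d "{\"workspace_id\": \"$ws\"}" > /dev/null; then
      echo "failed: $ws" >&2
      return 1
    fi
    echo "enabled: $ws"
  done
}
```

Call it as `enable_workspaces "$FEDERATION_RULE_ID" "$WORKSPACE_A" "$WORKSPACE_B"` (hypothetical variables). A successful run does not confirm membership, so check separately that the target service account belongs to each workspace.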

#### Path parameters

- `federation_rule_id: string`

  ID of the federation rule.

#### Headers

- `"anthropic-version": optional string`

  The version of the Claude API you want to use.

  Read more about versioning and our version history [here](https://platform.claude.com/docs/en/api/versioning?sdk=http).

#### Body parameters

- `workspace_id: string`

  Tagged ID of the workspace to enable this rule for.

#### Returns

- `FederationRuleWorkspace object`

  - `type: "federation_rule_workspace"`

    default: federation_rule_workspace

  - `created_at: string`

    When this workspace was enabled for the rule.

    format: date-time

  - `created_by_actor_id: string or null`

    Tagged ID (`user_...` or `svac_...`) of the actor that enabled this workspace for the rule, if known.

  - `federation_rule_id: string`

    Tagged ID of the federation rule.

  - `workspace_id: string`

    Tagged ID of the workspace this rule is enabled for.

  - `workspace_name: string or null`

    Workspace display name. Populated when listing; null in the enable response.

#### Errors

Any method can also return the general [HTTP errors](https://platform.claude.com/docs/en/api/errors?sdk=http).

Each code below is the value of `error.details.error_code` in the response body.

- `sandbox_egress_restricted` (HTTP status 403)

  The request came from a Claude sandbox with restricted network access, which is not allowed to make this request. Send it from outside the sandbox, or from a sandbox with unrestricted network access.

#### Example

```bash
# The bearer value must be an org:admin OAuth access token, not an Admin API key.
curl "https://api.anthropic.com/v1/organizations/federation_rules/$FEDERATION_RULE_ID/workspaces" \
    -H 'Content-Type: application/json' \
    -H 'anthropic-version: 2026-10-21' \
    -H "Authorization: Bearer $ANTHROPIC_API_KEY" \
    -d '{
          "workspace_id": "wrkspc_01AbCdEfGhJkLmNpQrStUvWx"
        }'
```

##### Response (200)

```json
{
  "created_at": "2024-10-30T23:58:27.427722Z",
  "created_by_actor_id": "created_by_actor_id",
  "federation_rule_id": "federation_rule_id",
  "type": "federation_rule_workspace",
  "workspace_id": "workspace_id",
  "workspace_name": "workspace_name"
}
```

### List Federation Rule Workspaces

**GET** `/v1/organizations/federation_rules/{federation_rule_id}/workspaces`

**Requires an OAuth access token with the `org:admin` scope**, from `ant auth login --scope org:admin` or a workload identity federation rule; Admin API keys are not accepted. See [Manage WIF with the Admin API](https://platform.claude.com/docs/en/manage-claude/wif-admin-api?sdk=http).

List workspaces where this federation rule is enabled.

Returns all workspace enablements in a single response; the `limit` and
`page` parameters are accepted but have no effect, and `next_page` is
always `null`. Returns explicit per-workspace enablements only; for
rules with `applies_to_all_workspaces` or a legacy single
`workspace_id`, check those fields on the rule itself.
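
An empty `data` array therefore does not mean the rule is enabled nowhere. A minimal sketch of combining this list with the rule's own fields, assuming the values have already been extracted from the two responses and covering the legacy binding for rules that carry only that binding; the helper name and workspace IDs are hypothetical.

```bash
# Hypothetical helper: prints the workspaces a rule covers.
# $1 = applies_to_all_workspaces, $2 = legacy workspace_id (may be empty),
# remaining arguments = workspace_id values from this endpoint's data array
effective_workspaces() {
  local all="$1" legacy="$2"
  shift 2
  if [ "$all" = true ]; then
    # The explicit list is ignored at exchange time in this case
    echo "all workspaces"
  elif [ "$#" -gt 0 ]; then
    printf '%s\n' "$@"
  elif [ -n "$legacy" ]; then
    # Older rules may carry only the legacy binding, which this list omits
    echo "$legacy"
  fi
}

effective_workspaces true "" ws_a     # prints "all workspaces"
effective_workspaces false ws_legacy  # prints "ws_legacy"
```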

#### Path parameters

- `federation_rule_id: string`

  ID of the federation rule.

#### Query parameters

- `limit: optional number`

  Number of results per page. Accepted but has no effect on this endpoint.

  default: 20, minimum: 1, maximum: 100

- `page: optional string`

  Opaque cursor from a previous response's `next_page`. Accepted but has no effect on this endpoint.

#### Headers

- `"anthropic-version": optional string`

  The version of the Claude API you want to use.

  Read more about versioning and our version history [here](https://platform.claude.com/docs/en/api/versioning?sdk=http).

#### Returns

- `data: array of FederationRuleWorkspace`

  - `type: "federation_rule_workspace"`

    default: federation_rule_workspace

  - `created_at: string`

    When this workspace was enabled for the rule.

    format: date-time

  - `created_by_actor_id: string or null`

    Tagged ID (`user_...` or `svac_...`) of the actor that enabled this workspace for the rule, if known.

  - `federation_rule_id: string`

    Tagged ID of the federation rule.

  - `workspace_id: string`

    Tagged ID of the workspace this rule is enabled for.

  - `workspace_name: string or null`

    Workspace display name. Populated when listing; null in the enable response.

- `next_page: string or null`

  Opaque cursor for the next page. Always null for this endpoint, since all results are returned in a single response.

#### Example

```bash
# The bearer value must be an org:admin OAuth access token, not an Admin API key.
curl "https://api.anthropic.com/v1/organizations/federation_rules/$FEDERATION_RULE_ID/workspaces" \
    -H 'anthropic-version: 2026-10-21' \
    -H "Authorization: Bearer $ANTHROPIC_API_KEY"
```

##### Response (200)

```json
{
  "data": [
    {
      "created_at": "2024-10-30T23:58:27.427722Z",
      "created_by_actor_id": "created_by_actor_id",
      "federation_rule_id": "federation_rule_id",
      "type": "federation_rule_workspace",
      "workspace_id": "workspace_id",
      "workspace_name": "workspace_name"
    }
  ],
  "next_page": "next_page"
}
```

### Remove Federation Rule Workspace

**DELETE** `/v1/organizations/federation_rules/{federation_rule_id}/workspaces/{workspace_id}`

**Requires an OAuth access token with the `org:admin` scope**, from `ant auth login --scope org:admin` or a workload identity federation rule; Admin API keys are not accepted. See [Manage WIF with the Admin API](https://platform.claude.com/docs/en/manage-claude/wif-admin-api?sdk=http).

Disable a federation rule for a workspace.

Idempotent; succeeds even if the enablement was already removed. With an
OAuth token, you can manage rules whose `oauth_scope` is
`workspace:developer` or `workspace:inference`. For other scopes, you may
need a Console session. See [Permissions and
constraints](https://platform.claude.com/docs/en/manage-claude/wif-admin-api?sdk=http#permissions-and-constraints).
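
Combined with the add endpoint, removal can move a rule from one workspace to another, and since both calls are idempotent they are safe to retry. A minimal sketch, assuming `ANTHROPIC_API_KEY` holds an `org:admin` OAuth access token; the helper name `move_rule` and the retry count are illustrative choices.

```bash
# Hypothetical helper: $1 = rule ID, $2 = old workspace ID, $3 = new workspace ID
# Assumption: ANTHROPIC_API_KEY holds an org:admin OAuth access token.
move_rule() {
  local base="https://api.anthropic.com/v1/organizations/federation_rules/$1/workspaces"

  # Enable the new workspace first; stop here if that fails
  curl --fail --silent --show-error --retry 3 "$base" \
      -H 'Content-Type: application/json' \
      -H 'anthropic-version: 2026-10-21' \
      -H "Authorization: Bearer $ANTHROPIC_API_KEY" \
      -d "{\"workspace_id\": \"$3\"}" > /dev/null || return 1

  # Then disable the old one; this succeeds even if it was already removed
  curl --fail --silent --show-error --retry 3 "$base/$2" \
      -X DELETE \
      -H 'anthropic-version: 2026-10-21' \
      -H "Authorization: Bearer $ANTHROPIC_API_KEY" > /dev/null || return 1

  echo "moved $1 from $2 to $3"
}
```

Adding before removing avoids a window in which the rule has no enabled workspace. While both are enabled, callers choose the workspace at exchange time.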

#### Path parameters

- `federation_rule_id: string`

  ID of the federation rule.

- `workspace_id: string`

  ID of the workspace to disable the rule for.

#### Headers

- `"anthropic-version": optional string`

  The version of the Claude API you want to use.

  Read more about versioning and our version history [here](https://platform.claude.com/docs/en/api/versioning?sdk=http).

#### Returns

- `type: "federation_rule_workspace_deleted"`

  default: federation_rule_workspace_deleted

- `federation_rule_id: string`

  Tagged ID of the federation rule.

- `workspace_id: string`

  Tagged ID of the workspace named in the delete request. Removal is idempotent.

#### Errors

Any method can also return the general [HTTP errors](https://platform.claude.com/docs/en/api/errors?sdk=http).

Each code below is the value of `error.details.error_code` in the response body.

- `sandbox_egress_restricted` (HTTP status 403)

  The request came from a Claude sandbox with restricted network access, which is not allowed to make this request. Send it from outside the sandbox, or from a sandbox with unrestricted network access.

#### Example

```bash
# The bearer value must be an org:admin OAuth access token, not an Admin API key.
curl "https://api.anthropic.com/v1/organizations/federation_rules/$FEDERATION_RULE_ID/workspaces/$WORKSPACE_ID" \
    -X DELETE \
    -H 'anthropic-version: 2026-10-21' \
    -H "Authorization: Bearer $ANTHROPIC_API_KEY"
```

##### Response (200)

```json
{
  "federation_rule_id": "federation_rule_id",
  "type": "federation_rule_workspace_deleted",
  "workspace_id": "workspace_id"
}
```