---
title: Service Accounts
url: https://platform.claude.com/docs/en/api/organization/service_accounts
---

# Service Accounts

## Create Service Account

**POST** `/v1/organizations/service_accounts`

**Requires an OAuth access token with the `org:admin` scope**, from `ant auth login --scope org:admin` or a workload identity federation rule; Admin API keys are not accepted. See [Manage WIF with the Admin API](https://platform.claude.com/docs/en/manage-claude/wif-admin-api?sdk=http).

Create a service account.

A service account is a named workload identity that federation rules
target. `organization_role` is `developer` (default) or `admin`. A token
with `org:admin` scope can do only what the service account's roles allow.
To create an `admin`-role service account, you may need an interactive
credential (a user OAuth token or a Console session). See [Permissions and
constraints](https://platform.claude.com/docs/en/manage-claude/wif-admin-api?sdk=http#permissions-and-constraints).

### Headers

- `"anthropic-version": optional string`

  The version of the Claude API you want to use.

  Read more about [versioning and our version history](https://platform.claude.com/docs/en/api/versioning?sdk=http).

### Body parameters

- `name: string`

  Slug identifier (lowercase, digits, hyphens). Unique within the organization; a duplicate name returns 409.

  minLength: 1, maxLength: 255

- `description: optional string or null`

  Optional free-text description.

  maxLength: 2000

- `organization_role: optional "admin" or "developer"`

  Org-level role. Defaults to `developer`.

  - `"admin"`

  - `"developer"`
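
The `name` constraints and the 409 behavior above can be combined into a small create helper. This is a minimal sketch: `valid_slug` and `create_service_account` are hypothetical names, and `ANTHROPIC_AUTH_TOKEN` holds an `org:admin` OAuth access token.

```bash
# Hypothetical helper: succeeds for 1-255 lowercase letters, digits, or hyphens.
valid_slug() {
  local LC_ALL=C  # keep the a-z range ASCII-only
  case "$1" in
    "" | *[!a-z0-9-]*) return 1 ;;
  esac
  [ "${#1}" -le 255 ]
}

# Hypothetical helper: create_service_account NAME [ROLE]
# ANTHROPIC_AUTH_TOKEN holds an org:admin OAuth access token.
create_service_account() {
  local name="$1" role="${2:-developer}" status
  valid_slug "$name" || { echo "invalid name"; return 2; }
  # Discard the body and keep only the HTTP status code.
  status=$(curl -sS -o /dev/null -w '%{http_code}' \
    https://api.anthropic.com/v1/organizations/service_accounts \
    -H 'Content-Type: application/json' \
    -H 'anthropic-version: 2026-10-21' \
    -H "Authorization: Bearer $ANTHROPIC_AUTH_TOKEN" \
    -d "{\"name\": \"$name\", \"organization_role\": \"$role\"}")
  case "$status" in
    200) echo "created" ;;
    409) echo "already exists" ;;
    *) echo "failed: HTTP $status"; return 1 ;;
  esac
}
```

For example, `create_service_account ci-deploy-bot` requests a `developer`-role account. A 409 only indicates that the name is taken; it does not confirm that the existing account has the role you asked for.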

### Returns

- `ServiceAccount object`

  Named non-human identity within the caller's organization.

  A service account is a pure identity: a name within an organization.
  Authorization is defined by whatever references it (federation rules).

  - `type: "service_account"`

    default: service_account

  - `id: string`

    Tagged ID of the service account.

  - `archived_at: string or null`

    When this service account was archived, or `null` if it is not archived.

    format: date-time

  - `archived_by_actor_id: string or null`

    Tagged ID (`user_`/`svac_`) of the actor that archived this service account.

  - `created_at: string`

    When this service account was created.

    format: date-time

  - `created_by_actor_id: string or null`

    Tagged ID (`user_`/`svac_`) of the actor that created this service account.

  - `description: string or null`

    Optional free-text description.

  - `name: string`

    Admin-chosen slug identifier.

  - `organization_role: "admin" or "developer"`

    Org-level role. A token with `org:admin` scope can do only what the service account's roles allow. Rules granting `org:admin` are managed in the Console.

    - `"admin"`

    - `"developer"`

  - `updated_at: string`

    When this service account was last updated.

    format: date-time

  - `updated_by_actor_id: string or null`

    Tagged ID (`user_`/`svac_`) of the actor that last updated this service account.

### Errors

Any method can also return the general [HTTP errors](https://platform.claude.com/docs/en/api/errors?sdk=http).

Each code below is the value of `error.details.error_code` in the response body.

- `sandbox_egress_restricted` (HTTP status 403)

  The request came from a Claude sandbox with restricted network access, which is not allowed to make this request. Send it from outside the sandbox, or from a sandbox with unrestricted network access.
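
One way to branch on `error.details.error_code` from a script is sketched here. The function names are hypothetical, the sample body contains only the documented path (real error bodies carry more fields), and the `sed` extraction assumes the value contains no escaped quotes.

```bash
# Hypothetical helper: prints the first error_code value found on stdin.
error_code() {
  sed -n 's/.*"error_code"[[:space:]]*:[[:space:]]*"\([^"]*\)".*/\1/p' | head -n 1
}

# Hypothetical helper: maps an error body on stdin to a suggested next step.
describe_error() {
  case "$(error_code)" in
    sandbox_egress_restricted) echo "retry from outside the restricted sandbox" ;;
    "") echo "no error_code; see the general HTTP errors" ;;
    *) echo "unrecognized error_code" ;;
  esac
}

# Illustrative body, trimmed to the documented path.
echo '{"error": {"details": {"error_code": "sandbox_egress_restricted"}}}' | describe_error
# prints "retry from outside the restricted sandbox"
```

If `jq` is available, `jq -r '.error.details.error_code // empty'` is a more robust replacement for the `sed` expression.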

### Example

```bash
curl https://api.anthropic.com/v1/organizations/service_accounts \
    -H 'Content-Type: application/json' \
    -H 'anthropic-version: 2026-10-21' \
    -H "Authorization: Bearer $ANTHROPIC_API_KEY" \
    -d '{
          "name": "ci-deploy-bot"
        }'
```

#### Response (200)

```json
{
  "id": "svac_01SDCCSbTxrXDpWc1phhtcfK",
  "archived_at": "2019-12-27T18:11:19.117Z",
  "archived_by_actor_id": "archived_by_actor_id",
  "created_at": "2024-10-30T23:58:27.427722Z",
  "created_by_actor_id": "created_by_actor_id",
  "description": "description",
  "name": "ci-deploy-bot",
  "organization_role": "admin",
  "type": "service_account",
  "updated_at": "2024-10-30T23:58:27.427722Z",
  "updated_by_actor_id": "updated_by_actor_id"
}
```

## List Service Accounts

**GET** `/v1/organizations/service_accounts`

**Requires an OAuth access token with the `org:admin` scope**, from `ant auth login --scope org:admin` or a workload identity federation rule; Admin API keys are not accepted. See [Manage WIF with the Admin API](https://platform.claude.com/docs/en/manage-claude/wif-admin-api?sdk=http).

List service accounts in the caller's organization.

Results are ordered by creation time, newest first. To paginate, set `limit`
and pass each response's `next_page` cursor as the `page` parameter of the
next request. Set `include_archived=true` to include archived service accounts.
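
The pagination loop can be sketched as follows. `list_service_accounts` is a hypothetical name, `ANTHROPIC_AUTH_TOKEN` holds an `org:admin` OAuth access token, and the `sed` extraction assumes the cursor contains no escaped quotes.

```bash
# Hypothetical helper: prints every page of results, including archived accounts.
# ANTHROPIC_AUTH_TOKEN holds an org:admin OAuth access token.
list_service_accounts() {
  local page="" body
  while :; do
    # -G sends the --data-urlencode values as query parameters;
    # the page parameter is added only once a cursor is known.
    body=$(curl -sS --fail -G \
      https://api.anthropic.com/v1/organizations/service_accounts \
      -H 'anthropic-version: 2026-10-21' \
      -H "Authorization: Bearer $ANTHROPIC_AUTH_TOKEN" \
      --data-urlencode 'limit=100' \
      --data-urlencode 'include_archived=true' \
      ${page:+--data-urlencode "page=$page"}) || return 1
    printf '%s\n' "$body"
    # A null next_page does not match, which leaves page empty and ends the loop.
    page=$(printf '%s\n' "$body" |
      sed -n 's/.*"next_page"[[:space:]]*:[[:space:]]*"\([^"]*\)".*/\1/p')
    [ -n "$page" ] || break
  done
}
```

The cursor is opaque, so the sketch URL-encodes it and passes it back unchanged rather than interpreting it.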

### Query parameters

- `include_archived: optional boolean`

  Include archived service accounts. Defaults to `false`.

  default: false

- `limit: optional number`

  Number of results per page.

  default: 20, minimum: 1, maximum: 100

- `page: optional string`

  Opaque cursor from a previous response's `next_page`.

### Headers

- `"anthropic-version": optional string`

  The version of the Claude API you want to use.

  Read more about [versioning and our version history](https://platform.claude.com/docs/en/api/versioning?sdk=http).

### Returns

- `data: array of ServiceAccount`

  - `type: "service_account"`

    default: service_account

  - `id: string`

    Tagged ID of the service account.

  - `archived_at: string or null`

    When this service account was archived, or `null` if it is not archived.

    format: date-time

  - `archived_by_actor_id: string or null`

    Tagged ID (`user_`/`svac_`) of the actor that archived this service account.

  - `created_at: string`

    When this service account was created.

    format: date-time

  - `created_by_actor_id: string or null`

    Tagged ID (`user_`/`svac_`) of the actor that created this service account.

  - `description: string or null`

    Optional free-text description.

  - `name: string`

    Admin-chosen slug identifier.

  - `organization_role: "admin" or "developer"`

    Org-level role. A token with `org:admin` scope can do only what the service account's roles allow. Rules granting `org:admin` are managed in the Console.

    - `"admin"`

    - `"developer"`

  - `updated_at: string`

    When this service account was last updated.

    format: date-time

  - `updated_by_actor_id: string or null`

    Tagged ID (`user_`/`svac_`) of the actor that last updated this service account.

- `next_page: string or null`

  Opaque cursor for the next page, or `null` if there are no more results.

### Example

```bash
curl https://api.anthropic.com/v1/organizations/service_accounts \
    -H 'anthropic-version: 2026-10-21' \
    -H "Authorization: Bearer $ANTHROPIC_API_KEY"
```

#### Response (200)

```json
{
  "data": [
    {
      "id": "svac_01SDCCSbTxrXDpWc1phhtcfK",
      "archived_at": "2019-12-27T18:11:19.117Z",
      "archived_by_actor_id": "archived_by_actor_id",
      "created_at": "2024-10-30T23:58:27.427722Z",
      "created_by_actor_id": "created_by_actor_id",
      "description": "description",
      "name": "ci-deploy-bot",
      "organization_role": "admin",
      "type": "service_account",
      "updated_at": "2024-10-30T23:58:27.427722Z",
      "updated_by_actor_id": "updated_by_actor_id"
    }
  ],
  "next_page": "next_page"
}
```

## Get Service Account

**GET** `/v1/organizations/service_accounts/{service_account_id}`

**Requires an OAuth access token with the `org:admin` scope**, from `ant auth login --scope org:admin` or a workload identity federation rule; Admin API keys are not accepted. See [Manage WIF with the Admin API](https://platform.claude.com/docs/en/manage-claude/wif-admin-api?sdk=http).

Retrieve a service account by its ID (`svac_...`).

### Path parameters

- `service_account_id: string`

  ID of the service account.

### Headers

- `"anthropic-version": optional string`

  The version of the Claude API you want to use.

  Read more about [versioning and our version history](https://platform.claude.com/docs/en/api/versioning?sdk=http).

### Returns

- `ServiceAccount object`

  Named non-human identity within the caller's organization.

  A service account is a pure identity: a name within an organization.
  Authorization is defined by whatever references it (federation rules).

  - `type: "service_account"`

    default: service_account

  - `id: string`

    Tagged ID of the service account.

  - `archived_at: string or null`

    When this service account was archived, or `null` if it is not archived.

    format: date-time

  - `archived_by_actor_id: string or null`

    Tagged ID (`user_`/`svac_`) of the actor that archived this service account.

  - `created_at: string`

    When this service account was created.

    format: date-time

  - `created_by_actor_id: string or null`

    Tagged ID (`user_`/`svac_`) of the actor that created this service account.

  - `description: string or null`

    Optional free-text description.

  - `name: string`

    Admin-chosen slug identifier.

  - `organization_role: "admin" or "developer"`

    Org-level role. A token with `org:admin` scope can do only what the service account's roles allow. Rules granting `org:admin` are managed in the Console.

    - `"admin"`

    - `"developer"`

  - `updated_at: string`

    When this service account was last updated.

    format: date-time

  - `updated_by_actor_id: string or null`

    Tagged ID (`user_`/`svac_`) of the actor that last updated this service account.
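
Because `archived_at` is set only on archived accounts, it can serve as a state check before a mutating call. A minimal sketch, where `service_account_state` is a hypothetical name, `ANTHROPIC_AUTH_TOKEN` holds an `org:admin` OAuth access token, and `archived_at` is assumed to be present (as `null`) on active accounts:

```bash
# Hypothetical helper: service_account_state SERVICE_ACCOUNT_ID
# Prints "active", "archived", or "unknown" (request failed).
# ANTHROPIC_AUTH_TOKEN holds an org:admin OAuth access token.
service_account_state() {
  local body
  body=$(curl -sS --fail \
    "https://api.anthropic.com/v1/organizations/service_accounts/$1" \
    -H 'anthropic-version: 2026-10-21' \
    -H "Authorization: Bearer $ANTHROPIC_AUTH_TOKEN") || { echo "unknown"; return 1; }
  # Assumption: active accounts return "archived_at": null.
  if printf '%s\n' "$body" | grep -Eq '"archived_at"[[:space:]]*:[[:space:]]*null'; then
    echo "active"
  else
    echo "archived"
  fi
}
```

Reporting a failed request as `unknown` keeps a network or authorization error from being mistaken for either state.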

### Example

```bash
curl https://api.anthropic.com/v1/organizations/service_accounts/$SERVICE_ACCOUNT_ID \
    -H 'anthropic-version: 2026-10-21' \
    -H "Authorization: Bearer $ANTHROPIC_API_KEY"
```

#### Response (200)

```json
{
  "id": "svac_01SDCCSbTxrXDpWc1phhtcfK",
  "archived_at": "2019-12-27T18:11:19.117Z",
  "archived_by_actor_id": "archived_by_actor_id",
  "created_at": "2024-10-30T23:58:27.427722Z",
  "created_by_actor_id": "created_by_actor_id",
  "description": "description",
  "name": "ci-deploy-bot",
  "organization_role": "admin",
  "type": "service_account",
  "updated_at": "2024-10-30T23:58:27.427722Z",
  "updated_by_actor_id": "updated_by_actor_id"
}
```

## Update Service Account

**POST** `/v1/organizations/service_accounts/{service_account_id}`

**Requires an OAuth access token with the `org:admin` scope**, from `ant auth login --scope org:admin` or a workload identity federation rule; Admin API keys are not accepted. See [Manage WIF with the Admin API](https://platform.claude.com/docs/en/manage-claude/wif-admin-api?sdk=http).

Update a service account.

Only `description` and `organization_role` are mutable; `name` cannot be
changed. Updating an archived service account returns 400. To set
`organization_role` to `admin` (even when it is already `admin`), you may
need an interactive credential (a user OAuth token or a Console session).
See [Permissions and constraints](https://platform.claude.com/docs/en/manage-claude/wif-admin-api?sdk=http#permissions-and-constraints).

### Path parameters

- `service_account_id: string`

  ID of the service account to update.

### Headers

- `"anthropic-version": optional string`

  The version of the Claude API you want to use.

  Read more about [versioning and our version history](https://platform.claude.com/docs/en/api/versioning?sdk=http).

### Body parameters

- `description: optional string or null`

  Replaces the description. Omit to leave unchanged; send `null` to clear (the field is stored as an empty string).

  maxLength: 2000

- `organization_role: optional "admin" or "developer" or null`

  Replaces the org-level role. Omit or send `null` to leave unchanged.

  - `"admin"`

  - `"developer"`
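
The two fields treat `null` differently: it clears `description` but leaves `organization_role` unchanged. This sketch shows request bodies that change one field at a time. The function names are hypothetical, and `ANTHROPIC_AUTH_TOKEN` holds an `org:admin` OAuth access token.

```bash
# Hypothetical helper: update_service_account SERVICE_ACCOUNT_ID JSON_BODY
# ANTHROPIC_AUTH_TOKEN holds an org:admin OAuth access token.
update_service_account() {
  curl -sS --fail \
    "https://api.anthropic.com/v1/organizations/service_accounts/$1" \
    -H 'Content-Type: application/json' \
    -H 'anthropic-version: 2026-10-21' \
    -H "Authorization: Bearer $ANTHROPIC_AUTH_TOKEN" \
    -d "$2"
}

# Sends null to clear the description; the omitted role stays as it is.
clear_description() {
  update_service_account "$1" '{"description": null}'
}

# Replaces the role; the omitted description stays as it is.
set_developer_role() {
  update_service_account "$1" '{"organization_role": "developer"}'
}
```

Sending only the field you intend to change also avoids resending `"organization_role": "admin"`, which may require an interactive credential even when the role is unchanged.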

### Returns

- `ServiceAccount object`

  Named non-human identity within the caller's organization.

  A service account is a pure identity: a name within an organization.
  Authorization is defined by whatever references it (federation rules).

  - `type: "service_account"`

    default: service_account

  - `id: string`

    Tagged ID of the service account.

  - `archived_at: string or null`

    When this service account was archived, or `null` if it is not archived.

    format: date-time

  - `archived_by_actor_id: string or null`

    Tagged ID (`user_`/`svac_`) of the actor that archived this service account.

  - `created_at: string`

    When this service account was created.

    format: date-time

  - `created_by_actor_id: string or null`

    Tagged ID (`user_`/`svac_`) of the actor that created this service account.

  - `description: string or null`

    Optional free-text description.

  - `name: string`

    Admin-chosen slug identifier.

  - `organization_role: "admin" or "developer"`

    Org-level role. A token with `org:admin` scope can do only what the service account's roles allow. Rules granting `org:admin` are managed in the Console.

    - `"admin"`

    - `"developer"`

  - `updated_at: string`

    When this service account was last updated.

    format: date-time

  - `updated_by_actor_id: string or null`

    Tagged ID (`user_`/`svac_`) of the actor that last updated this service account.

### Errors

Any method can also return the general [HTTP errors](https://platform.claude.com/docs/en/api/errors?sdk=http).

Each code below is the value of `error.details.error_code` in the response body.

- `sandbox_egress_restricted` (HTTP status 403)

  The request came from a Claude sandbox with restricted network access, which is not allowed to make this request. Send it from outside the sandbox, or from a sandbox with unrestricted network access.

### Example

```bash
curl https://api.anthropic.com/v1/organizations/service_accounts/$SERVICE_ACCOUNT_ID \
    -H 'Content-Type: application/json' \
    -H 'anthropic-version: 2026-10-21' \
    -H "Authorization: Bearer $ANTHROPIC_API_KEY" \
    -d '{}'
```

#### Response (200)

```json
{
  "id": "svac_01SDCCSbTxrXDpWc1phhtcfK",
  "archived_at": "2019-12-27T18:11:19.117Z",
  "archived_by_actor_id": "archived_by_actor_id",
  "created_at": "2024-10-30T23:58:27.427722Z",
  "created_by_actor_id": "created_by_actor_id",
  "description": "description",
  "name": "ci-deploy-bot",
  "organization_role": "admin",
  "type": "service_account",
  "updated_at": "2024-10-30T23:58:27.427722Z",
  "updated_by_actor_id": "updated_by_actor_id"
}
```

## Archive Service Account

**POST** `/v1/organizations/service_accounts/{service_account_id}/archive`

**Requires an OAuth access token with the `org:admin` scope**, from `ant auth login --scope org:admin` or a workload identity federation rule; Admin API keys are not accepted. See [Manage WIF with the Admin API](https://platform.claude.com/docs/en/manage-claude/wif-admin-api?sdk=http).

Archive a service account.

This operation is idempotent: re-archiving returns the service account with
its original `archived_at`. As with issuer archival, the request is rejected
with 400 if any live (non-archived) federation rule still targets this
service account. Archive those rules first, or change their target to
another service account.
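
A script can distinguish the two documented outcomes by status code. This is a minimal sketch: `archive_service_account` is a hypothetical name, `ANTHROPIC_AUTH_TOKEN` holds an `org:admin` OAuth access token, and treating 400 as "live rules remain" is an assumption, since a 400 may have other causes.

```bash
# Hypothetical helper: archive_service_account SERVICE_ACCOUNT_ID
# ANTHROPIC_AUTH_TOKEN holds an org:admin OAuth access token.
archive_service_account() {
  local status
  status=$(curl -sS -o /dev/null -w '%{http_code}' -X POST \
    "https://api.anthropic.com/v1/organizations/service_accounts/$1/archive" \
    -H 'Content-Length: 0' \
    -H 'anthropic-version: 2026-10-21' \
    -H "Authorization: Bearer $ANTHROPIC_AUTH_TOKEN")
  case "$status" in
    # 200 covers both a first archival and a repeat.
    200) echo "archived" ;;
    # Assumption: the 400 comes from a live federation rule.
    400) echo "rejected: check for live federation rules"; return 1 ;;
    *) echo "failed: HTTP $status"; return 1 ;;
  esac
}
```

Because repeats succeed, cleanup jobs can call this without first checking whether the account is already archived.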

### Path parameters

- `service_account_id: string`

  ID of the service account to archive.

### Headers

- `"anthropic-version": optional string`

  The version of the Claude API you want to use.

  Read more about [versioning and our version history](https://platform.claude.com/docs/en/api/versioning?sdk=http).

### Returns

- `ServiceAccount object`

  Named non-human identity within the caller's organization.

  A service account is a pure identity: a name within an organization.
  Authorization is defined by whatever references it (federation rules).

  - `type: "service_account"`

    default: service_account

  - `id: string`

    Tagged ID of the service account.

  - `archived_at: string or null`

    When this service account was archived, or `null` if it is not archived.

    format: date-time

  - `archived_by_actor_id: string or null`

    Tagged ID (`user_`/`svac_`) of the actor that archived this service account.

  - `created_at: string`

    When this service account was created.

    format: date-time

  - `created_by_actor_id: string or null`

    Tagged ID (`user_`/`svac_`) of the actor that created this service account.

  - `description: string or null`

    Optional free-text description.

  - `name: string`

    Admin-chosen slug identifier.

  - `organization_role: "admin" or "developer"`

    Org-level role. A token with `org:admin` scope can do only what the service account's roles allow. Rules granting `org:admin` are managed in the Console.

    - `"admin"`

    - `"developer"`

  - `updated_at: string`

    When this service account was last updated.

    format: date-time

  - `updated_by_actor_id: string or null`

    Tagged ID (`user_`/`svac_`) of the actor that last updated this service account.

### Errors

Any method can also return the general [HTTP errors](https://platform.claude.com/docs/en/api/errors?sdk=http).

Each code below is the value of `error.details.error_code` in the response body.

- `api_key_requester_unconfirmed` (HTTP status 403)

  The API could not confirm that this request came from your organization, so it refused a change to an API key.

  - If you were updating an API key, the key did not change.

  - If you were archiving a service account, it is archived, but some of its API keys are not.

  - If you were removing a user, they are still a member, but they may be signed out and some of their API keys may be turned off.

  It is safe to send the same request again. If the error continues, contact Anthropic support and give them the `request_id` from this response.

- `sandbox_egress_restricted` (HTTP status 403)

  The request came from a Claude sandbox with restricted network access, which is not allowed to make this request. Send it from outside the sandbox, or from a sandbox with unrestricted network access.
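
Since `api_key_requester_unconfirmed` is safe to retry and can leave some API keys unarchived, a bounded retry is one reasonable way to handle it. In this sketch, `archive_with_retry` is a hypothetical name, `ANTHROPIC_AUTH_TOKEN` holds an `org:admin` OAuth access token, and the attempt count and one-second delay are arbitrary choices.

```bash
# Hypothetical helper: archive_with_retry SERVICE_ACCOUNT_ID [MAX_ATTEMPTS]
# ANTHROPIC_AUTH_TOKEN holds an org:admin OAuth access token.
archive_with_retry() {
  local id="$1" attempts="${2:-3}" i=1 resp status
  while :; do
    # -w appends the status code on its own line after the body.
    resp=$(curl -sS -w '\n%{http_code}' -X POST \
      "https://api.anthropic.com/v1/organizations/service_accounts/$id/archive" \
      -H 'Content-Length: 0' \
      -H 'anthropic-version: 2026-10-21' \
      -H "Authorization: Bearer $ANTHROPIC_AUTH_TOKEN")
    status=$(printf '%s\n' "$resp" | tail -n 1)
    if [ "$status" = 200 ]; then
      echo "archived"
      return 0
    fi
    # Retry only the error documented as safe to resend.
    case "$resp" in
      *'"api_key_requester_unconfirmed"'*) ;;
      *) echo "failed: HTTP $status"; return 1 ;;
    esac
    [ "$i" -lt "$attempts" ] || break
    i=$((i + 1))
    sleep 1  # arbitrary delay between attempts
  done
  echo "gave up after $attempts attempts"
  # Print the last response so its request_id can be sent to support.
  printf '%s\n' "$resp" >&2
  return 1
}
```

`sandbox_egress_restricted` falls into the non-retry branch, because resending from the same sandbox would fail the same way.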

### Example

```bash
curl https://api.anthropic.com/v1/organizations/service_accounts/$SERVICE_ACCOUNT_ID/archive \
    -X POST \
    -H 'Content-Length: 0' \
    -H 'anthropic-version: 2026-10-21' \
    -H "Authorization: Bearer $ANTHROPIC_API_KEY"
```

#### Response (200)

```json
{
  "id": "svac_01SDCCSbTxrXDpWc1phhtcfK",
  "archived_at": "2019-12-27T18:11:19.117Z",
  "archived_by_actor_id": "archived_by_actor_id",
  "created_at": "2024-10-30T23:58:27.427722Z",
  "created_by_actor_id": "created_by_actor_id",
  "description": "description",
  "name": "ci-deploy-bot",
  "organization_role": "admin",
  "type": "service_account",
  "updated_at": "2024-10-30T23:58:27.427722Z",
  "updated_by_actor_id": "updated_by_actor_id"
}
```

## Domain types

### Service Account

- `ServiceAccount object`

  Named non-human identity within the caller's organization.

  A service account is a pure identity: a name within an organization.
  Authorization is defined by whatever references it (federation rules).

  - `type: "service_account"`

    default: service_account

  - `id: string`

    Tagged ID of the service account.

  - `archived_at: string or null`

    When this service account was archived, or `null` if it is not archived.

    format: date-time

  - `archived_by_actor_id: string or null`

    Tagged ID (`user_`/`svac_`) of the actor that archived this service account.

  - `created_at: string`

    When this service account was created.

    format: date-time

  - `created_by_actor_id: string or null`

    Tagged ID (`user_`/`svac_`) of the actor that created this service account.

  - `description: string or null`

    Optional free-text description.

  - `name: string`

    Admin-chosen slug identifier.

  - `organization_role: "admin" or "developer"`

    Org-level role. A token with `org:admin` scope can do only what the service account's roles allow. Rules granting `org:admin` are managed in the Console.

    - `"admin"`

    - `"developer"`

  - `updated_at: string`

    When this service account was last updated.

    format: date-time

  - `updated_by_actor_id: string or null`

    Tagged ID (`user_`/`svac_`) of the actor that last updated this service account.

### Service Account Workspace Member

- `ServiceAccountWorkspaceMember object`

  - `type: "service_account_workspace_member"`

    default: service_account_workspace_member

  - `created_by_actor_id: string or null`

    Tagged ID (`user_...`/`svac_...`) of the actor who created this membership.

  - `implicit: boolean or null`

    `true` for the implicit default-workspace membership that every service account has when no explicit membership exists. Implicit memberships have role `workspace_user` and cannot be removed.

  - `service_account_id: string`

    Tagged service account ID (`svac_...`).

  - `workspace_id: string`

    Tagged workspace ID (`wrkspc_...`).

  - `workspace_role: WorkspaceRole`

    Role of the service account in this workspace. Service accounts cannot hold the `workspace_billing` role.

    - `"workspace_admin"`

    - `"workspace_billing"`

    - `"workspace_developer"`

    - `"workspace_restricted_developer"`

    - `"workspace_user"`

## Service Accounts › Workspaces

### Add Workspace To Service Account

**POST** `/v1/organizations/service_accounts/{service_account_id}/workspaces`

**Requires an OAuth access token with the `org:admin` scope**, from `ant auth login --scope org:admin` or a workload identity federation rule; Admin API keys are not accepted. See [Manage WIF with the Admin API](https://platform.claude.com/docs/en/manage-claude/wif-admin-api?sdk=http).

Add a service account to a workspace with the given `workspace_role`.

This endpoint mirrors `POST /workspaces/{workspace_id}/service_accounts`,
addressed from the service-account side; both create the same membership.
If the service account is already an explicit member of the workspace, its
`workspace_role` is replaced with the value supplied here. Requests for an
archived workspace return 400, and requests to add an archived service
account are rejected.

#### Path parameters

- `service_account_id: string`

  ID of the service account.

#### Headers

- `"anthropic-version": optional string`

  The version of the Claude API you want to use.

  Read more about [versioning and our version history](https://platform.claude.com/docs/en/api/versioning?sdk=http).

#### Body parameters

- `workspace_id: string`

  Tagged workspace ID to add the service account to.

- `workspace_role: NoBillingWorkspaceRole`

  Role to assign to the service account in this workspace.

  - `"workspace_admin"`

  - `"workspace_developer"`

  - `"workspace_restricted_developer"`

  - `"workspace_user"`
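
Because an existing explicit membership has its role replaced, the same call can both add a member and change its role. A minimal sketch, where `set_workspace_role` is a hypothetical name, `ANTHROPIC_AUTH_TOKEN` holds an `org:admin` OAuth access token, and the role check mirrors the four values listed above:

```bash
# Hypothetical helper: set_workspace_role SERVICE_ACCOUNT_ID WORKSPACE_ID ROLE
# ANTHROPIC_AUTH_TOKEN holds an org:admin OAuth access token.
set_workspace_role() {
  # Reject roles outside NoBillingWorkspaceRole (such as workspace_billing) locally.
  case "$3" in
    workspace_admin | workspace_developer | workspace_restricted_developer | workspace_user) ;;
    *) echo "unsupported role: $3"; return 2 ;;
  esac
  curl -sS --fail \
    "https://api.anthropic.com/v1/organizations/service_accounts/$1/workspaces" \
    -H 'Content-Type: application/json' \
    -H 'anthropic-version: 2026-10-21' \
    -H "Authorization: Bearer $ANTHROPIC_AUTH_TOKEN" \
    -d "{\"workspace_id\": \"$2\", \"workspace_role\": \"$3\"}"
}
```

For example, calling it with `workspace_developer` and later with `workspace_user` for the same pair of IDs should leave one membership with the second role.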

#### Returns

- `ServiceAccountWorkspaceMember object`

  - `type: "service_account_workspace_member"`

    default: service_account_workspace_member

  - `created_by_actor_id: string or null`

    Tagged ID (`user_...`/`svac_...`) of the actor who created this membership.

  - `implicit: boolean or null`

    `true` for the implicit default-workspace membership that every service account has when no explicit membership exists. Implicit memberships have role `workspace_user` and cannot be removed.

  - `service_account_id: string`

    Tagged service account ID (`svac_...`).

  - `workspace_id: string`

    Tagged workspace ID (`wrkspc_...`).

  - `workspace_role: WorkspaceRole`

    Role of the service account in this workspace. Service accounts cannot hold the `workspace_billing` role.

    - `"workspace_admin"`

    - `"workspace_billing"`

    - `"workspace_developer"`

    - `"workspace_restricted_developer"`

    - `"workspace_user"`

#### Errors

Any method can also return the general [HTTP errors](https://platform.claude.com/docs/en/api/errors?sdk=http).

Each code below is the value of `error.details.error_code` in the response body.

- `sandbox_egress_restricted` (HTTP status 403)

  The request came from a Claude sandbox with restricted network access, which is not allowed to make this request. Send it from outside the sandbox, or from a sandbox with unrestricted network access.

#### Example

```bash
curl https://api.anthropic.com/v1/organizations/service_accounts/$SERVICE_ACCOUNT_ID/workspaces \
    -H 'Content-Type: application/json' \
    -H 'anthropic-version: 2026-10-21' \
    -H "Authorization: Bearer $ANTHROPIC_API_KEY" \
    -d '{
          "workspace_id": "workspace_id",
          "workspace_role": "workspace_admin"
        }'
```

##### Response (200)

```json
{
  "created_by_actor_id": "created_by_actor_id",
  "implicit": true,
  "service_account_id": "service_account_id",
  "type": "service_account_workspace_member",
  "workspace_id": "workspace_id",
  "workspace_role": "workspace_admin"
}
```

### List Workspaces For Service Account

**GET** `/v1/organizations/service_accounts/{service_account_id}/workspaces`

**Requires an OAuth access token with the `org:admin` scope**, from `ant auth login --scope org:admin` or a workload identity federation rule; Admin API keys are not accepted. See [Manage WIF with the Admin API](https://platform.claude.com/docs/en/manage-claude/wif-admin-api?sdk=http).

List the workspaces a service account is a member of.

Each entry includes the service account's `workspace_role` in that
workspace. To paginate, set `limit` and pass each response's `next_page`
cursor as the `page` parameter of the next request.

When the service account has no explicit default-workspace membership, the
implicit (`implicit: true`) membership is returned as the first entry on
the first page. With `limit=1`, the first page may return up to 2 entries
(the implicit entry plus one explicit membership) so that a pagination
cursor can be derived.

Memberships are returned only while the service account is active. Without
a `page` cursor, an archived service account returns an empty list. A
`page` cursor that does not match an active membership returns a 400
invalid-request error. A cursor stops matching when the membership is
removed, the workspace is deleted, or the service account is archived. To
recover, restart pagination from the first page.
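
The restart-on-stale-cursor behavior can be sketched as a loop that buffers pages and discards them when a cursor is rejected. `list_memberships` is a hypothetical name, `ANTHROPIC_AUTH_TOKEN` holds an `org:admin` OAuth access token, the limit of three restarts is arbitrary, and the `sed` extraction assumes the cursor contains no escaped quotes.

```bash
# Hypothetical helper: list_memberships SERVICE_ACCOUNT_ID
# ANTHROPIC_AUTH_TOKEN holds an org:admin OAuth access token.
list_memberships() {
  local id="$1" restarts=0 page="" pages="" resp status body
  while :; do
    # -w appends the status code on its own line after the body.
    resp=$(curl -sS -G -w '\n%{http_code}' \
      "https://api.anthropic.com/v1/organizations/service_accounts/$id/workspaces" \
      -H 'anthropic-version: 2026-10-21' \
      -H "Authorization: Bearer $ANTHROPIC_AUTH_TOKEN" \
      --data-urlencode 'limit=100' \
      ${page:+--data-urlencode "page=$page"})
    status=$(printf '%s\n' "$resp" | tail -n 1)
    body=$(printf '%s\n' "$resp" | sed '$d')
    # Assumption: a 400 on a request with a cursor means the cursor went stale.
    if [ "$status" = 400 ] && [ -n "$page" ] && [ "$restarts" -lt 3 ]; then
      restarts=$((restarts + 1))
      page=""
      pages=""
      continue
    fi
    [ "$status" = 200 ] || return 1
    # Append this page followed by a newline.
    pages="$pages$body
"
    page=$(printf '%s\n' "$body" |
      sed -n 's/.*"next_page"[[:space:]]*:[[:space:]]*"\([^"]*\)".*/\1/p')
    [ -n "$page" ] || break
  done
  printf '%s' "$pages"
}
```

Buffering the output until the last page means a restart never emits the same membership twice.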

#### Path parameters

- `service_account_id: string`

  ID of the service account.

#### Query parameters

- `limit: optional number`

  Number of results per page.

  default: 20, minimum: 1, maximum: 100

- `page: optional string`

  Opaque cursor from a previous response's `next_page`.

#### Headers

- `"anthropic-version": optional string`

  The version of the Claude API you want to use.

  Read more about [versioning and our version history](https://platform.claude.com/docs/en/api/versioning?sdk=http).

#### Returns

- `data: array of ServiceAccountWorkspaceMember`

  - `type: "service_account_workspace_member"`

    default: service_account_workspace_member

  - `created_by_actor_id: string or null`

    Tagged ID (`user_...`/`svac_...`) of the actor who created this membership.

  - `implicit: boolean or null`

    `true` for the implicit default-workspace membership that every service account has when no explicit membership exists. Implicit memberships have role `workspace_user` and cannot be removed.

  - `service_account_id: string`

    Tagged service account ID (`svac_...`).

  - `workspace_id: string`

    Tagged workspace ID (`wrkspc_...`).

  - `workspace_role: WorkspaceRole`

    Role of the service account in this workspace. Service accounts cannot hold the `workspace_billing` role.

    - `"workspace_admin"`

    - `"workspace_billing"`

    - `"workspace_developer"`

    - `"workspace_restricted_developer"`

    - `"workspace_user"`

- `next_page: string or null`

  Opaque cursor for the next page, or `null` if there are no more results.

#### Example

```bash
curl https://api.anthropic.com/v1/organizations/service_accounts/$SERVICE_ACCOUNT_ID/workspaces \
    -H 'anthropic-version: 2026-10-21' \
    -H "Authorization: Bearer $ANTHROPIC_API_KEY"
```

##### Response (200)

```json
{
  "data": [
    {
      "created_by_actor_id": "created_by_actor_id",
      "implicit": true,
      "service_account_id": "service_account_id",
      "type": "service_account_workspace_member",
      "workspace_id": "workspace_id",
      "workspace_role": "workspace_admin"
    }
  ],
  "next_page": "next_page"
}
```

### Remove Workspace From Service Account

**DELETE** `/v1/organizations/service_accounts/{service_account_id}/workspaces/{workspace_id}`

**Requires an OAuth access token with the `org:admin` scope**, from `ant auth login --scope org:admin` or a workload identity federation rule; Admin API keys are not accepted. See [Manage WIF with the Admin API](https://platform.claude.com/docs/en/manage-claude/wif-admin-api?sdk=http).

Remove a service account from a workspace.

This endpoint mirrors `DELETE /workspaces/{workspace_id}/service_accounts/{service_account_id}`,
addressed from the service-account side. Removal is idempotent: it returns
200 even if the membership was already removed. A DELETE against the
implicit default-workspace membership returns 200 but is a no-op, and the
membership persists. Deleting an explicit default-workspace membership
reverts the service account to the implicit `workspace_user` membership.
Requests for an archived workspace return 400.
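
A 200 response alone does not show whether the service account lost access. Since the implicit membership is returned first on the first page of the workspace list, one follow-up request can detect it. This is a sketch assuming an active service account and no concurrent changes; `remove_membership` is a hypothetical name and `ANTHROPIC_AUTH_TOKEN` holds an `org:admin` OAuth access token.

```bash
# Hypothetical helper: remove_membership SERVICE_ACCOUNT_ID WORKSPACE_ID
# ANTHROPIC_AUTH_TOKEN holds an org:admin OAuth access token.
remove_membership() {
  local base="https://api.anthropic.com/v1/organizations/service_accounts/$1/workspaces"
  local body
  curl -sS --fail -o /dev/null -X DELETE "$base/$2" \
    -H 'anthropic-version: 2026-10-21' \
    -H "Authorization: Bearer $ANTHROPIC_AUTH_TOKEN" || return 1
  # Fetch only the first page, where any implicit membership appears.
  body=$(curl -sS --fail "$base" \
    -H 'anthropic-version: 2026-10-21' \
    -H "Authorization: Bearer $ANTHROPIC_AUTH_TOKEN") || return 1
  # Assumption: if the workspace is still listed, it is the implicit membership.
  if printf '%s\n' "$body" | grep -Eq "\"workspace_id\"[[:space:]]*:[[:space:]]*\"$2\""; then
    echo "implicit membership remains"
  else
    echo "removed"
  fi
}
```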

#### Path parameters

- `service_account_id: string`

  ID of the service account.

- `workspace_id: string`

  ID of the workspace.

#### Headers

- `"anthropic-version": optional string`

  The version of the Claude API you want to use.

  Read more about [versioning and our version history](https://platform.claude.com/docs/en/api/versioning?sdk=http).

#### Returns

- `type: "service_account_workspace_member_deleted"`

  default: service_account_workspace_member_deleted

- `service_account_id: string`

  Tagged service account ID (`svac_...`) named in the delete request. Removal is idempotent; see the endpoint description for the implicit-membership no-op.

- `workspace_id: string`

  Tagged workspace ID (`wrkspc_...`) named in the delete request.

#### Errors

Any method can also return the general [HTTP errors](https://platform.claude.com/docs/en/api/errors?sdk=http).

Each code below is the value of `error.details.error_code` in the response body.

- `sandbox_egress_restricted` (HTTP status 403)

  The request came from a Claude sandbox with restricted network access, which is not allowed to make this request. Send it from outside the sandbox, or from a sandbox with unrestricted network access.

#### Example

```bash
curl https://api.anthropic.com/v1/organizations/service_accounts/$SERVICE_ACCOUNT_ID/workspaces/$WORKSPACE_ID \
    -X DELETE \
    -H 'anthropic-version: 2026-10-21' \
    -H "Authorization: Bearer $ANTHROPIC_API_KEY"
```

##### Response (200)

```json
{
  "service_account_id": "service_account_id",
  "type": "service_account_workspace_member_deleted",
  "workspace_id": "workspace_id"
}
```