---
title: Service Accounts
url: https://platform.claude.com/docs/en/api/organization/workspaces/service_accounts
---

# Service Accounts

## List Service Account Workspace Members

**GET** `/v1/organizations/workspaces/{workspace_id}/service_accounts`

**Requires an OAuth access token with the `org:admin` scope**, from `ant auth login --scope org:admin` or a workload identity federation rule; Admin API keys are not accepted. See [Manage WIF with the Admin API](https://platform.claude.com/docs/en/manage-claude/wif-admin-api?sdk=http).

List the service accounts that are members of a workspace.

Each entry includes the service account's `workspace_role`. To paginate,
set `limit` and pass the previous response's `next_page` cursor as `page`.
The results omit the implicit default-workspace membership and the
memberships of archived service accounts. Requests for an archived
workspace return 400; use `GET /service_accounts/{id}/workspaces` to audit
memberships of an archived workspace.

### Path parameters

- `workspace_id: string`

  ID of the workspace.

### Query parameters

- `limit: optional number`

  Number of results per page.

  default: 20, minimum: 1, maximum: 100

- `page: optional string`

  Opaque cursor from a previous response's `next_page`.

### Headers

- `"anthropic-version": optional string`

  The version of the Claude API you want to use.

  See [versioning and version history](https://platform.claude.com/docs/en/api/versioning?sdk=http) for details.

### Returns

- `data: array of ServiceAccountWorkspaceMember`

  - `type: "service_account_workspace_member"`

    default: service_account_workspace_member

  - `created_by_actor_id: string or null`

    Tagged ID (`user_...`/`svac_...`) of the actor who created this membership.

  - `implicit: boolean or null`

    True when this is the implicit default-workspace membership every service account has when no explicit membership exists. Implicit memberships have role `workspace_user` and cannot be removed.

  - `service_account_id: string`

    Tagged service account ID (`svac_...`).

  - `workspace_id: string`

    Tagged workspace ID (`wrkspc_...`).

  - `workspace_role: WorkspaceRole`

    Role of the service account in this workspace. Service accounts cannot hold the `workspace_billing` role.

    - `"workspace_admin"`

    - `"workspace_billing"`

    - `"workspace_developer"`

    - `"workspace_restricted_developer"`

    - `"workspace_user"`

- `next_page: string or null`

  Opaque cursor for the next page, or null if there are no more results.

### Example

```bash
curl https://api.anthropic.com/v1/organizations/workspaces/$WORKSPACE_ID/service_accounts \
    -H 'anthropic-version: 2026-10-21' \
    -H "Authorization: Bearer $ANTHROPIC_API_KEY"
```
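
A single request returns one page. The following is a minimal sketch of following `next_page` until it is null. The function name `list_workspace_service_accounts` is hypothetical, and the `sed` extraction assumes the cursor contains no escaped quotes.

```bash
# Hypothetical helper: prints each page of a workspace's service account members.
# ANTHROPIC_AUTH_TOKEN holds an org:admin OAuth access token.
list_workspace_service_accounts() {
  local workspace_id="$1" cursor="" body
  while :; do
    # Request the maximum page size; send `page` only once a cursor is known.
    set -- --data-urlencode "limit=100"
    if [ -n "$cursor" ]; then
      set -- "$@" --data-urlencode "page=$cursor"
    fi

    # -G places the encoded parameters in the query string of a GET request.
    body=$(curl -sS --fail -G "$@" \
      -H 'anthropic-version: 2026-10-21' \
      -H "Authorization: Bearer $ANTHROPIC_AUTH_TOKEN" \
      "https://api.anthropic.com/v1/organizations/workspaces/$workspace_id/service_accounts") || return 1
    printf '%s\n' "$body"

    # A null next_page does not match the quoted pattern, so the cursor is empty.
    # Assumption: the cursor string contains no escaped quotes.
    cursor=$(printf '%s\n' "$body" |
      sed -n 's/.*"next_page"[[:space:]]*:[[:space:]]*"\([^"]*\)".*/\1/p')
    [ -n "$cursor" ] || break
  done
}
```

Call it as `list_workspace_service_accounts "$WORKSPACE_ID"`. The cursor is opaque, so the sketch URL-encodes it and passes it back unchanged.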

#### Response (200)

```json
{
  "data": [
    {
      "created_by_actor_id": "created_by_actor_id",
      "implicit": true,
      "service_account_id": "service_account_id",
      "type": "service_account_workspace_member",
      "workspace_id": "workspace_id",
      "workspace_role": "workspace_admin"
    }
  ],
  "next_page": "next_page"
}
```

## Create Service Account Workspace Member

**POST** `/v1/organizations/workspaces/{workspace_id}/service_accounts`

**Requires an OAuth access token with the `org:admin` scope**, from `ant auth login --scope org:admin` or a workload identity federation rule; Admin API keys are not accepted. See [Manage WIF with the Admin API](https://platform.claude.com/docs/en/manage-claude/wif-admin-api?sdk=http).

Add a service account to a workspace with the given `workspace_role`.

The role determines what the service account can do in the workspace and
which workspace-scoped permissions it can be granted when authenticating
through federation. Every service account is already an implicit
`workspace_user` member of the default workspace; adding it explicitly
assigns the role you choose. If the service account is already an explicit
member of the workspace, its `workspace_role` is replaced with the
value supplied here. Requests for an archived workspace return 400, and
requests to add an archived service account are rejected.

### Path parameters

- `workspace_id: string`

  ID of the workspace.

### Headers

- `"anthropic-version": optional string`

  The version of the Claude API you want to use.

  See [versioning and version history](https://platform.claude.com/docs/en/api/versioning?sdk=http) for details.

### Body parameters

- `service_account_id: string`

  Tagged service account ID to add.

- `workspace_role: NoBillingWorkspaceRole`

  Role to assign to the service account in this workspace.

  - `"workspace_admin"`

  - `"workspace_developer"`

  - `"workspace_restricted_developer"`

  - `"workspace_user"`

### Returns

- `ServiceAccountWorkspaceMember object`

  - `type: "service_account_workspace_member"`

    default: service_account_workspace_member

  - `created_by_actor_id: string or null`

    Tagged ID (`user_...`/`svac_...`) of the actor who created this membership.

  - `implicit: boolean or null`

    True when this is the implicit default-workspace membership every service account has when no explicit membership exists. Implicit memberships have role `workspace_user` and cannot be removed.

  - `service_account_id: string`

    Tagged service account ID (`svac_...`).

  - `workspace_id: string`

    Tagged workspace ID (`wrkspc_...`).

  - `workspace_role: WorkspaceRole`

    Role of the service account in this workspace. Service accounts cannot hold the `workspace_billing` role.

    - `"workspace_admin"`

    - `"workspace_billing"`

    - `"workspace_developer"`

    - `"workspace_restricted_developer"`

    - `"workspace_user"`

### Errors

Any method can also return the general [HTTP errors](https://platform.claude.com/docs/en/api/errors?sdk=http).

Each code below is the value of `error.details.error_code` in the response body.

- `sandbox_egress_restricted` (HTTP status 403)

  The request came from a Claude sandbox with restricted network access, and such sandboxes are not allowed to make this request. Send it from outside the sandbox, or from a sandbox with unrestricted network access.
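
A client can branch on `error.details.error_code` to tell this case apart from other failures. The following is a minimal sketch: the function name `explain_error` and its messages are hypothetical, and it assumes `error_code` appears at most once in the body.

```bash
# Hypothetical helper: takes an HTTP status and a response body, prints a short hint.
explain_error() {
  local http_status="$1" body="$2" code
  # Assumption: "error_code" appears at most once in the body, under error.details.
  code=$(printf '%s\n' "$body" |
    sed -n 's/.*"error_code"[[:space:]]*:[[:space:]]*"\([^"]*\)".*/\1/p')

  if [ "$http_status" = "403" ] && [ "$code" = "sandbox_egress_restricted" ]; then
    echo "resend from outside the restricted sandbox"
  else
    # Fall back to the raw status and code for any other error.
    echo "HTTP $http_status (error_code: ${code:-none})"
  fi
}
```

One way to obtain both arguments is to run `curl` with `-o body.json -w '%{http_code}'`, then pass the printed status and the contents of `body.json` to the function.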

### Example

```bash
curl https://api.anthropic.com/v1/organizations/workspaces/$WORKSPACE_ID/service_accounts \
    -H 'Content-Type: application/json' \
    -H 'anthropic-version: 2026-10-21' \
    -H "Authorization: Bearer $ANTHROPIC_API_KEY" \
    -d '{
          "service_account_id": "svac_01SDCCSbTxrXDpWc1phhtcfK",
          "workspace_role": "workspace_admin"
        }'
```
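
Service accounts cannot hold `workspace_billing`, so a script can check the role locally before sending the request. The following is a minimal sketch: the function name `add_service_account` and the exit code 2 are hypothetical choices.

```bash
# Hypothetical helper: adds a service account to a workspace with a given role.
# ANTHROPIC_AUTH_TOKEN holds an org:admin OAuth access token.
add_service_account() {
  local workspace_id="$1" service_account_id="$2" role="$3"

  # Accept only the NoBillingWorkspaceRole values.
  case "$role" in
    workspace_admin|workspace_developer|workspace_restricted_developer|workspace_user) ;;
    *)
      echo "unsupported role: $role" >&2
      return 2
      ;;
  esac

  # -d makes this a POST. Assumption: tagged IDs need no JSON escaping.
  curl -sS --fail \
    -H 'Content-Type: application/json' \
    -H 'anthropic-version: 2026-10-21' \
    -H "Authorization: Bearer $ANTHROPIC_AUTH_TOKEN" \
    -d "{\"service_account_id\": \"$service_account_id\", \"workspace_role\": \"$role\"}" \
    "https://api.anthropic.com/v1/organizations/workspaces/$workspace_id/service_accounts"
}
```

Calling it again for an existing explicit member with a different role replaces that member's role.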

#### Response (200)

```json
{
  "created_by_actor_id": "created_by_actor_id",
  "implicit": true,
  "service_account_id": "service_account_id",
  "type": "service_account_workspace_member",
  "workspace_id": "workspace_id",
  "workspace_role": "workspace_admin"
}
```

## Get Service Account Workspace Member

**GET** `/v1/organizations/workspaces/{workspace_id}/service_accounts/{service_account_id}`

**Requires an OAuth access token with the `org:admin` scope**, from `ant auth login --scope org:admin` or a workload identity federation rule; Admin API keys are not accepted. See [Manage WIF with the Admin API](https://platform.claude.com/docs/en/manage-claude/wif-admin-api?sdk=http).

Retrieve a service account's membership in a workspace.

Returns the membership record, including the service account's
`workspace_role` in this workspace. For the default workspace, returns the
implicit membership (`implicit: true`) when no explicit membership exists;
an explicitly added membership is returned with its assigned role.
Requests for an archived workspace return 400, and requests for an
archived service account return 404.

### Path parameters

- `workspace_id: string`

  ID of the workspace.

- `service_account_id: string`

  ID of the service account.

### Headers

- `"anthropic-version": optional string`

  The version of the Claude API you want to use.

  See [versioning and version history](https://platform.claude.com/docs/en/api/versioning?sdk=http) for details.

### Returns

- `ServiceAccountWorkspaceMember object`

  - `type: "service_account_workspace_member"`

    default: service_account_workspace_member

  - `created_by_actor_id: string or null`

    Tagged ID (`user_...`/`svac_...`) of the actor who created this membership.

  - `implicit: boolean or null`

    True when this is the implicit default-workspace membership every service account has when no explicit membership exists. Implicit memberships have role `workspace_user` and cannot be removed.

  - `service_account_id: string`

    Tagged service account ID (`svac_...`).

  - `workspace_id: string`

    Tagged workspace ID (`wrkspc_...`).

  - `workspace_role: WorkspaceRole`

    Role of the service account in this workspace. Service accounts cannot hold the `workspace_billing` role.

    - `"workspace_admin"`

    - `"workspace_billing"`

    - `"workspace_developer"`

    - `"workspace_restricted_developer"`

    - `"workspace_user"`

### Example

```bash
curl https://api.anthropic.com/v1/organizations/workspaces/$WORKSPACE_ID/service_accounts/$SERVICE_ACCOUNT_ID \
    -H 'anthropic-version: 2026-10-21' \
    -H "Authorization: Bearer $ANTHROPIC_API_KEY"
```
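
The status code and the `implicit` field together describe the outcome of this request. The following is a minimal sketch of reading both. The function name `describe_membership` and the output strings are hypothetical.

```bash
# Hypothetical helper: prints "implicit <role>" when `implicit` is true, otherwise "<role>".
# ANTHROPIC_AUTH_TOKEN holds an org:admin OAuth access token.
describe_membership() {
  local workspace_id="$1" service_account_id="$2" response http_status body role

  # -w appends the HTTP status on its own line after the body.
  response=$(curl -sS -w '\n%{http_code}' \
    -H 'anthropic-version: 2026-10-21' \
    -H "Authorization: Bearer $ANTHROPIC_AUTH_TOKEN" \
    "https://api.anthropic.com/v1/organizations/workspaces/$workspace_id/service_accounts/$service_account_id") || return 1
  http_status=$(printf '%s\n' "$response" | tail -n 1)
  body=$(printf '%s\n' "$response" | sed '$d')

  case "$http_status" in
    200)
      role=$(printf '%s\n' "$body" |
        sed -n 's/.*"workspace_role"[[:space:]]*:[[:space:]]*"\([^"]*\)".*/\1/p')
      # `implicit` is true for the implicit default-workspace membership.
      if printf '%s\n' "$body" | grep -Eq '"implicit"[[:space:]]*:[[:space:]]*true'; then
        echo "implicit $role"
      else
        echo "$role"
      fi
      ;;
    400) echo "400: the workspace may be archived" >&2; return 1 ;;
    404) echo "404: the service account may be archived" >&2; return 1 ;;
    *) echo "unexpected status: $http_status" >&2; return 1 ;;
  esac
}
```

The 400 and 404 messages say "may" because archiving is one documented cause of those statuses, not necessarily the only one.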

#### Response (200)

```json
{
  "created_by_actor_id": "created_by_actor_id",
  "implicit": true,
  "service_account_id": "service_account_id",
  "type": "service_account_workspace_member",
  "workspace_id": "workspace_id",
  "workspace_role": "workspace_admin"
}
```

## Update Service Account Workspace Member

**POST** `/v1/organizations/workspaces/{workspace_id}/service_accounts/{service_account_id}`

**Requires an OAuth access token with the `org:admin` scope**, from `ant auth login --scope org:admin` or a workload identity federation rule; Admin API keys are not accepted. See [Manage WIF with the Admin API](https://platform.claude.com/docs/en/manage-claude/wif-admin-api?sdk=http).

Change a service account's role in a workspace.

The new `workspace_role` replaces the current one. Only explicit
memberships can be updated; to set a role on the implicit
default-workspace membership, add the service account explicitly with
`POST /v1/organizations/workspaces/{workspace_id}/service_accounts`.
Requests for an archived workspace return 400, and requests to update an
archived service account are rejected.

### Path parameters

- `workspace_id: string`

  ID of the workspace.

- `service_account_id: string`

  ID of the service account.

### Headers

- `"anthropic-version": optional string`

  The version of the Claude API you want to use.

  See [versioning and version history](https://platform.claude.com/docs/en/api/versioning?sdk=http) for details.

### Body parameters

- `workspace_role: NoBillingWorkspaceRole`

  New role for the service account in this workspace.

  - `"workspace_admin"`

  - `"workspace_developer"`

  - `"workspace_restricted_developer"`

  - `"workspace_user"`

### Returns

- `ServiceAccountWorkspaceMember object`

  - `type: "service_account_workspace_member"`

    default: service_account_workspace_member

  - `created_by_actor_id: string or null`

    Tagged ID (`user_...`/`svac_...`) of the actor who created this membership.

  - `implicit: boolean or null`

    True when this is the implicit default-workspace membership every service account has when no explicit membership exists. Implicit memberships have role `workspace_user` and cannot be removed.

  - `service_account_id: string`

    Tagged service account ID (`svac_...`).

  - `workspace_id: string`

    Tagged workspace ID (`wrkspc_...`).

  - `workspace_role: WorkspaceRole`

    Role of the service account in this workspace. Service accounts cannot hold the `workspace_billing` role.

    - `"workspace_admin"`

    - `"workspace_billing"`

    - `"workspace_developer"`

    - `"workspace_restricted_developer"`

    - `"workspace_user"`

### Errors

Any method can also return the general [HTTP errors](https://platform.claude.com/docs/en/api/errors?sdk=http).

Each code below is the value of `error.details.error_code` in the response body.

- `sandbox_egress_restricted` (HTTP status 403)

  The request came from a Claude sandbox with restricted network access, and such sandboxes are not allowed to make this request. Send it from outside the sandbox, or from a sandbox with unrestricted network access.

### Example

```bash
curl https://api.anthropic.com/v1/organizations/workspaces/$WORKSPACE_ID/service_accounts/$SERVICE_ACCOUNT_ID \
    -H 'Content-Type: application/json' \
    -H 'anthropic-version: 2026-10-21' \
    -H "Authorization: Bearer $ANTHROPIC_API_KEY" \
    -d '{
          "workspace_role": "workspace_admin"
        }'
```
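
Because only explicit memberships can be updated, a script that changes roles may need to choose between this endpoint and the create endpoint. The following is a minimal sketch that reads the membership first and picks one. The function name `set_service_account_role` is hypothetical.

```bash
# Hypothetical helper: sets a role on either an explicit or an implicit membership.
# ANTHROPIC_AUTH_TOKEN holds an org:admin OAuth access token.
set_service_account_role() {
  local workspace_id="$1" service_account_id="$2" role="$3"
  local base="https://api.anthropic.com/v1/organizations/workspaces/$workspace_id/service_accounts"
  local current url payload

  # Read the current membership; stop on any HTTP or transport error.
  current=$(curl -sS --fail \
    -H 'anthropic-version: 2026-10-21' \
    -H "Authorization: Bearer $ANTHROPIC_AUTH_TOKEN" \
    "$base/$service_account_id") || return 1

  if printf '%s\n' "$current" | grep -Eq '"implicit"[[:space:]]*:[[:space:]]*true'; then
    # Implicit membership: add the service account explicitly (create endpoint).
    url="$base"
    payload="{\"service_account_id\": \"$service_account_id\", \"workspace_role\": \"$role\"}"
  else
    # Explicit membership: replace the role (update endpoint).
    url="$base/$service_account_id"
    payload="{\"workspace_role\": \"$role\"}"
  fi

  curl -sS --fail \
    -H 'Content-Type: application/json' \
    -H 'anthropic-version: 2026-10-21' \
    -H "Authorization: Bearer $ANTHROPIC_AUTH_TOKEN" \
    -d "$payload" \
    "$url"
}
```

The create endpoint alone also replaces an existing role.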

#### Response (200)

```json
{
  "created_by_actor_id": "created_by_actor_id",
  "implicit": true,
  "service_account_id": "service_account_id",
  "type": "service_account_workspace_member",
  "workspace_id": "workspace_id",
  "workspace_role": "workspace_admin"
}
```

## Delete Service Account Workspace Member

**DELETE** `/v1/organizations/workspaces/{workspace_id}/service_accounts/{service_account_id}`

**Requires an OAuth access token with the `org:admin` scope**, from `ant auth login --scope org:admin` or a workload identity federation rule; Admin API keys are not accepted. See [Manage WIF with the Admin API](https://platform.claude.com/docs/en/manage-claude/wif-admin-api?sdk=http).

Remove a service account from a workspace.

Removal is idempotent: the request returns 200 even if the membership was
already removed. Deleting the implicit default-workspace membership
returns 200 but has no effect, and the membership persists. Deleting an
explicit default-workspace membership reverts the service account to the
implicit `workspace_user` membership. Requests for an archived workspace
return 400.

### Path parameters

- `workspace_id: string`

  ID of the workspace.

- `service_account_id: string`

  ID of the service account.

### Headers

- `"anthropic-version": optional string`

  The version of the Claude API you want to use.

  See [versioning and version history](https://platform.claude.com/docs/en/api/versioning?sdk=http) for details.

### Returns

- `type: "service_account_workspace_member_deleted"`

  default: service_account_workspace_member_deleted

- `service_account_id: string`

  Tagged service account ID (`svac_...`) named in the delete request. Removal is idempotent; see the endpoint description for the implicit-membership no-op.

- `workspace_id: string`

  Tagged workspace ID (`wrkspc_...`) named in the delete request.

### Errors

Any method can also return the general [HTTP errors](https://platform.claude.com/docs/en/api/errors?sdk=http).

Each code below is the value of `error.details.error_code` in the response body.

- `sandbox_egress_restricted` (HTTP status 403)

  The request came from a Claude sandbox with restricted network access, and such sandboxes are not allowed to make this request. Send it from outside the sandbox, or from a sandbox with unrestricted network access.

### Example

```bash
curl https://api.anthropic.com/v1/organizations/workspaces/$WORKSPACE_ID/service_accounts/$SERVICE_ACCOUNT_ID \
    -X DELETE \
    -H 'anthropic-version: 2026-10-21' \
    -H "Authorization: Bearer $ANTHROPIC_API_KEY"
```
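
A 200 response does not show whether an implicit default-workspace membership remains. The following is a minimal sketch that deletes the membership and then reads it back. The function name `remove_service_account`, the variable `ANTHROPIC_OAUTH_TOKEN`, and the output strings are hypothetical.

```bash
# Hypothetical helper: removes a membership, then checks for a remaining implicit one.
# Assumes ANTHROPIC_OAUTH_TOKEN (illustrative name) holds an org:admin OAuth access token.
remove_service_account() {
  local workspace_id="$1" service_account_id="$2" after
  local url="https://api.anthropic.com/v1/organizations/workspaces/$workspace_id/service_accounts/$service_account_id"

  # The delete is idempotent, so repeating it is safe; the response body is discarded.
  curl -sS --fail -o /dev/null -X DELETE \
    -H 'anthropic-version: 2026-10-21' \
    -H "Authorization: Bearer $ANTHROPIC_OAUTH_TOKEN" \
    "$url" || return 1

  # Read back without --fail so that an error body simply fails the match.
  after=$(curl -sS \
    -H 'anthropic-version: 2026-10-21' \
    -H "Authorization: Bearer $ANTHROPIC_OAUTH_TOKEN" \
    "$url") || return 1

  if printf '%s\n' "$after" | grep -Eq '"implicit"[[:space:]]*:[[:space:]]*true'; then
    echo "delete accepted; implicit membership remains"
  else
    echo "delete accepted; no implicit membership reported"
  fi
}
```

For the default workspace, expect the first message, since the implicit `workspace_user` membership cannot be removed.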

#### Response (200)

```json
{
  "service_account_id": "service_account_id",
  "type": "service_account_workspace_member_deleted",
  "workspace_id": "workspace_id"
}
```

## Domain types

### Service Account Remove Response

- `ServiceAccountRemoveResponse object`

  - `type: "service_account_workspace_member_deleted"`

    default: service_account_workspace_member_deleted

  - `service_account_id: string`

    Tagged service account ID (`svac_...`) named in the delete request. Removal is idempotent; see the endpoint description for the implicit-membership no-op.

  - `workspace_id: string`

    Tagged workspace ID (`wrkspc_...`) named in the delete request.