---
title: Set Plugin Installation Setting
url: https://platform.claude.com/docs/en/api/organization/plugins/installation_settings/update
---

# Set Plugin Installation Setting

**POST** `/v1/organizations/plugins/{plugin_id}/installation_settings/{target}`

Set or change an organization-owned Plugin's installation setting for the whole
organization or for one RBAC Group.

Writing a value that the target already holds as its own setting changes nothing.

A member-owned Plugin has shares instead of installation settings, so this path
returns `404` when `plugin_id` names a member-owned Plugin.

Send a Plugin's installation-setting writes one at a time. If several writes for the
same Plugin arrive at the same time, the server handles them one after another and
can answer some of them with `503` instead of applying them. That `503` carries
`x-should-retry: true`, and the write is safe to repeat: wait a second or two, then
send it again.
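
A minimal sketch of this retry rule, using the URL and headers from this page. The function name `set_installation_setting` is hypothetical, and the five-attempt cap and fixed two-second wait are assumptions, not values the API prescribes.

```bash
# Hypothetical helper: write one setting, retrying only a 503 marked x-should-retry: true.
# Prints the final response body; succeeds only if the final status is 200.
set_installation_setting() {
  local plugin_id="$1" target="$2" preference="$3"
  local max_attempts=5 attempt=1 http_code headers body  # max_attempts is an assumption
  headers=$(mktemp)
  body=$(mktemp)
  while :; do
    # -D saves the response headers, -o saves the body, -w prints the status code.
    http_code=$(curl -sS -D "$headers" -o "$body" -w '%{http_code}' \
      "https://api.anthropic.com/v1/organizations/plugins/$plugin_id/installation_settings/$target" \
      -H 'Content-Type: application/json' \
      -H 'anthropic-version: 2026-10-21' \
      -H "Authorization: Bearer $ANTHROPIC_API_KEY" \
      -d "{\"installation_preference\": \"$preference\"}")
    if [ "$http_code" = 503 ] && [ "$attempt" -lt "$max_attempts" ] &&
      grep -qi '^x-should-retry: *true' "$headers"; then
      attempt=$((attempt + 1))
      sleep 2  # assumed wait, within the suggested second or two
      continue
    fi
    break
  done
  cat "$body"
  rm -f "$headers" "$body"
  [ "$http_code" = 200 ]
}

# Usage: set_installation_setting "$PLUGIN_ID" organization required
```

Calling the function in the foreground, one target after another, keeps a script's own writes for the same Plugin from overlapping.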

**Accepted credentials:** an Admin API key with the `write:plugins` scope.

**Rate limit:** 60 requests per minute per organization, shared by all Plugins API requests that create, change, or delete something.
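
Sixty requests per minute averages one per second, so one simple way to stay within the limit is to pause for a second between writes. This sketch assumes the script is the organization's only writer and that each command sends one request; `pace_writes` and `write_one` are hypothetical names.

```bash
# Hypothetical helper: run a command once per line of stdin, passing the line as the
# last argument and pausing one second between calls. Stops at the first failure.
# Assumption: nothing else in the organization is spending the shared rate limit.
pace_writes() {
  local first=1 target
  while IFS= read -r target; do
    [ "$first" = 1 ] || sleep 1  # no pause is needed before the first call
    first=0
    # </dev/null keeps the command from consuming the remaining targets.
    "$@" "$target" </dev/null || return 1
  done
}

# Usage, with write_one as a hypothetical function that sends one write:
#   printf '%s\n' organization "$GROUP_ID" | pace_writes write_one "$PLUGIN_ID"
```

If other jobs also create, change, or delete Plugins API resources, lengthen the pause to leave them part of the limit.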

The `anthropic-beta: ce-plugins-2026-09-01` header is accepted but not required. A request without it must send `anthropic-version`. The Plugins API is available to Claude Enterprise organizations only. It is not available to Claude Platform (Claude Console) organizations, or to organizations with HIPAA readiness enabled.

## Path parameters

- `plugin_id: string`

  ID of the Plugin (prefixed `plugin_`).

- `target: string`

  The target whose setting is written: the literal `organization` for the Plugin's organization-wide setting, or an RBAC Group's ID (prefixed `rbac_group_`) for that group's own setting. Writing the `organization` target stops the Plugin from inheriting its marketplace's default, even when the value written equals that default.
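
A small sketch of how the two path parameters form the request URL. It checks only the prefixes documented above; `setting_url` and the ID `rbac_group_example` are hypothetical.

```bash
# Hypothetical helper: print the endpoint URL after checking the documented ID prefixes.
setting_url() {
  local plugin_id="$1" target="$2"
  case "$plugin_id" in
    plugin_?*) ;;
    *) echo "not a Plugin ID: $plugin_id" >&2; return 1 ;;
  esac
  case "$target" in
    organization | rbac_group_?*) ;;  # organization-wide, or one RBAC Group
    *) echo "not a valid target: $target" >&2; return 1 ;;
  esac
  printf 'https://api.anthropic.com/v1/organizations/plugins/%s/installation_settings/%s\n' \
    "$plugin_id" "$target"
}

setting_url plugin_01JyHfbRkZvD1gW7oTqXc3Ne organization
setting_url plugin_01JyHfbRkZvD1gW7oTqXc3Ne rbac_group_example  # hypothetical group ID
```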

## Headers

- `"anthropic-version": optional string`

  The version of the Claude API you want to use. Required when the request omits the `anthropic-beta: ce-plugins-2026-09-01` header.

  Read more about [versioning and our version history](https://platform.claude.com/docs/en/api/versioning?sdk=http).

## Body parameters

- `installation_preference: PluginInstallationPreference`

  The installation setting to give the target for this Plugin: one of `required`, `auto_install`, `available`, or `not_available`.

  - `"auto_install"`

  - `"available"`

  - `"not_available"`

  - `"required"`

## Returns

- `PluginInstallationSetting object`

  The installation setting an organization-owned Plugin holds for one
  target. It has no ID of its own: it is addressed by the Plugin's ID and the
  target.

  - `type: "plugin_installation_setting"`

    Always `plugin_installation_setting`.

    default: plugin_installation_setting

  - `created_at: string`

    When the target was first given a setting for this Plugin.

    format: date-time

  - `installation_preference: PluginInstallationPreference`

    The setting the target holds for this Plugin: one of `required`, `auto_install`, `available`, or `not_available`. A stored value that is not among these is returned unchanged.

    - `"auto_install"`

    - `"available"`

    - `"not_available"`

    - `"required"`

  - `plugin_id: string`

    The Plugin's ID.

  - `target: PluginInstallationTarget`

    Whose setting this is: `organization` (the Plugin's own organization-wide setting) or `rbac_group` (one RBAC Group's own setting).

    - `PluginTargetOrganization object`

      - `type: "organization"`

        Every member of the organization.

        default: organization

    - `PluginTargetRBACGroup object`

      - `type: "rbac_group"`

        An RBAC Group.

        default: rbac_group

      - `rbac_group_id: string`

        The RBAC Group's ID.

  - `updated_at: string`

    When the target's setting for this Plugin last changed.

    format: date-time
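
A sketch of reading this object: it tells the two target shapes apart by whether `rbac_group_id` is present, and it passes an unrecognized `installation_preference` through instead of failing. The names `json_string` and `describe_setting` are hypothetical, and the `sed` extraction assumes each key appears once and its value has no escaped quotes; a JSON parser such as `jq` is the sturdier choice.

```bash
# Hypothetical helper: print the string value of key $2 in JSON text $1, or nothing.
# Assumption: the key appears once and its value contains no escaped quotes.
json_string() {
  printf '%s' "$1" | tr -d '\n' |
    sed -n "s/.*\"$2\"[[:space:]]*:[[:space:]]*\"\([^\"]*\)\".*/\1/p"
}

# Hypothetical helper: print "<target>: <preference>" for a response body.
describe_setting() {
  local preference group
  preference=$(json_string "$1" installation_preference)
  group=$(json_string "$1" rbac_group_id)  # empty for the organization target
  case "$preference" in
    required | auto_install | available | not_available) ;;
    *) preference="$preference (unrecognized)" ;;  # flag the value, do not reject it
  esac
  printf '%s: %s\n' "${group:-organization}" "$preference"
}

describe_setting '{"installation_preference": "available", "target": {"type": "organization"}}'
# prints organization: available
```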

## Errors

Each code below is the value of `error.details.error_code` in the response body.

This method can also return the general [HTTP errors](https://platform.claude.com/docs/en/api/errors?sdk=http).

- `sandbox_egress_restricted` (HTTP status 403)

  The request came from a Claude sandbox with restricted network access, which is not allowed to make this request. Send it from outside the sandbox, or from a sandbox with unrestricted network access.
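
A sketch of separating this error from any other `403` by checking both the status and the error code. The name `is_sandbox_restricted` is hypothetical, and the sample body shows only the `error.details.error_code` path named above, not a full error response.

```bash
# Hypothetical helper: succeed when status $1 and body $2 report sandbox_egress_restricted.
# Assumption: "error_code" appears only under error.details in the body.
is_sandbox_restricted() {
  [ "$1" = 403 ] || return 1
  printf '%s' "$2" | tr -d '\n' |
    grep -q '"error_code"[[:space:]]*:[[:space:]]*"sandbox_egress_restricted"'
}

# Abbreviated sample body, for illustration only.
sample='{"error": {"details": {"error_code": "sandbox_egress_restricted"}}}'
if is_sandbox_restricted 403 "$sample"; then
  echo "send the request from outside the restricted sandbox"
fi
```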

## Example

```bash
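# ANTHROPIC_API_KEY: an Admin API key with the write:plugins scope.
# TARGET: "organization" or an RBAC Group ID. The -d flag makes this a POST.
curl "https://api.anthropic.com/v1/organizations/plugins/$PLUGIN_ID/installation_settings/$TARGET" \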
    -H 'Content-Type: application/json' \
    -H 'anthropic-version: 2026-10-21' \
    -H "Authorization: Bearer $ANTHROPIC_API_KEY" \
    -d '{
          "installation_preference": "required"
        }'
```

### Response (200)

```json
{
  "created_at": "2026-03-14T09:26:53.589793Z",
  "installation_preference": "auto_install",
  "plugin_id": "plugin_01JyHfbRkZvD1gW7oTqXc3Ne",
  "target": {
    "type": "organization"
  },
  "type": "plugin_installation_setting",
  "updated_at": "2026-03-14T09:26:53.589793Z"
}
```