---
title: Set Workspace Rate Limits
url: https://platform.claude.com/docs/en/api/organization/workspaces/rate_limits/update
---

# Set Workspace Rate Limits

**POST** `/v1/organizations/workspaces/{workspace_id}/rate_limits/{rate_limit_id}`

Set or clear rate-limit overrides for one rate-limit group in a workspace.

Only the limiter types named in `limits` change: an integer `value` sets
that type's override and `null` clears it. Types not named keep their
current value. A value above the organization's own limit is stored, but
the organization limit still applies, so the lower of the two is
enforced.
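
The following sketch models that rule for a single limiter type. The
`effective_limit` helper and the sample numbers are hypothetical, and the
sketch assumes the organization has a limit configured for the type.

```bash
# Hypothetical helper (not part of the API): print the limit enforced for one
# limiter type. Assumes the organization limit is an integer, not null.
# Arguments: workspace override (integer or "null"), organization limit.
effective_limit() {
  local override="$1" org_limit="$2"
  if [ "$override" = "null" ]; then
    # No override is stored, so the organization limit applies.
    echo "$org_limit"
  elif [ "$override" -lt "$org_limit" ]; then
    # The override is the lower of the two values.
    echo "$override"
  else
    # The override is stored, but the organization limit still caps it.
    echo "$org_limit"
  fi
}

effective_limit 500 1000    # prints 500
effective_limit 5000 1000   # prints 1000
effective_limit null 1000   # prints 1000
```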

Returns the targeted group's entry with this request applied, in the shape
`GET /v1/organizations/workspaces/{workspace_id}/rate_limits` returns.
Changes take effect within about an hour.

## Path parameters

- `workspace_id: string`

  The ID of the workspace.

- `rate_limit_id: string`

  The `id` of the organization's rate-limit entry to set overrides for.

## Headers

- `"anthropic-version": optional string`

  The version of the Claude API you want to use.

  Read more about [versioning and our version history](https://platform.claude.com/docs/en/api/versioning?sdk=http).

## Body parameters

- `limits: array of WorkspaceRateLimitUpdateValue`

  Limits to set or clear. Unspecified limit types are unchanged.

  minItems: 1, maxItems: 16

  - `type: WorkspaceRateLimitType`

    Rate limiter type. `input_tokens_per_minute` counts every input token, including cache reads. `input_tokens_per_minute_cache_aware` does not count cache reads; on current models, the organization's input-token limit usually has this type. A workspace limit of either type applies alongside the organization's limit, not in place of it. Because cache reads count toward an `input_tokens_per_minute` limit, a workspace limit of that type can reject requests that read mostly from the cache even while the organization's limit still has room.

    - `"fast_itpmca"`

    - `"fast_otpm"`

    - `"input_tokens_per_minute"`

    - `"input_tokens_per_minute_cache_aware"`

    - `"output_tokens_per_minute"`

    - `"requests_per_minute"`

    - `"tokens_per_day"`

    - `"tokens_per_minute"`

    - `"tool_uses_per_second"`

  - `value: number or null`

    New limit value, as an integer. Set to `null` to clear the workspace override and fall back to the organization limit.

    minimum: 0, maximum: 9007199254740991
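
The two input-token limiter types can count the same traffic very differently. This simplified sketch shows the difference; the `counted_input_tokens` helper and the token counts are hypothetical, and the sketch assumes input splits into only cache reads and everything else.

```bash
# Hypothetical helper (not part of the API): print how many input tokens count
# toward a limiter type. Assumes input is either a cache read or "other".
# Arguments: limiter type, tokens not read from cache, tokens read from cache.
counted_input_tokens() {
  local limiter="$1" other="$2" cache_reads="$3"
  case "$limiter" in
    input_tokens_per_minute)
      # Every input token counts, including cache reads.
      echo $((other + cache_reads))
      ;;
    input_tokens_per_minute_cache_aware)
      # Cache reads are excluded.
      echo "$other"
      ;;
    *)
      echo "not an input-token limiter type: $limiter" >&2
      return 1
      ;;
  esac
}

counted_input_tokens input_tokens_per_minute 2000 48000              # prints 50000
counted_input_tokens input_tokens_per_minute_cache_aware 2000 48000  # prints 2000
```

With these sample numbers, a workspace `input_tokens_per_minute` limit of 40,000 would be exceeded, while a cache-aware organization limit would count only 2,000 tokens.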

## Returns

- `WorkspaceRateLimit object`

  - `type: "workspace_rate_limit"`

    Object type. Always `workspace_rate_limit` for workspace rate-limit entries.

    default: workspace_rate_limit

  - `group: OrganizationRateLimitModelGroup or OrganizationRateLimitBatchGroup or OrganizationRateLimitTokenCountGroup or 3 more`

    The rate-limit group this entry's limits apply to.

    - `OrganizationRateLimitModelGroup object`

      - `type: "model_group"`

        Always `model_group`: a family of models.

        default: model_group

      - `id: string`

        Opaque identifier of the rate-limit group (for example, `rlg_01VPTCmyiu5ZLsWkcxYG2pY8`). It is the same in every organization and never changes, unlike the entry's own identifier, which differs per organization.

      - `display_name: string`

        Human-readable name of the model group (for example, `Claude Sonnet 4.x`). For display only; it may change.

    - `OrganizationRateLimitBatchGroup object`

      - `type: "batch"`

        Always `batch`: the Message Batches API.

        default: batch

      - `id: string`

        Opaque identifier of the rate-limit group (for example, `rlg_01VPTCmyiu5ZLsWkcxYG2pY8`). It is the same in every organization and never changes, unlike the entry's own identifier, which differs per organization.

    - `OrganizationRateLimitTokenCountGroup object`

      - `type: "token_count"`

        Always `token_count`: the Token Count API.

        default: token_count

      - `id: string`

        Opaque identifier of the rate-limit group (for example, `rlg_01VPTCmyiu5ZLsWkcxYG2pY8`). It is the same in every organization and never changes, unlike the entry's own identifier, which differs per organization.

    - `OrganizationRateLimitFilesGroup object`

      - `type: "files"`

        Always `files`: the Files API.

        default: files

      - `id: string`

        Opaque identifier of the rate-limit group (for example, `rlg_01VPTCmyiu5ZLsWkcxYG2pY8`). It is the same in every organization and never changes, unlike the entry's own identifier, which differs per organization.

    - `OrganizationRateLimitSkillsGroup object`

      - `type: "skills"`

        Always `skills`: the Skills API.

        default: skills

      - `id: string`

        Opaque identifier of the rate-limit group (for example, `rlg_01VPTCmyiu5ZLsWkcxYG2pY8`). It is the same in every organization and never changes, unlike the entry's own identifier, which differs per organization.

    - `OrganizationRateLimitWebSearchGroup object`

      - `type: "web_search"`

        Always `web_search`: the Messages API web search tool.

        default: web_search

      - `id: string`

        Opaque identifier of the rate-limit group (for example, `rlg_01VPTCmyiu5ZLsWkcxYG2pY8`). It is the same in every organization and never changes, unlike the entry's own identifier, which differs per organization.

  - `limits: array of WorkspaceRateLimitValue`

    The workspace's limiter values for this group. By default only the limiter types with a workspace-level override are listed. With `include_inherited` set to `true`, the limiter types the workspace inherits from the organization are listed too, each marked by `source`.

    - `type: string`

      The limiter type (for example, `requests_per_minute` or `input_tokens_per_minute_cache_aware`).

    - `org_limit: number or null`

      The organization-level value for the same limiter type, for reference. `null` when the organization has no limit configured for this limiter type.

    - `source: WorkspaceRateLimitWorkspaceSource or WorkspaceRateLimitOrganizationSource`

      Where `value` comes from. `organization` values are listed only when `include_inherited` is `true`, and then `value` equals `org_limit`.

      - `WorkspaceRateLimitWorkspaceSource object`

        - `type: "workspace"`

          Always `workspace`: a workspace-level override is stored.

          default: workspace

      - `WorkspaceRateLimitOrganizationSource object`

        - `type: "organization"`

          Always `organization`: no workspace-level override is stored, so the organization's value applies.

          default: organization

    - `value: number`

      The workspace's value for this limiter type: the workspace-level override when `source.type` is `workspace`, otherwise the organization's value.

  - `models: array of string or null`

    Model names this entry's limits apply to, including aliases. `null` when `group.type` is not `"model_group"`. The list covers the models this workspace has access to, so it can differ between workspaces.

  - `rate_limit_id: string`

    The `id` of the organization's rate-limit entry that this entry applies to.

  - `workspace_id: string`

    The ID of the workspace that this entry applies to.
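
To see inherited limiter types next to the workspace's overrides, you can read the entries back from the list endpoint. This is a minimal sketch: the `list_workspace_rate_limits` function is hypothetical, and it assumes `include_inherited` is a query parameter of the `GET` endpoint and that the endpoint accepts the same headers as this one.

```bash
# Hypothetical wrapper: list a workspace's rate-limit entries, including the
# limiter types inherited from the organization.
# Assumption: include_inherited is passed as a query parameter.
list_workspace_rate_limits() {
  local workspace_id="$1"
  # -G sends a GET request and appends the encoded data to the URL query.
  curl -G "https://api.anthropic.com/v1/organizations/workspaces/$workspace_id/rate_limits" \
      -H 'anthropic-version: 2026-10-21' \
      -H "Authorization: Bearer $ANTHROPIC_API_KEY" \
      --data-urlencode 'include_inherited=true'
}
```

Call it as `list_workspace_rate_limits "$WORKSPACE_ID"`, then check `source.type` on each limit to tell overrides from inherited values.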

## Errors

Like any method, this one can also return the general [HTTP errors](https://platform.claude.com/docs/en/api/errors?sdk=http).

Each code below is the value of `error.details.error_code` in the response body.

- `sandbox_egress_restricted` (HTTP status 403)

  The request came from a Claude sandbox with restricted network access, and such sandboxes are not allowed to make this request. Send it from outside the sandbox, or from a sandbox with unrestricted network access.
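
A script can branch on the error code. In this minimal sketch, the `error_code` helper is hypothetical and the sample body is trimmed to the `error.details.error_code` path, so it is not a complete error response. The `sed` pattern assumes the key and its value appear on the same line.

```bash
# Hypothetical helper: read a response body on stdin and print its error code.
# Assumes "error_code" and its string value appear once, on the same line.
error_code() {
  sed -n 's/.*"error_code"[[:space:]]*:[[:space:]]*"\([^"]*\)".*/\1/p'
}

# Illustrative body, trimmed to the error.details.error_code path.
body='{"error": {"details": {"error_code": "sandbox_egress_restricted"}}}'

if [ "$(printf '%s\n' "$body" | error_code)" = "sandbox_egress_restricted" ]; then
  echo "Send this request from outside the restricted sandbox."
fi
```

If `jq` is available, `jq -r '.error.details.error_code'` parses the JSON properly and is the more robust choice.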

## Example

```bash
# Passing a body with -d makes curl send a POST request.
curl "https://api.anthropic.com/v1/organizations/workspaces/$WORKSPACE_ID/rate_limits/$RATE_LIMIT_ID" \
    -H 'Content-Type: application/json' \
    -H 'anthropic-version: 2026-10-21' \
    -H "Authorization: Bearer $ANTHROPIC_API_KEY" \
    -d '{
          "limits": [
            {
              "type": "fast_itpmca",
              "value": 0
            }
          ]
        }'
```

### Response (200)

```json
{
  "group": {
    "id": "id",
    "display_name": "display_name",
    "type": "model_group"
  },
  "limits": [
    {
      "org_limit": 0,
      "source": {
        "type": "workspace"
      },
      "type": "type",
      "value": 0
    }
  ],
  "models": [
    "string"
  ],
  "rate_limit_id": "rate_limit_id",
  "type": "workspace_rate_limit",
  "workspace_id": "workspace_id"
}
```
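
A single request can set one override and clear another. The sketch below builds the `limits` array from `type=value` pairs; both function names, the pair syntax, and the sample value are hypothetical, and the values are assumed to be integers or `null` because they are not validated.

```bash
# Hypothetical helper: build the request body from type=value pairs.
# Assumes each value is an integer or null; no further validation is done.
build_limits_body() {
  local entries="" pair limiter value
  # The limits array accepts between 1 and 16 items.
  if [ "$#" -lt 1 ] || [ "$#" -gt 16 ]; then
    echo "expected 1 to 16 type=value pairs" >&2
    return 1
  fi
  for pair in "$@"; do
    limiter="${pair%%=*}"
    value="${pair#*=}"
    # Add a comma before every entry except the first.
    entries="$entries${entries:+,}{\"type\":\"$limiter\",\"value\":$value}"
  done
  printf '{"limits":[%s]}\n' "$entries"
}

# Hypothetical wrapper: send the generated body to the update endpoint.
update_workspace_limits() {
  local body
  body="$(build_limits_body "$@")" || return 1
  curl "https://api.anthropic.com/v1/organizations/workspaces/$WORKSPACE_ID/rate_limits/$RATE_LIMIT_ID" \
      -H 'Content-Type: application/json' \
      -H 'anthropic-version: 2026-10-21' \
      -H "Authorization: Bearer $ANTHROPIC_API_KEY" \
      -d "$body"
}

# Preview a body that sets one override and clears another.
build_limits_body requests_per_minute=500 output_tokens_per_minute=null
# prints {"limits":[{"type":"requests_per_minute","value":500},{"type":"output_tokens_per_minute","value":null}]}
```

Passing the same arguments to `update_workspace_limits` sends the request. Limiter types left out of the arguments keep their current value.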

## Example (Claude Platform on AWS)

```bash
# --aws-sigv4 signs the request with the AWS credentials passed to --user.
curl "https://aws-external-anthropic.$AWS_REGION.api.aws/v1/organizations/workspaces/$WORKSPACE_ID/rate_limits/$RATE_LIMIT_ID" \
    -H 'Content-Type: application/json' \
    -H 'anthropic-version: 2026-10-21' \
    --aws-sigv4 "aws:amz:$AWS_REGION:aws-external-anthropic" \
    --user "$AWS_ACCESS_KEY_ID:$AWS_SECRET_ACCESS_KEY" \
    -H "x-amz-security-token: $AWS_SESSION_TOKEN" \
    -H "anthropic-workspace-id: $ANTHROPIC_AWS_WORKSPACE_ID" \
    -d '{
          "limits": [
            {
              "type": "fast_itpmca",
              "value": 0
            }
          ]
        }'
```
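
AWS issues a session token only with temporary credentials. The following sketch sends `AWS_SESSION_TOKEN` in the `x-amz-security-token` header; the `update_limits_aws` function is hypothetical.

```bash
# Hypothetical wrapper: send a JSON body ($1) to the AWS endpoint.
update_limits_aws() {
  curl "https://aws-external-anthropic.$AWS_REGION.api.aws/v1/organizations/workspaces/$WORKSPACE_ID/rate_limits/$RATE_LIMIT_ID" \
      -H 'Content-Type: application/json' \
      -H 'anthropic-version: 2026-10-21' \
      --aws-sigv4 "aws:amz:$AWS_REGION:aws-external-anthropic" \
      --user "$AWS_ACCESS_KEY_ID:$AWS_SECRET_ACCESS_KEY" \
      -H "x-amz-security-token: $AWS_SESSION_TOKEN" \
      -H "anthropic-workspace-id: $ANTHROPIC_AWS_WORKSPACE_ID" \
      -d "$1"
}
```

For example, `update_limits_aws '{"limits": [{"type": "fast_itpmca", "value": null}]}'` clears the `fast_itpmca` override. The `--aws-sigv4` option requires curl 7.75.0 or later.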