---
title: Shares
url: https://platform.claude.com/docs/en/api/organization/plugins/shares
---

# Shares

## List Plugin Shares

**GET** `/v1/organizations/plugins/{plugin_id}/shares`

List the shares the owner of a member-owned Plugin has given, most recently granted
first. A share targets every member of the organization, an RBAC Group, or one member.

Shares are read-only in this API: members give and withdraw them in claude.ai. Every
share listed was given by the Plugin's `owner`. An organization-owned Plugin has
installation settings instead of shares, so this path returns a 404 for such a Plugin.
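
A script that walks over many Plugins may want to treat that 404 as an expected outcome rather than a failure. A minimal sketch, assuming a hypothetical `check_shares` helper and made-up output strings; the URL and headers follow this page's example request:

```bash
# check_shares is a hypothetical helper, not part of the API.
# Usage: check_shares PLUGIN_ID
check_shares() {
  local plugin_id="$1" code
  # Discard the body and keep only the HTTP status code.
  code=$(curl -s -o /dev/null -w '%{http_code}' \
    "https://api.anthropic.com/v1/organizations/plugins/${plugin_id}/shares" \
    -H 'anthropic-version: 2026-10-21' \
    -H "Authorization: Bearer ${ANTHROPIC_API_KEY}")
  case "$code" in
    200) echo "shares listed" ;;
    # Assumption: the ID is valid, so a 404 is read as "organization-owned".
    404) echo "no shares resource" ;;
    *)   echo "unexpected status: ${code}" >&2; return 1 ;;
  esac
}
```

A 404 alone does not prove the Plugin is organization-owned: an `organization_id` the key cannot read also returns a 404.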

**Accepted credentials:** an Admin API key with the `read:plugins` or `read:org_audit` scope, or a Compliance Access Key with the `read:compliance_org_data` scope. The `read:compliance_org_data` scope is accepted only while the Compliance API is enabled.

**Rate limit:** 300 requests per minute for the organization the key was created in (the parent organization, if the key has no organization of its own), shared by all Plugins API `GET` and validation requests.
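
Because the budget is shared, each concurrent client has to leave room for the others. One possible way to pace requests, assuming evenly spaced calls, equally busy workers, and no other Plugins API traffic (`min_delay` and the worker count are hypothetical, and this page does not say how the one-minute window is measured):

```bash
# min_delay is a hypothetical helper, not part of the API.
# Prints the seconds each worker waits between requests so that all workers
# together stay at or below 300 requests per minute.
min_delay() {
  local workers="${1:-1}" limit=300
  # Milliseconds per request per worker, rounded up.
  local ms=$(( (60000 * workers + limit - 1) / limit ))
  printf '%d.%03d\n' $(( ms / 1000 )) $(( ms % 1000 ))
}

min_delay 1   # prints 0.200
min_delay 8   # prints 1.600
```

The result can be passed to `sleep` on systems whose `sleep` accepts fractional seconds, as in `sleep "$(min_delay 8)"`.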

The `anthropic-beta: ce-plugins-2026-09-01` header is accepted but not required; a request that omits it must send the `anthropic-version` header. The Plugins API is available to Claude Enterprise organizations only. It is not available to Claude Platform (Claude Console) organizations or to organizations with HIPAA readiness enabled.
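
The header rule can be sketched as a choice between two request shapes. The `get_shares` helper and its `version`/`beta` modes are hypothetical. Both modes send `anthropic-version`, and the `beta` mode adds the optional beta header:

```bash
# get_shares is a hypothetical helper, not part of the API.
# Usage: get_shares PLUGIN_ID [version|beta]
get_shares() {
  local plugin_id="$1" mode="${2:-version}"
  local headers=(-H 'anthropic-version: 2026-10-21')
  case "$mode" in
    version) ;;
    # The beta header is accepted but not required.
    beta)    headers+=(-H 'anthropic-beta: ce-plugins-2026-09-01') ;;
    *)       echo "unknown mode: ${mode}" >&2; return 2 ;;
  esac
  curl -sS "https://api.anthropic.com/v1/organizations/plugins/${plugin_id}/shares" \
    "${headers[@]}" \
    -H "Authorization: Bearer ${ANTHROPIC_API_KEY}"
}
```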

### Path parameters

- `plugin_id: string`

  ID of the Plugin (prefixed `plugin_`).

### Query parameters

- `limit: optional number`

  Number of items to return per page.

  Defaults to `20`. Ranges from `1` to `100`.

  default: 20, minimum: 1, maximum: 100

- `organization_id: optional string`

  The organization to read, given as its UUID or its `org_`-prefixed ID; a value in neither form returns a 400.

  A `read:org_audit` or `read:compliance_org_data` key created for all of a parent organization's linked organizations may pass a child organization of that parent to read it instead of the organization the key was created in. An organization that is not a child of the key's parent, or where the Plugins API is not available, returns a 404.

  Any other key may pass only its own organization's ID; another organization returns a 404. A key with no organization of its own must always pass `organization_id`.

- `page: optional string`

  Optionally set to the `next_page` token from the previous response.

  maxLength: 2048

- `target_type: optional "organization" or "organization_member" or "rbac_group"`

  Return only shares with this kind of target: `organization` (every member), `rbac_group` (one RBAC Group), or `organization_member` (one member).

  - `"organization"`

  - `"organization_member"`

  - `"rbac_group"`

### Headers

- `"anthropic-version": optional string`

  The version of the Claude API you want to use. Required when the request omits the `anthropic-beta: ce-plugins-2026-09-01` header.

  Read more about [versioning and our version history](https://platform.claude.com/docs/en/api/versioning?sdk=http).

### Returns

- `data: array of PluginShare`

  - `type: "plugin_share"`

    Always `plugin_share`.

    default: plugin_share

  - `granted_at: string`

    When the share was given. A share whose role is later changed in claude.ai is re-granted, and `granted_at` becomes the time of that change.

    format: date-time

  - `plugin_id: string`

    The Plugin's ID.

  - `target: PluginShareTarget`

    Who the Plugin is shared with: `organization` (every member), `rbac_group` (one RBAC Group), or `organization_member` (one member).

    - `PluginTargetOrganization object`

      - `type: "organization"`

        Every member of the organization.

        default: organization

    - `PluginTargetRBACGroup object`

      - `type: "rbac_group"`

        An RBAC Group.

        default: rbac_group

      - `rbac_group_id: string`

        The RBAC Group's ID.

    - `PluginTargetOrganizationMember object`

      - `type: "organization_member"`

        One member of the organization.

        default: organization_member

      - `user_id: string`

        The member's User ID.

- `next_page: string or null`

  Token to provide as `page` in the subsequent request to retrieve the next page of data.
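
To read every share, feed each `next_page` token back as `page`. A minimal sketch, assuming a hypothetical `fetch_all_shares` helper, that a `null` `next_page` marks the last page, and that tokens contain no double quotes:

```bash
# fetch_all_shares is a hypothetical helper, not part of the API.
# Prints the raw JSON body of each page in order.
fetch_all_shares() {
  local plugin_id="$1" page="" body
  local args
  while :; do
    args=(--data-urlencode 'limit=100')
    if [[ -n "$page" ]]; then
      args+=(--data-urlencode "page=${page}")
    fi
    # --fail makes curl exit non-zero on HTTP errors such as 400 or 404.
    body=$(curl -sS --fail -G \
      "https://api.anthropic.com/v1/organizations/plugins/${plugin_id}/shares" \
      "${args[@]}" \
      -H 'anthropic-version: 2026-10-21' \
      -H "Authorization: Bearer ${ANTHROPIC_API_KEY}") || return 1
    printf '%s\n' "$body"
    # Matches only a quoted token, so a null next_page yields an empty string.
    page=$(printf '%s\n' "$body" | sed -n 's/.*"next_page": *"\([^"]*\)".*/\1/p')
    # Assumption: no token means this was the last page.
    [[ -n "$page" ]] || break
  done
}
```

The `sed` expression keeps the sketch free of extra dependencies; where `jq` is available, `jq -r '.next_page // empty'` parses the JSON properly. Using the maximum `limit` keeps the number of requests counted against the rate limit low.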

### Example

```bash
curl "https://api.anthropic.com/v1/organizations/plugins/$PLUGIN_ID/shares" \
    -H 'anthropic-version: 2026-10-21' \
    -H "Authorization: Bearer $ANTHROPIC_API_KEY"
```

#### Response (200)

```json
{
  "data": [
    {
      "granted_at": "2026-03-14T09:26:53.589793Z",
      "plugin_id": "plugin_01JyHfbRkZvD1gW7oTqXc3Ne",
      "target": {
        "type": "organization"
      },
      "type": "plugin_share"
    }
  ],
  "next_page": "page_MjAyNi0wOS0xNlQxNDowNTowOVo"
}
```

## Domain types

### Plugin Share

- `PluginShare object`

  One share the owner of a member-owned Plugin has given. Shares are
  read-only in this API and have no ID of their own. The Plugin's `owner` is
  the member who gave the share.

  - `type: "plugin_share"`

    Always `plugin_share`.

    default: plugin_share

  - `granted_at: string`

    When the share was given. A share whose role is later changed in claude.ai is re-granted, and `granted_at` becomes the time of that change.

    format: date-time

  - `plugin_id: string`

    The Plugin's ID.

  - `target: PluginShareTarget`

    Who the Plugin is shared with: `organization` (every member), `rbac_group` (one RBAC Group), or `organization_member` (one member).

    - `PluginTargetOrganization object`

      - `type: "organization"`

        Every member of the organization.

        default: organization

    - `PluginTargetRBACGroup object`

      - `type: "rbac_group"`

        An RBAC Group.

        default: rbac_group

      - `rbac_group_id: string`

        The RBAC Group's ID.

    - `PluginTargetOrganizationMember object`

      - `type: "organization_member"`

        One member of the organization.

        default: organization_member

      - `user_id: string`

        The member's User ID.