---
title: Skills
url: https://platform.claude.com/docs/en/api/organization/analytics/skills
---

# Skills

## Get Skill Usage

**GET** `/v1/organizations/analytics/skills`

Get per-skill usage for a given day or date range, with cursor-based pagination.

Returns skill usage metrics for the organization, sorted by skill name by default.
Use `group_by[]` to break usage out per member, per RBAC group, or per
product surface, and `filter[]` to scope results; the parameter
descriptions list the supported dimensions. Available to organizations
on a Claude Enterprise plan. Requires an API key with the
`read:analytics` scope.
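
As a minimal sketch of combining `group_by[]` with `filter[]`, the request below breaks one skill's usage out per member, limited to Claude Code or Cowork. The function name `skill_usage_by_user` and its arguments are hypothetical; the URL, headers, and parameter names come from this page.

```bash
# Hypothetical helper: skill_usage_by_user <YYYY-MM-DD> <skill-name>
# Expects ANTHROPIC_API_KEY to hold a key with the read:analytics scope.
skill_usage_by_user() {
  # -G moves the --data-urlencode pairs into the query string of a GET request;
  # -g stops curl from treating [] as a URL glob pattern.
  # The two product filters are ORed; the skill_name filter is ANDed with them.
  curl -sS -g -G https://api.anthropic.com/v1/organizations/analytics/skills \
    -H 'anthropic-version: 2026-10-21' \
    -H "Authorization: Bearer $ANTHROPIC_API_KEY" \
    --data-urlencode "date=$1" \
    --data-urlencode 'group_by[]=user_id' \
    --data-urlencode 'filter[]=product:claude_code' \
    --data-urlencode 'filter[]=product:cowork' \
    --data-urlencode "filter[]=skill_name:$2"
}
```

For example, `skill_usage_by_user 2026-03-02 my-skill` (with `my-skill` as a placeholder name) should return rows that each carry a `user_id` field.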

### Query parameters

- `date: optional string`

  The day to get skill usage for, as a UTC date in YYYY-MM-DD format. Must be no earlier than 2026-01-01. Data is typically available with a 1-day lag (varies by query; the error for a too-recent date names the latest available day) and may be revised by a few percent over the following days.

  format: date

- `ending_date: optional string`

  End of the date range (exclusive), as a UTC date in YYYY-MM-DD format. Only valid with `starting_date`, and at most 366 days after it. Data is typically available with a 1-day lag (varies by query; the error for a too-recent date names the latest available day), so this can be at most today. When omitted, it defaults to today; that default is resolved once, when the first page is served, and reused for the rest of the pagination sequence.

  format: date

- `"filter[]": optional array of string`

  Filters as `dimension:value`, e.g. `filter[]=rbac_group_id:{id}`. Repeat the parameter to combine filters: values within one dimension are ORed, and different dimensions are ANDed. An unsupported dimension returns 400. At most 100 entries.

  Supported dimensions on this endpoint and their value forms:

  - `product`: one of `chat_cowork_unified`, `chat`, `claude_code`, `cowork`, or `office_agent`. `chat_cowork_unified` is accepted only where Chat and Cowork unified is available.

  - `rbac_group_id`: the tagged id (`rbac_group_...`, as emitted in responses and by the spend-limits API) or a bare group UUID. Matches users who held the group at any point during each covered UTC day (time-of-usage attribution).

  - `share_status`: one of `organization`, `private`, or `public`.

  - `skill_name`: matches case-insensitively.

  - `user_id`: a tagged user id (`user_...`), as emitted in responses.

  maxItems: 100

- `"group_by[]": optional array of AnalyticsSkillGroupBy`

  Dimensions to break results out by (e.g. `group_by[]=user_id`). Supported on this endpoint: `product`, `rbac_group_id`, `user_id`. An unsupported dimension returns 400. At most 100 entries.

  Grouped rows carry the requested dimension values as additional fields and paginate like ungrouped responses via `next_page`. `rbac_group_id` attributes a user to every group they held at any point during each covered UTC day, so grouped rows are not an exclusive partition and can sum above org-level totals.

  maxItems: 100

  - `"product"`

  - `"rbac_group_id"`

  - `"user_id"`

- `limit: optional number`

  Number of results per page (1-1000, default 100).

  minimum: 1, maximum: 1000

- `order: optional AnalyticsOrder`

  Sort direction: `asc` or `desc`. Applies to `order_by`, or to the endpoint's default sort field (`skill_name`) when `order_by` is omitted. Defaults to `asc` for the default sort field and to `desc` when `order_by` names a metric (a top-N ranking).

  - `"asc"`

  - `"desc"`

- `order_by: optional string`

  Sort field. Supported on this endpoint: `skill_name`, `attributed_list_price`, `distinct_user_count`, `estimated_overage_spend`, `invocation_count`. An unsupported value returns 400. The default is `skill_name`. Sending it, or `order` without `order_by`, returns 400 if the request also has `group_by[]` or a filter on `product`, `rbac_group_id`, or `user_id`.

- `page: optional string`

  Opaque cursor from a previous response's `next_page` field.

- `starting_date: optional string`

  Start of a date range (inclusive), as a UTC date in YYYY-MM-DD format. Must be no earlier than 2026-01-01. Use either `date` or `starting_date`, not both.

  Enables rollup mode: one row per entity, aggregated over the whole range. Addable counters are summed across days. A distinct count is never summed where summing could double-count; instead, its range value is recomputed exactly over the window, approximate (typical error under 2%), or null. The creation-event counts are the exception: their per-day values cannot overlap, so their range value is a per-day sum that is itself exact. Each field's own description says which case applies.

  Data is typically available with a 1-day lag (varies by query; the error for a too-recent date names the latest available day) and may be revised by a few percent over the following days.

  format: date
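
The limits on `starting_date` and `ending_date` can be checked locally before sending a request. This is a minimal sketch: the helpers `to_days` and `check_window` are hypothetical. It cannot predict the data lag, which only the API reports.

```bash
# Hypothetical helper: convert YYYY-MM-DD to a day number (only differences matter).
to_days() {
  local y="${1%%-*}" rest="${1#*-}" m d
  m="${rest%-*}"; d="${rest#*-}"
  m="${m#0}"; d="${d#0}"                   # drop leading zeros so 08/09 are not read as octal
  if [ "$m" -le 2 ]; then y=$((y - 1)); fi # count years from March so Feb 29 falls last
  m=$(((m + 9) % 12))
  echo $((365 * y + y / 4 - y / 100 + y / 400 + (153 * m + 2) / 5 + d - 1))
}

# Hypothetical helper: check_window <starting_date> <ending_date> [today]
# Prints the number of days covered, or fails with a message on stderr.
check_window() {
  local start end today
  start=$(to_days "$1")
  end=$(to_days "$2")
  today=$(to_days "${3:-$(date -u +%Y-%m-%d)}")
  if [ "$start" -lt "$(to_days 2026-01-01)" ]; then
    echo "starting_date is before 2026-01-01" >&2; return 1
  elif [ "$end" -gt "$today" ]; then
    echo "ending_date is after today" >&2; return 1
  elif [ $((end - start)) -gt 366 ]; then
    echo "window is longer than 366 days" >&2; return 1
  fi
  echo $((end - start))                    # ending_date is exclusive
}

check_window 2026-02-01 2026-03-01 2026-03-10   # prints 28 (all of February 2026)
```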
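
The restriction on combining sorting by `skill_name` with grouping or scoping filters can be sketched as a client-side check. The helper `sort_allowed` is hypothetical and covers only that one rule; it assumes each parameter is passed as an unencoded `name=value` argument.

```bash
# Hypothetical helper: succeeds unless the parameters combine order_by=skill_name,
# or order without order_by, with group_by[] or with a filter on product,
# rbac_group_id, or user_id.
sort_allowed() {
  local by_name=0 has_order=0 has_order_by=0 scoped=0 p
  for p in "$@"; do
    case "$p" in
      order_by=skill_name) by_name=1; has_order_by=1 ;;
      order_by=*) has_order_by=1 ;;
      order=*) has_order=1 ;;
      'group_by[]='*) scoped=1 ;;
      'filter[]=product:'* | 'filter[]=rbac_group_id:'* | 'filter[]=user_id:'*) scoped=1 ;;
    esac
  done
  if [ "$has_order" -eq 1 ] && [ "$has_order_by" -eq 0 ]; then by_name=1; fi
  [ "$by_name" -eq 0 ] || [ "$scoped" -eq 0 ]
}

# share_status is not one of the restricted filters, so this prints "ok".
sort_allowed order_by=skill_name 'filter[]=share_status:public' && echo "ok"

# order alone applies to the default sort field, skill_name, so this prints "expect 400".
sort_allowed order=desc 'group_by[]=user_id' || echo "expect 400"
```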

### Headers

- `"anthropic-version": optional string`

  The version of the Claude API you want to use.

  Read more about versioning and our version history [here](https://platform.claude.com/docs/en/api/versioning?sdk=http).

### Returns

- `data: array of AnalyticsSkillActivity`

  - `attributed_list_price: string or null`

    List-price (rate-card) value of the member requests attributed to this skill, as a decimal string in the minor unit of `currency` (cents for USD), from Claude Code, Cowork, and Office Agent request-level attribution. This is the value of requests that involved the skill, not the skill's incremental cost. Unlike `estimated_overage_spend`, it reflects usage value regardless of how the usage was funded (seat-covered usage counts), but it is undiscounted and does not tie to billed spend or the organization's spend reporting.

    claude.ai chat usage carries no request-level attribution and contributes nothing, so ungrouped rows cover only the Claude Code, Cowork, and Office Agent share. The field is null on `chat` product rows, on ungrouped rows when no attributable usage exists, and under the same conditions as `estimated_overage_spend`: when spend reporting is not enabled for this organization, or on `office_agent` product cuts dated before 2026-06-18 (the Office Agent attribution data-start). "0" means attributable usage existed but none was attributed to this skill.

    Addable across days: date-range rollup mode returns the window's sum. On `group_by[]` and `filter[]` shapes, both this field and `estimated_overage_spend` can total below the ungrouped value for the same skill over the same date or range, because spend attributed to a member–skill pair with no counted usage on that day is excluded from those cuts.

  - `chat_metrics: AnalyticsSkillChatMetrics`

    Claude.ai activity metrics for a single skill on a given day.

    - `distinct_conversation_skill_used_count: number or null`

      Number of distinct conversations in which the skill was used. A skill counts as used only when it is explicitly activated: the model (or the user, via the skill's slash command) invokes it, and its instructions are read into context as part of that activation. Skills that are merely installed or listed as available, or whose content reaches the context without an activation (preloaded, hook-injected, or read as a plain file), are not counted. Approximate (typical error <2%) in date-range mode. Null on aggregated rows where a distinct count cannot be computed.

  - `claude_code_metrics: AnalyticsSkillClaudeCodeMetrics`

    Claude Code activity metrics for a single skill on a given day.

    - `distinct_session_skill_used_count: number or null`

      Number of distinct Claude Code sessions in which the skill was used. A skill counts as used only when it is explicitly activated: the model (or the user, via the skill's slash command) invokes it, and its instructions are read into context as part of that activation. Skills that are merely installed or listed as available, or whose content reaches the context without an activation (preloaded, hook-injected, or read as a plain file), are not counted. Approximate (typical error <2%) in date-range mode. Null on aggregated rows where a distinct count cannot be computed.

  - `cowork_metrics: AnalyticsSkillCoworkMetrics`

    Cowork activity metrics for a single skill on a given day.

    - `distinct_session_skill_used_count: number or null`

      Number of distinct Cowork sessions in which the skill was used. A skill counts as used only when it is explicitly activated: the model (or the user, via the skill's slash command) invokes it, and its instructions are read into context as part of that activation. Skills that are merely installed or listed as available, or whose content reaches the context without an activation (preloaded, hook-injected, or read as a plain file), are not counted. Approximate (typical error <2%) in date-range mode. Null on aggregated rows where a distinct count cannot be computed.

  - `currency: string or null`

    Currency for this row's monetary fields (`estimated_overage_spend` and `attributed_list_price`), as an uppercase ISO-4217 code. Always "USD" when either amount is populated; null whenever both amounts are null.

  - `distinct_user_count: number`

    Number of distinct users who used the skill on the requested day. In date-range mode, it is recomputed as an exact distinct count over the requested window, never a sum of per-day values. A skill counts as used only when it is explicitly activated: the model (or the user, via the skill's slash command) invokes it, and its instructions are read into context as part of that activation. Skills that are merely installed or listed as available, or whose content reaches the context without an activation (preloaded, hook-injected, or read as a plain file), are not counted.

  - `enable_count: number or null`

    Number of distinct accounts that enabled this skill on the requested day (claude.ai only; the skill analog of plugin `install_count`). Null when enable reporting is not enabled for this organization. Because the count is org-wide and would be misleading on per-cut rows, it is also null when the request scopes to `user_id`, `rbac_group_id`, or `product` via `group_by[]` or `filter[]`. This is a distinct count, not an event count: summing across days double-counts members who enable the skill on more than one day, so it is null in date-range rollup mode (`starting_date`/`ending_date`) as well.

  - `estimated_overage_spend: string or null`

    Estimated overage spend attributed to this skill, as a decimal string in the minor unit of `currency` (cents for USD; "1250" is $12.50, and fractional cents are possible). Each member's daily post-discount, pre-credit metered overage spend is allocated across the skills the member used. The cost basis is the same as in the organization's spend reporting and the Cost & Usage API, so per-skill figures are directly comparable. Spend with no skill attribution, including any member-day without skill invocations, is not represented, so skill rows sum to at most those totals.

    Overage only: usage covered by included seat allowances bills nothing and allocates $0 here; see `attributed_list_price` for the funding-independent usage-value companion. Claude Code, Cowork, and Office Agent spend use request-level skill attribution; claude.ai chat spend is approximated proportionally to skill-invoking messages. This is an estimate, not a billing number, and it is the cost of the requests or messages that involved the skill, not the skill's incremental cost (the same request would still have cost something without the skill active).

    "0" means no overage spend was attributed. Null when spend reporting is not enabled for this organization, or on `office_agent` product cuts dated before 2026-06-18 (the Office Agent attribution data-start).

    Addable across days: date-range rollup mode (`starting_date`/`ending_date`) returns the window's sum. With `group_by[]=user_id`, each row carries the user's own attributed spend. On `group_by[]` and `filter[]` shapes, both this field and `attributed_list_price` can total below the ungrouped value for the same skill over the same date or range, because spend attributed to a member–skill pair with no counted usage on that day is excluded from those cuts.

  - `invocation_count: number or null`

    Total number of times this skill was invoked on the requested day (the skill analog of plugin `invocation_count`). Unlike `distinct_user_count`, which counts users, this counts uses. A skill counts as used only when it is explicitly activated: the model (or the user, via the skill's slash command) invokes it, and its instructions are read into context as part of that activation. Skills that are merely installed or listed as available, or whose content reaches the context without an activation (preloaded, hook-injected, or read as a plain file), are not counted. Null when invocation reporting is not enabled for this organization. Addable across days: sum over a date range for total uses in the window, or use date-range rollup mode (`starting_date`/`ending_date`), which returns this sum directly.

  - `office_metrics: AnalyticsSkillOfficeMetrics`

    Office Agent activity metrics for a single skill on a given day, broken out by Office product.

    - `excel: AnalyticsSkillOfficeProductMetrics`

      Office Agent activity metrics for a single skill on a given day within one Office product.

      - `distinct_session_skill_used_count: number or null`

        Number of distinct Office Agent sessions in which the skill was used. A skill counts as used only when it is explicitly activated: the model (or the user, via the skill's slash command) invokes it, and its instructions are read into context as part of that activation. Skills that are merely installed or listed as available, or whose content reaches the context without an activation (preloaded, hook-injected, or read as a plain file), are not counted. Approximate (typical error <2%) in date-range mode. Null on aggregated rows where a distinct count cannot be computed.

    - `outlook: AnalyticsSkillOfficeProductMetrics`

      Office Agent activity metrics for a single skill on a given day within one Office product.

    - `powerpoint: AnalyticsSkillOfficeProductMetrics`

      Office Agent activity metrics for a single skill on a given day within one Office product.

    - `word: AnalyticsSkillOfficeProductMetrics`

      Office Agent activity metrics for a single skill on a given day within one Office product.

  - `plugin_id: string or null`

    ID of the plugin that the skill came from, as the Plugins API returns it. Null if that isn't known, and for Anthropic's plugins.

  - `share_status: "organization" or "private" or "public" or null`

    Skill share status (claude.ai only): one of `private`, `organization`, or `public`. Null for skills used only in Claude Code or Office (no per-skill share-status concept) and when share-status reporting is not yet available for the organization. Filterable via `filter[]=share_status:{value}`.

    - `"organization"`

    - `"private"`

    - `"public"`

  - `skill_display_name: string or null`

    Human-readable display name for rows whose `skill_name` is an opaque skill id (user and organization skill types and plugin-delivered skills, whose user-defined names are generally withheld from usage reports). Names resolve for organization-shared skills and for skills delivered by the organization's own plugins (its plugin marketplaces and its library); plugin skill names are shown without their `plugin:` prefix. The literal `unknown` bucket row gets a fixed "Unknown skill" label.

    For a member's own skill (private or personal-plugin), the field is null unless the skill's owner used it from Claude Code or Cowork in the requested period, in which case it shows the name that client reported at the time. Apart from that, the names of members' own skills are not disclosed to analytics-key holders.

    Also null for Anthropic-provided plugin skills (not resolved), for an organization skill or plugin whose name can no longer be found (for example, one since deleted), when `skill_name` is already a display name, or when display-name resolution is not enabled for this organization.

  - `skill_name: string`

    Name of the skill. May be an opaque skill id; see `skill_display_name`.

  - `chat_cowork_unified_metrics: optional AnalyticsSkillChatCoworkUnifiedMetrics or null`

    Skill use recorded while members had Chat and Cowork unified (Cowork's features inside claude.ai chat) turned on, split into chat conversations and Cowork sessions. A count is null in date-range mode where it cannot be computed. Omitted from the response where Chat and Cowork unified is not available.

    - `chat: AnalyticsSkillChatCoworkUnifiedChatMetrics`

      A skill's use in chat conversations recorded while members had
      Chat and Cowork unified turned on.

      - `distinct_conversation_skill_used_count: number or null`

        Same measure as `chat_metrics.distinct_conversation_skill_used_count`, for activity recorded while members had Chat and Cowork unified turned on. Approximate (typical error <2%) in date-range mode. Null on aggregated rows where a distinct count cannot be computed.

    - `sessions: AnalyticsSkillChatCoworkUnifiedSessionsMetrics`

      A skill's use in Cowork sessions recorded while members had Chat
      and Cowork unified turned on.

      - `distinct_session_skill_used_count: number or null`

        Same measure as `cowork_metrics.distinct_session_skill_used_count`, for activity recorded while members had Chat and Cowork unified turned on. Approximate (typical error <2%) in date-range mode. Null on aggregated rows where a distinct count cannot be computed.

  - `product: optional string or null`

    Product that produced this row's activity: one of `chat`, `claude_code`, `cowork`, `office_agent`, or `chat_cowork_unified` (Chat and Cowork unified). Present only when the request grouped by `product`. These are the canonical Cost & Usage product names; an `office_agent` row's per-surface breakdown is in its `office_metrics`.

    On other endpoints the set differs: on `/plugins` only `cowork`, `claude_code`, and `chat_cowork_unified` occur (the only surfaces with plugin attribution); on `/artifacts` only `chat`, `claude_code`, `cowork`, and `chat_cowork_unified` occur (the surfaces that create artifacts); `/apps/chat/projects` does not support the product dimension (a `product` entry in `group_by[]` or `filter[]` there is rejected).

  - `rbac_group_id: optional string or null`

    Tagged RBAC group identifier (`rbac_group_...`), matching the spend-limits API spelling. Present only when the request grouped by `rbac_group_id`.

  - `rbac_group_name: optional string or null`

    Resolved RBAC group display name, alongside `rbac_group_id` when name resolution is available. Null if the group has been deleted or its name could not be resolved; `rbac_group_id` remains the stable key.

  - `user_id: optional string or null`

    Tagged user identifier (e.g. `user_...`). Present only when the request grouped by `user_id`.

- `next_page: string or null`

  Opaque cursor for the next page, or null if there are no more results. Pass it as the `page` parameter to fetch that page.
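
The monetary fields (`estimated_overage_spend` and `attributed_list_price`) are in minor units, and null carries a different meaning from "0". A minimal display sketch, assuming `currency` is "USD" and that a JSON null has been extracted as the literal text `null`; the helper `format_usd` and the `n/a` label are hypothetical.

```bash
# Hypothetical helper: format_usd <cents-or-null>
format_usd() {
  case "$1" in
    null) echo "n/a" ;;   # not reported; do not treat as zero
    # Cents to dollars, rounded to two decimals (assumes USD; for display only).
    *) LC_ALL=C awk -v cents="$1" 'BEGIN { printf "$%.2f\n", cents / 100 }' ;;
  esac
}

format_usd 1250   # prints $12.50
format_usd 0      # prints $0.00
format_usd null   # prints n/a
```

Because fractional cents are possible, add up the raw values first and round only the final total.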
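
The difference between addable and distinct fields can be seen on a tiny example. The activation log below and the three helper names are hypothetical illustrations, not API output; the sketch only shows why summing daily `distinct_user_count` values overstates the range value while `invocation_count` adds up cleanly.

```bash
# Hypothetical activation log for one skill: <UTC day> <user id>
events='2026-03-01 user_a
2026-03-01 user_a
2026-03-01 user_b
2026-03-02 user_a'

# Addable: every activation counts once, so daily totals sum to the range total.
total_invocations() { printf '%s\n' "$events" | awk 'END { print NR }'; }

# Sum of per-day distinct users: user_a is counted on both days.
summed_daily_users() { printf '%s\n' "$events" | awk '!seen[$1, $2]++ { n++ } END { print n }'; }

# Distinct users over the whole window: each user is counted once.
window_users() { printf '%s\n' "$events" | awk '!seen[$2]++ { n++ } END { print n }'; }

total_invocations    # prints 4
summed_daily_users   # prints 3
window_users         # prints 2
```

For a multi-day user count, request rollup mode instead of adding up single-day responses.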

### Example

```bash
curl https://api.anthropic.com/v1/organizations/analytics/skills \
    -H 'anthropic-version: 2026-10-21' \
    -H "Authorization: Bearer $ANTHROPIC_API_KEY"
```
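
A top-N ranking over a date range might look like the following sketch. The function name `top_skills` and its arguments are hypothetical; the parameters are the ones documented on this page.

```bash
# Hypothetical helper: top_skills <starting_date> <ending_date> <n>
top_skills() {
  # order is omitted because it defaults to desc when order_by names a metric.
  # No group_by[] or product/rbac_group_id/user_id filter: those conflict with order_by.
  curl -sS -G https://api.anthropic.com/v1/organizations/analytics/skills \
    -H 'anthropic-version: 2026-10-21' \
    -H "Authorization: Bearer $ANTHROPIC_API_KEY" \
    --data-urlencode "starting_date=$1" \
    --data-urlencode "ending_date=$2" \
    --data-urlencode 'order_by=distinct_user_count' \
    --data-urlencode "limit=$3"
}
```

Since `ending_date` is exclusive, `top_skills 2026-02-01 2026-03-01 10` covers all of February 2026.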

#### Response (200)

```json
{
  "data": [
    {
      "attributed_list_price": "attributed_list_price",
      "chat_metrics": {
        "distinct_conversation_skill_used_count": 0
      },
      "claude_code_metrics": {
        "distinct_session_skill_used_count": 0
      },
      "cowork_metrics": {
        "distinct_session_skill_used_count": 0
      },
      "currency": "currency",
      "distinct_user_count": 0,
      "enable_count": 0,
      "estimated_overage_spend": "estimated_overage_spend",
      "invocation_count": 0,
      "office_metrics": {
        "excel": {
          "distinct_session_skill_used_count": 0
        },
        "outlook": {
          "distinct_session_skill_used_count": 0
        },
        "powerpoint": {
          "distinct_session_skill_used_count": 0
        },
        "word": {
          "distinct_session_skill_used_count": 0
        }
      },
      "plugin_id": "plugin_id",
      "share_status": "organization",
      "skill_display_name": "skill_display_name",
      "skill_name": "skill_name",
      "chat_cowork_unified_metrics": {
        "chat": {
          "distinct_conversation_skill_used_count": 0
        },
        "sessions": {
          "distinct_session_skill_used_count": 0
        }
      },
      "product": "product",
      "rbac_group_id": "rbac_group_id",
      "rbac_group_name": "rbac_group_name",
      "user_id": "user_id"
    }
  ],
  "next_page": "next_page"
}
```
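
To collect every page, feed `next_page` back as `page` until it is null. This is a minimal sketch: the function name `fetch_all_skills` is hypothetical, and it assumes the other parameters should be resent unchanged on each page and that the cursor contains no escaped characters.

```bash
# Hypothetical helper: fetch_all_skills <YYYY-MM-DD>; prints one JSON body per page.
fetch_all_skills() {
  local day="$1" cursor="" body
  while :; do
    # Assumption: repeat the same query parameters on every page.
    set -- --data-urlencode "date=$day" --data-urlencode 'limit=1000'
    if [ -n "$cursor" ]; then
      set -- "$@" --data-urlencode "page=$cursor"
    fi
    # --fail makes HTTP errors such as 400 return a non-zero exit status.
    body=$(curl -sS --fail -G https://api.anthropic.com/v1/organizations/analytics/skills \
      -H 'anthropic-version: 2026-10-21' \
      -H "Authorization: Bearer $ANTHROPIC_API_KEY" \
      "$@") || return 1
    printf '%s\n' "$body"
    # A null next_page does not match the quoted pattern, so cursor becomes empty.
    cursor=$(printf '%s\n' "$body" | sed -n 's/.*"next_page": *"\([^"]*\)".*/\1/p')
    [ -n "$cursor" ] || break
  done
}
```

The `sed` expression keeps the sketch dependency-free; a real JSON parser such as `jq` is the more robust choice where it is available.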