---
title: Spend Limits
url: https://platform.claude.com/docs/en/api/organization/spend_limits
---

# Spend Limits

## Domain types

### Spend Limit

- `SpendLimit object`

  A configured spend limit: a cap on metered spend for one scope and period.

  - `type: "spend_limit"`

    Object type. Always `spend_limit`.

    default: spend_limit

  - `id: string`

    Unique tagged ID of the spend limit (`spl_...`).

  - `amount: string or null`

    Limit amount as a non-negative integer decimal string in the minor unit of `currency` (cents for USD): `"50000"` is $500.00. `null` means no numeric cap is configured at this scope; check the effective report (`GET /v1/organizations/spend_limits/effective`) to see whether a limit applies.

  - `auto_raise: SpendLimitAutoRaise or null`

    Read-only. The automatic raise on this limit, or `null` if it has none. Only a Claude Enterprise member's per-user limit can have one. The raise is set when the member's spend-limit increase request is approved automatically, and Anthropic reverts the limit some time after the raise's `expires_at`.

    Setting the limit to a different amount before the revert, through this API or in claude.ai, ends the raise permanently: this field becomes `null` and the limit is not reverted, even if a later write sets the raised amount again. Setting the same amount leaves the raise in place, and the limit still reverts. An automatic approval in a later period can start a new raise on the same limit.

    - `expires_at: string`

      RFC 3339 datetime at which the raise expires: the start of the limit's next period. The limit keeps the raised amount until Anthropic reverts it some time later, so this can be in the past.

      format: date-time

    - `reverts_to: SpendLimitAutoRaiseRevertsTo`

      What the revert does: restore the member's earlier per-user amount, or remove this limit so an inherited one applies again.

      - `SpendLimitAutoRaiseRevertsToAmount object`

        The member had a per-user limit before the raise. The revert restores
        this amount.

        - `type: "amount"`

          Always `amount` for this variant.

          default: amount

        - `amount: string`

          The per-user limit the member had before the raise, as a non-negative integer decimal string in the minor unit of the limit's `currency`.

      - `SpendLimitAutoRaiseRevertsToInherited object`

        The member had no per-user limit for this period before the raise. The
        revert removes this limit, and any inherited limit applies again.

        - `type: "inherited"`

          Always `inherited` for this variant.

          default: inherited

    - `spend_limit_increase_request_id: string`

      Tagged ID (`slir_...`) of the spend-limit increase request whose automatic approval set this limit.

  - `created_at: string`

    RFC 3339 datetime at which the spend limit was created.

    format: date-time

  - `currency: string`

    ISO 4217 code of the organization's billing currency; the unit for `amount`.

  - `is_enabled: boolean`

    Read-only. On the `organization` limit, `false` when extra usage is switched off for the organization; `amount` is kept and applies again when extra usage is switched back on. Always `true` for other limits.

  - `period: SpendLimitPeriod`

    Length of the window the limit resets over. `amount` caps spend within each period.

    - `"daily"`

    - `"monthly"`

    - `"weekly"`

  - `scope: SpendLimitUserScope or SpendLimitSeatTierScope or SpendLimitRBACGroupScope or 4 more`

    What the limit applies to. A tagged union on `type`; each variant carries the identifier for its scope.

    - `SpendLimitUserScope object`

      Scope selecting a single member of the organization.

      - `type: "user"`

        Scope type. Always `user` for this scope.

        default: user

      - `user_id: string`

        Tagged ID of the member the spend limit applies to.

    - `SpendLimitSeatTierScope object`

      - `type: "seat_tier"`

        default: seat_tier

      - `seat_tier: string`

    - `SpendLimitRBACGroupScope object`

      - `type: "rbac_group"`

        default: rbac_group

      - `rbac_group_id: string`

    - `SpendLimitOrganizationServiceScope object`

      - `type: "organization_service"`

        default: organization_service

      - `service: string`

    - `SpendLimitOrganizationScope object`

      - `type: "organization"`

        default: organization

    - `SpendLimitWorkspaceScope object`

      Scope selecting one workspace of a Claude Console organization.

      - `type: "workspace"`

        Scope type. Always `workspace` for this scope.

        default: workspace

      - `workspace_id: string`

        Tagged ID of the workspace the spend limit applies to.

    - `SpendLimitUsageTierScope object`

      Scope of the monthly spend cap Anthropic sets for a Claude Console
      organization from its usage tier, or a higher cap Anthropic granted the
      organization. Read-only; its `created_at` and `updated_at` are the
      organization's creation time, so `amount` can change while `updated_at` stays
      the same.

      - `type: "usage_tier"`

        Scope type. Always `usage_tier` for this scope.

        default: usage_tier

  - `updated_at: string`

    RFC 3339 datetime at which the spend limit was last modified.

    format: date-time
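
Because `amount` is a string in minor units and can be `null`, it needs converting before display. The following is a minimal sketch, not part of any SDK: `describe_limit` and its `exponent` parameter are hypothetical, and it assumes the caller supplies the currency's number of decimal places (2 for USD).

```python
from decimal import Decimal


def describe_limit(limit: dict, exponent: int = 2) -> str:
    """Hypothetical helper: render a SpendLimit object for display."""
    if limit["amount"] is None:
        # No numeric cap here; a limit at another scope may still apply.
        text = "no cap at this scope"
    else:
        # Assumption: `exponent` matches the currency's minor unit (2 for USD).
        major = Decimal(limit["amount"]).scaleb(-exponent)
        text = f"{major:.{exponent}f} {limit['currency']} {limit['period']}"
    if not limit["is_enabled"]:
        # Only the organization limit can be disabled; its amount is retained.
        text += " (extra usage off)"
    return text


example = {"amount": "50000", "currency": "USD", "period": "monthly", "is_enabled": True}
print(describe_limit(example))  # 500.00 USD monthly
```

`Decimal` keeps the conversion exact, which a binary float does not guarantee for currency values.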

### Spend Limit Auto Raise

- `SpendLimitAutoRaise object`

  An automatic raise on a per-user limit, set when a member's spend-limit
  increase request was approved automatically. Anthropic reverts the limit
  some time after `expires_at`, unless it is set to a different amount
  first.

  - `expires_at: string`

    RFC 3339 datetime at which the raise expires: the start of the limit's next period. The limit keeps the raised amount until Anthropic reverts it some time later, so this can be in the past.

    format: date-time

  - `reverts_to: SpendLimitAutoRaiseRevertsTo`

    What the revert does: restore the member's earlier per-user amount, or remove this limit so an inherited one applies again.

    - `SpendLimitAutoRaiseRevertsToAmount object`

      The member had a per-user limit before the raise. The revert restores
      this amount.

      - `type: "amount"`

        Always `amount` for this variant.

        default: amount

      - `amount: string`

        The per-user limit the member had before the raise, as a non-negative integer decimal string in the minor unit of the limit's `currency`.

    - `SpendLimitAutoRaiseRevertsToInherited object`

      The member had no per-user limit for this period before the raise. The
      revert removes this limit, and any inherited limit applies again.

      - `type: "inherited"`

        Always `inherited` for this variant.

        default: inherited

  - `spend_limit_increase_request_id: string`

    Tagged ID (`slir_...`) of the spend-limit increase request whose automatic approval set this limit.
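
A raise whose `expires_at` has passed can still be in effect, and only a write with a different amount cancels the revert. This sketch models those two rules on the client side. The function names and state labels are hypothetical, and amounts are compared as integers.

```python
from datetime import datetime, timezone
from typing import Optional


def raise_state(auto_raise: Optional[dict], now: datetime) -> str:
    """Hypothetical helper: classify a limit's `auto_raise` at time `now`."""
    if auto_raise is None:
        return "none"
    # Replace "Z" so fromisoformat also accepts the value before Python 3.11.
    expires_at = datetime.fromisoformat(auto_raise["expires_at"].replace("Z", "+00:00"))
    # Past expiry, the raised amount stays until Anthropic reverts it.
    return "active" if now < expires_at else "awaiting_revert"


def write_ends_raise(limit: dict, new_amount: str) -> bool:
    """Hypothetical helper: True if writing `new_amount` would cancel the revert."""
    # Amounts are integer decimal strings, so compare them as integers.
    return limit["auto_raise"] is not None and int(new_amount) != int(limit["amount"])


sample_raise = {"expires_at": "2019-12-27T18:11:19.117Z"}
print(raise_state(sample_raise, datetime(2020, 1, 1, tzinfo=timezone.utc)))  # awaiting_revert
```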

### Spend Limit Auto Raise Reverts To

- `SpendLimitAutoRaiseRevertsTo = SpendLimitAutoRaiseRevertsToAmount or SpendLimitAutoRaiseRevertsToInherited`

  What the revert does: restore the member's earlier per-user amount, or remove this limit so an inherited one applies again.

  - `SpendLimitAutoRaiseRevertsToAmount object`

    The member had a per-user limit before the raise. The revert restores
    this amount.

    - `type: "amount"`

      Always `amount` for this variant.

      default: amount

    - `amount: string`

      The per-user limit the member had before the raise, as a non-negative integer decimal string in the minor unit of the limit's `currency`.

  - `SpendLimitAutoRaiseRevertsToInherited object`

    The member had no per-user limit for this period before the raise. The
    revert removes this limit, and any inherited limit applies again.

    - `type: "inherited"`

      Always `inherited` for this variant.

      default: inherited
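
One way to predict the cap a member falls back to is to branch on `type`. In this sketch, `amount_after_revert` is a hypothetical helper, and `inherited_amount` is an assumed input that the caller obtains separately, since the `inherited` variant carries no amount.

```python
from typing import Optional


def amount_after_revert(reverts_to: dict, inherited_amount: Optional[str]) -> Optional[str]:
    """Hypothetical helper: minor-unit cap expected after the revert (None = no cap)."""
    kind = reverts_to["type"]
    if kind == "amount":
        # The member's earlier per-user amount is restored.
        return reverts_to["amount"]
    if kind == "inherited":
        # The per-user limit is removed. Assumption: the caller knows the
        # inherited amount, or passes None if nothing is inherited.
        return inherited_amount
    raise ValueError(f"unknown reverts_to type: {kind!r}")


print(amount_after_revert({"type": "inherited"}, "20000"))  # 20000
```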

### Spend Limit Auto Raise Reverts To Amount

- `SpendLimitAutoRaiseRevertsToAmount object`

  The member had a per-user limit before the raise. The revert restores
  this amount.

  - `type: "amount"`

    Always `amount` for this variant.

    default: amount

  - `amount: string`

    The per-user limit the member had before the raise, as a non-negative integer decimal string in the minor unit of the limit's `currency`.

### Spend Limit Auto Raise Reverts To Inherited

- `SpendLimitAutoRaiseRevertsToInherited object`

  The member had no per-user limit for this period before the raise. The
  revert removes this limit, and any inherited limit applies again.

  - `type: "inherited"`

    Always `inherited` for this variant.

    default: inherited

### Spend Limit Organization Scope

- `SpendLimitOrganizationScope object`

  - `type: "organization"`

    default: organization

### Spend Limit Organization Service Scope

- `SpendLimitOrganizationServiceScope object`

  - `type: "organization_service"`

    default: organization_service

  - `service: string`

### Spend Limit Period

- `SpendLimitPeriod = "daily" or "monthly" or "weekly"`

  - `"daily"`

  - `"monthly"`

  - `"weekly"`

### Spend Limit RBAC Group Scope

- `SpendLimitRBACGroupScope object`

  - `type: "rbac_group"`

    default: rbac_group

  - `rbac_group_id: string`

### Spend Limit Scoped API Key Actor

- `SpendLimitScopedAPIKeyActor object`

  A scoped Admin API key acting on behalf of the organization.

  - `type: "scoped_api_key_actor"`

    default: scoped_api_key_actor

  - `scoped_api_key_id: string`

### Spend Limit Seat Tier Scope

- `SpendLimitSeatTierScope object`

  - `type: "seat_tier"`

    default: seat_tier

  - `seat_tier: string`

### Spend Limit Usage Tier Scope

- `SpendLimitUsageTierScope object`

  Scope of the monthly spend cap Anthropic sets for a Claude Console
  organization from its usage tier, or a higher cap Anthropic granted the
  organization. Read-only; its `created_at` and `updated_at` are the
  organization's creation time, so `amount` can change while `updated_at` stays
  the same.

  - `type: "usage_tier"`

    Scope type. Always `usage_tier` for this scope.

    default: usage_tier

### Spend Limit User Actor

- `SpendLimitUserActor object`

  A user within the organization. `name` and `email_address` are
  null when the underlying account is unavailable or has been deleted;
  `deleted` is true only for deleted accounts.

  - `type: "user_actor"`

    Actor type. Always `user_actor`.

    default: user_actor

  - `deleted: boolean`

    True only when the underlying account has been deleted.

    default: false

  - `email_address: string or null`

    The user's email address. Null when the account is unavailable or has been deleted.

  - `name: string or null`

    The user's current display name. Null when the account is unavailable, has been deleted, or has no name set.

  - `user_id: string`

    Tagged ID of the user.
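
Since `name` and `email_address` can both be null, display code needs a fallback. A minimal sketch covering both actor types follows; `actor_label`, its fallback order, and the sample ID are illustrative choices, not behavior the API defines.

```python
def actor_label(actor: dict) -> str:
    """Hypothetical helper: a human-readable label for either actor variant."""
    if actor["type"] == "scoped_api_key_actor":
        return f"API key {actor['scoped_api_key_id']}"
    # Assumption: prefer the name, then the email, then the non-null user ID.
    label = actor["name"] or actor["email_address"] or actor["user_id"]
    return f"{label} (deleted)" if actor["deleted"] else label


deleted_user = {
    "type": "user_actor",
    "deleted": True,
    "name": None,
    "email_address": None,
    "user_id": "user_example",  # hypothetical ID
}
print(actor_label(deleted_user))  # user_example (deleted)
```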

### Spend Limit User Scope

- `SpendLimitUserScope object`

  Scope selecting a single member of the organization.

  - `type: "user"`

    Scope type. Always `user` for this scope.

    default: user

  - `user_id: string`

    Tagged ID of the member the spend limit applies to.

### Spend Limit Workspace Scope

- `SpendLimitWorkspaceScope object`

  Scope selecting one workspace of a Claude Console organization.

  - `type: "workspace"`

    Scope type. Always `workspace` for this scope.

    default: workspace

  - `workspace_id: string`

    Tagged ID of the workspace the spend limit applies to.
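
The scope objects form a tagged union on `type`, and each variant stores its identifier under a different field. This sketch maps each variant to that field; the field names come from the schemas above, while `scope_key` and the sample ID are hypothetical.

```python
from typing import Optional, Tuple

# Identifier field per scope type; None for scopes that carry no identifier.
SCOPE_ID_FIELD = {
    "user": "user_id",
    "seat_tier": "seat_tier",
    "rbac_group": "rbac_group_id",
    "organization_service": "service",
    "organization": None,
    "workspace": "workspace_id",
    "usage_tier": None,
}


def scope_key(scope: dict) -> Tuple[str, Optional[str]]:
    """Hypothetical helper: a hashable (type, identifier) key for a scope."""
    field = SCOPE_ID_FIELD[scope["type"]]  # raises KeyError for an unlisted type
    return scope["type"], (scope[field] if field else None)


# "user_example" is a hypothetical ID.
print(scope_key({"type": "user", "user_id": "user_example"}))  # ('user', 'user_example')
```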

### Spend Summary

- `SpendSummary object`

  Per-member effective-limit report row (`GET /v1/organizations/spend_limits/effective`).

  - `actor: SpendLimitUserActor or SpendLimitScopedAPIKeyActor`

    - `SpendLimitUserActor object`

      A user within the organization. `name` and `email_address` are
      null when the underlying account is unavailable or has been deleted;
      `deleted` is true only for deleted accounts.

      - `type: "user_actor"`

        Actor type. Always `user_actor`.

        default: user_actor

      - `deleted: boolean`

        True only when the underlying account has been deleted.

        default: false

      - `email_address: string or null`

        The user's email address. Null when the account is unavailable or has been deleted.

      - `name: string or null`

        The user's current display name. Null when the account is unavailable, has been deleted, or has no name set.

      - `user_id: string`

        Tagged ID of the user.

    - `SpendLimitScopedAPIKeyActor object`

      A scoped Admin API key acting on behalf of the organization.

      - `type: "scoped_api_key_actor"`

        default: scoped_api_key_actor

      - `scoped_api_key_id: string`

  - `amount: string or null`

    Effective limit amount as a non-negative integer decimal string in the minor unit of `currency` (cents for USD). `null` means no limit applies for this row's `period`. Each period resolves independently, so another period may still cap this member.

  - `auto_raise: SpendLimitAutoRaise or null`

    The `auto_raise` of the limit that `spend_limit_id` identifies: `null` unless `source` is the member's own per-user limit (type `user`) and that limit has an automatic raise.

    - `expires_at: string`

      RFC 3339 datetime at which the raise expires: the start of the limit's next period. The limit keeps the raised amount until Anthropic reverts it some time later, so this can be in the past.

      format: date-time

    - `reverts_to: SpendLimitAutoRaiseRevertsTo`

      What the revert does: restore the member's earlier per-user amount, or remove this limit so an inherited one applies again.

      - `SpendLimitAutoRaiseRevertsToAmount object`

        The member had a per-user limit before the raise. The revert restores
        this amount.

        - `type: "amount"`

          Always `amount` for this variant.

          default: amount

        - `amount: string`

          The per-user limit the member had before the raise, as a non-negative integer decimal string in the minor unit of the limit's `currency`.

      - `SpendLimitAutoRaiseRevertsToInherited object`

        The member had no per-user limit for this period before the raise. The
        revert removes this limit, and any inherited limit applies again.

        - `type: "inherited"`

          Always `inherited` for this variant.

          default: inherited

    - `spend_limit_increase_request_id: string`

      Tagged ID (`slir_...`) of the spend-limit increase request whose automatic approval set this limit.

  - `currency: string`

    ISO 4217 code of the organization's billing currency; the unit for `amount` and `period_to_date_spend`.

  - `period: SpendLimitPeriod`

    Period this row's effective limit and spend are reported for.

    - `"daily"`

    - `"monthly"`

    - `"weekly"`

  - `period_to_date_spend: string`

    The member's spend so far in the current period, as a non-negative decimal string in the minor unit of `currency` (cents for USD). May carry fractional minor units up to three decimal places (e.g. `"12050.5"`) because metered usage is not rounded to whole cents. Reads as `"0"` when the spend reading is temporarily unavailable.

  - `scope: SpendLimitUserScope or SpendLimitSeatTierScope or SpendLimitRBACGroupScope or 4 more`

    - `SpendLimitUserScope object`

      Scope selecting a single member of the organization.

      - `type: "user"`

        Scope type. Always `user` for this scope.

        default: user

      - `user_id: string`

        Tagged ID of the member the spend limit applies to.

    - `SpendLimitSeatTierScope object`

      - `type: "seat_tier"`

        default: seat_tier

      - `seat_tier: string`

    - `SpendLimitRBACGroupScope object`

      - `type: "rbac_group"`

        default: rbac_group

      - `rbac_group_id: string`

    - `SpendLimitOrganizationServiceScope object`

      - `type: "organization_service"`

        default: organization_service

      - `service: string`

    - `SpendLimitOrganizationScope object`

      - `type: "organization"`

        default: organization

    - `SpendLimitWorkspaceScope object`

      Scope selecting one workspace of a Claude Console organization.

      - `type: "workspace"`

        Scope type. Always `workspace` for this scope.

        default: workspace

      - `workspace_id: string`

        Tagged ID of the workspace the spend limit applies to.

    - `SpendLimitUsageTierScope object`

      Scope of the monthly spend cap Anthropic sets for a Claude Console
      organization from its usage tier, or a higher cap Anthropic granted the
      organization. Read-only; its `created_at` and `updated_at` are the
      organization's creation time, so `amount` can change while `updated_at` stays
      the same.

      - `type: "usage_tier"`

        Scope type. Always `usage_tier` for this scope.

        default: usage_tier

  - `source: SpendLimitUserScope or SpendLimitSeatTierScope or SpendLimitRBACGroupScope or 4 more`

    The scope the effective limit was inherited from.

    - `SpendLimitUserScope object`

      Scope selecting a single member of the organization.

    - `SpendLimitSeatTierScope object`

    - `SpendLimitRBACGroupScope object`

    - `SpendLimitOrganizationServiceScope object`

    - `SpendLimitOrganizationScope object`

    - `SpendLimitWorkspaceScope object`

      Scope selecting one workspace of a Claude Console organization.

    - `SpendLimitUsageTierScope object`

      Scope of the monthly spend cap Anthropic sets for a Claude Console
      organization from its usage tier, or a higher cap Anthropic granted the
      organization. Read-only; its `created_at` and `updated_at` are the
      organization's creation time, so `amount` can change while `updated_at` stays
      the same.

  - `spend_limit_id: string`
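
`amount` is an integer string while `period_to_date_spend` may be fractional, so headroom is best computed with exact decimals. A minimal sketch, where `remaining_budget` is a hypothetical helper and clamping at zero is an assumed display choice:

```python
from decimal import Decimal
from typing import Optional


def remaining_budget(summary: dict) -> Optional[Decimal]:
    """Hypothetical helper: minor units left in this row's period (None = no limit)."""
    if summary["amount"] is None:
        return None
    left = Decimal(summary["amount"]) - Decimal(summary["period_to_date_spend"])
    # Assumption: report zero rather than a negative value if spend passed the cap.
    return max(left, Decimal(0))


row = {"amount": "50000", "period_to_date_spend": "12050.5"}
print(remaining_budget(row))  # 37949.5
```

A spend of `"0"` can mean either no usage or an unavailable reading, so a result equal to the full `amount` should be treated with caution.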

## Spend Limits › Effective

### List Effective Spend Limits

**GET** `/v1/organizations/spend_limits/effective`

List each member's effective spend limit and period-to-date spend.

Returns one row for each (member, period) pair that resolves to a spend
limit, along with the `source` scope the limit was inherited from.
Paginates by member, so a member's periods never split across pages.
Supported for Claude Enterprise organizations only, not for Claude Console
organizations.
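
Because a member's periods never split across pages, each page can be grouped by member on its own. The sketch below shows one way to do that; `group_by_member` and the sample IDs are hypothetical, and the sample rows keep only the fields the function reads.

```python
from collections import defaultdict


def group_by_member(rows: list) -> dict:
    """Hypothetical helper: {actor ID: {period: amount}} for one page of rows."""
    grouped = defaultdict(dict)
    for row in rows:
        actor = row["actor"]
        # The actor is either a user or a scoped API key; use whichever ID exists.
        actor_id = actor.get("user_id") or actor["scoped_api_key_id"]
        grouped[actor_id][row["period"]] = row["amount"]
    return dict(grouped)


page_rows = [  # hypothetical, abbreviated rows
    {"actor": {"user_id": "user_a"}, "period": "daily", "amount": "5000"},
    {"actor": {"user_id": "user_a"}, "period": "monthly", "amount": "50000"},
]
print(group_by_member(page_rows))  # {'user_a': {'daily': '5000', 'monthly': '50000'}}
```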

#### Query parameters

- `limit: optional number`

  Maximum number of members per page. A member's period rows never split across pages, so a page may carry more rows than this. Defaults to `20`.

  default: 20, minimum: 1, maximum: 1000

- `page: optional string`

  Opaque cursor from a previous response's `next_page` field.

- `"period[]": optional array of SpendLimitPeriod`

  Restrict the report to these limit periods. Omit to return a row for every period in which each member resolves to a spend limit.

  maxItems: 3

  - `"daily"`

  - `"monthly"`

  - `"weekly"`

- `"user_ids[]": optional array of string`

  Restrict the report to these members, by tagged user ID (`user_...`). At most 100 entries.

  maxItems: 100
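
The parameters above can be assembled into a request URL as in this sketch. `effective_limits_url` is a hypothetical helper, and it assumes array parameters are sent by repeating the bracketed key once per value.

```python
from typing import Optional, Sequence
from urllib.parse import urlencode

BASE_URL = "https://api.anthropic.com/v1/organizations/spend_limits/effective"


def effective_limits_url(
    periods: Sequence[str] = (),
    user_ids: Sequence[str] = (),
    limit: int = 20,
    page: Optional[str] = None,
) -> str:
    """Hypothetical helper: build the request URL and enforce documented bounds."""
    if not 1 <= limit <= 1000:
        raise ValueError("limit must be between 1 and 1000")
    if len(periods) > 3 or len(user_ids) > 100:
        raise ValueError("at most 3 periods and 100 user IDs")
    params = [("limit", limit)]
    # Assumption: arrays are encoded as repeated keys, e.g. period[]=a&period[]=b.
    params += [("period[]", p) for p in periods]
    params += [("user_ids[]", u) for u in user_ids]
    if page is not None:
        params.append(("page", page))
    return f"{BASE_URL}?{urlencode(params)}"


print(effective_limits_url(periods=["daily", "monthly"], limit=100))
```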

#### Headers

- `"anthropic-version": optional string`

  The version of the Claude API you want to use.

  Read more about [versioning and our version history](https://platform.claude.com/docs/en/api/versioning?sdk=http).

#### Returns

- `data: array of SpendSummary`

  - `actor: SpendLimitUserActor or SpendLimitScopedAPIKeyActor`

    - `SpendLimitUserActor object`

      A user within the organization. `name` and `email_address` are
      null when the underlying account is unavailable or has been deleted;
      `deleted` is true only for deleted accounts.

      - `type: "user_actor"`

        Actor type. Always `user_actor`.

        default: user_actor

      - `deleted: boolean`

        True only when the underlying account has been deleted.

        default: false

      - `email_address: string or null`

        The user's email address. Null when the account is unavailable or has been deleted.

      - `name: string or null`

        The user's current display name. Null when the account is unavailable, has been deleted, or has no name set.

      - `user_id: string`

        Tagged ID of the user.

    - `SpendLimitScopedAPIKeyActor object`

      A scoped Admin API key acting on behalf of the organization.

      - `type: "scoped_api_key_actor"`

        default: scoped_api_key_actor

      - `scoped_api_key_id: string`

  - `amount: string or null`

    Effective limit amount as a non-negative integer decimal string in the minor unit of `currency` (cents for USD). `null` means no limit applies for this row's `period`. Each period resolves independently, so another period may still cap this member.

  - `auto_raise: SpendLimitAutoRaise or null`

    The `auto_raise` of the limit that `spend_limit_id` identifies: `null` unless `source` is the member's own per-user limit (type `user`) and that limit has an automatic raise.

    - `expires_at: string`

      RFC 3339 datetime at which the raise expires: the start of the limit's next period. The limit keeps the raised amount until Anthropic reverts it some time later, so this can be in the past.

      format: date-time

    - `reverts_to: SpendLimitAutoRaiseRevertsTo`

      What the revert does: restore the member's earlier per-user amount, or remove this limit so an inherited one applies again.

      - `SpendLimitAutoRaiseRevertsToAmount object`

        The member had a per-user limit before the raise. The revert restores
        this amount.

        - `type: "amount"`

          Always `amount` for this variant.

          default: amount

        - `amount: string`

          The per-user limit the member had before the raise, as a non-negative integer decimal string in the minor unit of the limit's `currency`.

      - `SpendLimitAutoRaiseRevertsToInherited object`

        The member had no per-user limit for this period before the raise. The
        revert removes this limit, and any inherited limit applies again.

        - `type: "inherited"`

          Always `inherited` for this variant.

          default: inherited

    - `spend_limit_increase_request_id: string`

      Tagged ID (`slir_...`) of the spend-limit increase request whose automatic approval set this limit.

  - `currency: string`

    ISO 4217 code of the organization's billing currency; the unit for `amount` and `period_to_date_spend`.

  - `period: SpendLimitPeriod`

    Period this row's effective limit and spend are reported for.

    - `"daily"`

    - `"monthly"`

    - `"weekly"`

  - `period_to_date_spend: string`

    The member's spend so far in the current period, as a non-negative decimal string in the minor unit of `currency` (cents for USD). May carry fractional minor units up to three decimal places (e.g. `"12050.5"`) because metered usage is not rounded to whole cents. Reads as `"0"` when the spend reading is temporarily unavailable.

  - `scope: SpendLimitUserScope or SpendLimitSeatTierScope or SpendLimitRBACGroupScope or 4 more`

    - `SpendLimitUserScope object`

      Scope selecting a single member of the organization.

      - `type: "user"`

        Scope type. Always `user` for this scope.

        default: user

      - `user_id: string`

        Tagged ID of the member the spend limit applies to.

    - `SpendLimitSeatTierScope object`

      - `type: "seat_tier"`

        default: seat_tier

      - `seat_tier: string`

    - `SpendLimitRBACGroupScope object`

      - `type: "rbac_group"`

        default: rbac_group

      - `rbac_group_id: string`

    - `SpendLimitOrganizationServiceScope object`

      - `type: "organization_service"`

        default: organization_service

      - `service: string`

    - `SpendLimitOrganizationScope object`

      - `type: "organization"`

        default: organization

    - `SpendLimitWorkspaceScope object`

      Scope selecting one workspace of a Claude Console organization.

      - `type: "workspace"`

        Scope type. Always `workspace` for this scope.

        default: workspace

      - `workspace_id: string`

        Tagged ID of the workspace the spend limit applies to.

    - `SpendLimitUsageTierScope object`

      Scope of the monthly spend cap Anthropic sets for a Claude Console
      organization from its usage tier, or a higher cap Anthropic granted the
      organization. Read-only; its `created_at` and `updated_at` are the
      organization's creation time, so `amount` can change while `updated_at` stays
      the same.

      - `type: "usage_tier"`

        Scope type. Always `usage_tier` for this scope.

        default: usage_tier

  - `source: SpendLimitUserScope or SpendLimitSeatTierScope or SpendLimitRBACGroupScope or 4 more`

    The scope the effective limit was inherited from.

    - `SpendLimitUserScope object`

      Scope selecting a single member of the organization.

    - `SpendLimitSeatTierScope object`

    - `SpendLimitRBACGroupScope object`

    - `SpendLimitOrganizationServiceScope object`

    - `SpendLimitOrganizationScope object`

    - `SpendLimitWorkspaceScope object`

      Scope selecting one workspace of a Claude Console organization.

    - `SpendLimitUsageTierScope object`

      Scope of the monthly spend cap Anthropic sets for a Claude Console
      organization from its usage tier, or a higher cap Anthropic granted the
      organization. Read-only; its `created_at` and `updated_at` are the
      organization's creation time, so `amount` can change while `updated_at` stays
      the same.

  - `spend_limit_id: string`

- `next_page: string or null`

  Opaque cursor to pass as the `page` query parameter on the next request.

#### Errors

Any method can also return the general [HTTP errors](https://platform.claude.com/docs/en/api/errors?sdk=http).

Each code below is the value of `error.details.error_code` in the response body.

- `organization_type_not_supported` (HTTP status 400)

  The endpoint does not support the organization's type. Each endpoint's description says which organization types it supports.
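
A client can read the code from the parsed error body to tell this case apart from other failures. This is a minimal sketch: `error_code` is a hypothetical helper, and the sample body is abbreviated.

```python
import json
from typing import Optional


def error_code(body: str) -> Optional[str]:
    """Hypothetical helper: return error.details.error_code, or None if absent."""
    error = json.loads(body).get("error") or {}
    details = error.get("details") or {}
    return details.get("error_code")


# Abbreviated sample body containing only the documented path.
sample_body = '{"error": {"details": {"error_code": "organization_type_not_supported"}}}'
if error_code(sample_body) == "organization_type_not_supported":
    print("This report requires a Claude Enterprise organization.")
```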

#### Example

```bash
curl https://api.anthropic.com/v1/organizations/spend_limits/effective \
    -H 'anthropic-version: 2026-10-21' \
    -H "Authorization: Bearer $ANTHROPIC_API_KEY"
```

##### Response (200)

```json
{
  "data": [
    {
      "actor": {
        "deleted": true,
        "email_address": "email_address",
        "name": "name",
        "type": "user_actor",
        "user_id": "user_01WxYzAbCdEfGhJkMnPqRsTu"
      },
      "amount": "50000",
      "auto_raise": {
        "expires_at": "2019-12-27T18:11:19.117Z",
        "reverts_to": {
          "amount": "50000",
          "type": "amount"
        },
        "spend_limit_increase_request_id": "spend_limit_increase_request_id"
      },
      "currency": "USD",
      "period": "daily",
      "period_to_date_spend": "12050.5",
      "scope": {
        "type": "user",
        "user_id": "user_01WxYzAbCdEfGhJkMnPqRsTu"
      },
      "source": {
        "type": "user",
        "user_id": "user_01WxYzAbCdEfGhJkMnPqRsTu"
      },
      "spend_limit_id": "spend_limit_id"
    }
  ],
  "next_page": "next_page"
}
```
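
To read the whole report, pass each response's `next_page` back as `page`. The sketch below reuses the URL and headers from the curl example; `fetch_page` and `iter_rows` are hypothetical names, and it assumes a `null` `next_page` marks the last page. It omits retries and error handling.

```python
import json
import os
from typing import Callable, Iterator, Optional
from urllib.parse import urlencode
from urllib.request import Request, urlopen

URL = "https://api.anthropic.com/v1/organizations/spend_limits/effective"


def fetch_page(page: Optional[str]) -> dict:
    """Hypothetical helper: fetch one page of the effective report."""
    url = f"{URL}?{urlencode({'page': page})}" if page else URL
    request = Request(url, headers={
        "anthropic-version": "2026-10-21",
        "Authorization": f"Bearer {os.environ['ANTHROPIC_API_KEY']}",
    })
    with urlopen(request) as response:
        return json.load(response)


def iter_rows(fetch: Callable[[Optional[str]], dict] = fetch_page) -> Iterator[dict]:
    """Hypothetical helper: yield every SpendSummary row across all pages."""
    page = None
    while True:
        body = fetch(page)
        yield from body["data"]
        page = body["next_page"]
        if page is None:  # Assumption: null means there are no more pages.
            return
```

Calling `list(iter_rows())` collects every row. Accepting `fetch` as a parameter lets the loop run against canned responses without a network call.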

## Spend Limits › Increase Requests

### List Spend Limit Increase Requests

**GET** `/v1/organizations/spend_limit_increase_requests`

List spend limit increase requests, most recent first.

Pending requests include a live `spend_summary` for the requester.
Requests whose requester is no longer a member are excluded.
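
A triage view might show live spend for pending requests and the outcome for resolved ones. In this sketch, `describe_request` is a hypothetical helper. It assumes each request carries a `status` field matching the `status[]` filter values, and that the limit before an automatic approval equals `amount` minus `increase_amount`.

```python
def describe_request(request: dict) -> str:
    """Hypothetical helper: one-line summary of an increase request (minor units)."""
    resolution = request["resolution"]
    if resolution is None:  # null while the request is pending
        summary = request["spend_summary"]
        if summary is None:
            return "pending"
        cap = summary["amount"] if summary["amount"] is not None else "no limit"
        return f"pending: spent {summary['period_to_date_spend']} of {cap}"
    if resolution["type"] == "auto_approval":
        # Assumption: previous limit = new limit - amount added.
        previous = int(resolution["amount"]) - int(resolution["increase_amount"])
        return f"auto-approved: {previous} to {resolution['amount']}"
    # Assumption: a `status` field says whether a decision approved or denied it.
    return f"{request.get('status', 'resolved')} by decision"


auto = {
    "resolution": {"type": "auto_approval", "amount": "60000",
                   "currency": "USD", "increase_amount": "10000"},
    "spend_summary": None,
}
print(describe_request(auto))  # auto-approved: 50000 to 60000
```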

#### Query parameters

- `"actor_ids[]": optional array of string`

  Filter by requester, as `user_...` tagged IDs.

- `limit: optional number`

  default: 20, minimum: 1, maximum: 1000

- `page: optional string`

  Opaque cursor from a previous response's `next_page`.

- `"status[]": optional array of SpendLimitIncreaseRequestStatus`

  Filter by status. Omit to return all.

  - `"approved"`

  - `"denied"`

  - `"pending"`
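
For example, the filters above can be combined to fetch only pending requests. This is a sketch: `increase_requests_url` is a hypothetical helper, the host is taken from the earlier curl example, and it assumes array parameters are sent as repeated bracketed keys.

```python
from typing import Sequence
from urllib.parse import urlencode

REQUESTS_URL = "https://api.anthropic.com/v1/organizations/spend_limit_increase_requests"
STATUSES = {"approved", "denied", "pending"}


def increase_requests_url(statuses: Sequence[str] = (), actor_ids: Sequence[str] = ()) -> str:
    """Hypothetical helper: build a filtered list URL; no filters returns all requests."""
    unknown = set(statuses) - STATUSES
    if unknown:
        raise ValueError(f"unknown status values: {sorted(unknown)}")
    # Assumption: doseq=True repeats each key per value, which the API accepts.
    query = urlencode({"status[]": list(statuses), "actor_ids[]": list(actor_ids)}, doseq=True)
    return f"{REQUESTS_URL}?{query}" if query else REQUESTS_URL


print(increase_requests_url(statuses=["pending"]))
```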

#### Headers

- `"anthropic-version": optional string`

  The version of the Claude API you want to use.

  Read more about [versioning and our version history](https://platform.claude.com/docs/en/api/versioning?sdk=http).

#### Returns

- `data: array of SpendLimitIncreaseRequest`

  - `type: "spend_limit_increase_request"`

    default: spend_limit_increase_request

  - `id: string`

  - `actor: SpendLimitIncreaseRequestActor`

    Who submitted the increase request.

    - `SpendLimitUserActor object`

      A user within the organization. `name` and `email_address` are
      null when the underlying account is unavailable or has been deleted;
      `deleted` is true only for deleted accounts.

      - `type: "user_actor"`

        Actor type. Always `user_actor`.

        default: user_actor

      - `deleted: boolean`

        True only when the underlying account has been deleted.

        default: false

      - `email_address: string or null`

        The user's email address. Null when the account is unavailable or has been deleted.

      - `name: string or null`

        The user's current display name. Null when the account is unavailable, has been deleted, or has no name set.

      - `user_id: string`

        Tagged ID of the user.

    - `SpendLimitScopedAPIKeyActor object`

      A scoped Admin API key acting on behalf of the organization.

      - `type: "scoped_api_key_actor"`

        default: scoped_api_key_actor

      - `scoped_api_key_id: string`

  - `created_at: string`

    format: date-time

  - `period: SpendLimitPeriod`

    - `"daily"`

    - `"monthly"`

    - `"weekly"`

  - `resolution: SpendLimitIncreaseRequestResolution or null`

    How the request was resolved, or `null` while it is pending.

    - `SpendLimitIncreaseRequestDecisionResolution object`

      The request was resolved in some way other than automatic approval: an
      approve or deny call to this API, an admin's action in claude.ai, or an
      action by Anthropic.

      - `type: "decision"`

        Always `decision` for this variant.

        default: decision

    - `SpendLimitIncreaseRequestAutoApprovalResolution object`

      The request was approved automatically under the organization's
      auto-approval setting. The member's per-user limit for the request's
      `period` was raised by a fixed amount for the rest of that period. While
      the raise is in place, that limit's `auto_raise` field says when it
      expires.

      - `type: "auto_approval"`

        Always `auto_approval` for this variant.

        default: auto_approval

      - `amount: string`

        The per-user limit the approval set, as a non-negative integer decimal string in the minor unit of `currency`.

      - `currency: string`

        ISO 4217 code of the currency of `amount` and `increase_amount`.

      - `increase_amount: string`

        The amount the approval added to the limit that stopped the member, as a non-negative integer decimal string in the minor unit of `currency`.

  - `resolved_at: string or null`

    format: date-time

  - `resolved_by: SpendLimitIncreaseRequestResolvedBy or null`

    Who approved or denied the increase request.

    - `SpendLimitUserActor object`

      A user within the organization. `name` and `email_address` are
      null when the underlying account is unavailable or has been deleted;
      `deleted` is true only for deleted accounts.

    - `SpendLimitScopedAPIKeyActor object`

      A scoped Admin API key acting on behalf of the organization.

  - `spend_summary: SpendSummary or null`

    Per-member effective-limit report row (`GET /v1/organizations/spend_limits/effective`). Pending requests include a live row for the requester.

    - `actor: SpendLimitUserActor or SpendLimitScopedAPIKeyActor`

      - `SpendLimitUserActor object`

        A user within the organization. `name` and `email_address` are
        null when the underlying account is unavailable or has been deleted;
        `deleted` is true only for deleted accounts.

      - `SpendLimitScopedAPIKeyActor object`

        A scoped Admin API key acting on behalf of the organization.

    - `amount: string or null`

      Effective limit amount as a non-negative integer decimal string in the minor unit of `currency` (cents for USD). `null` means no limit applies for this row's `period`. Each period resolves independently, so another period may still cap this member.

    - `auto_raise: SpendLimitAutoRaise or null`

      The `auto_raise` of the limit that `spend_limit_id` identifies: `null` unless `source` is the member's own per-user limit (type `user`) and that limit has an automatic raise.

      - `expires_at: string`

        RFC 3339 datetime at which the raise expires: the start of the limit's next period. The limit keeps the raised amount until Anthropic reverts it some time later, so this can be in the past.

        format: date-time

      - `reverts_to: SpendLimitAutoRaiseRevertsTo`

        What the revert does: restore the member's earlier per-user amount, or remove this limit so an inherited one applies again.

        - `SpendLimitAutoRaiseRevertsToAmount object`

          The member had a per-user limit before the raise. The revert restores
          this amount.

          - `type: "amount"`

            Always `amount` for this variant.

            default: amount

          - `amount: string`

            The per-user limit the member had before the raise, as a non-negative integer decimal string in the minor unit of the limit's `currency`.

        - `SpendLimitAutoRaiseRevertsToInherited object`

          The member had no per-user limit for this period before the raise. The
          revert removes this limit, and any inherited limit applies again.

          - `type: "inherited"`

            Always `inherited` for this variant.

            default: inherited

      - `spend_limit_increase_request_id: string`

        Tagged ID (`slir_...`) of the spend-limit increase request whose automatic approval set this limit.

    - `currency: string`

      ISO 4217 code of the organization's billing currency; the unit for `amount` and `period_to_date_spend`.

    - `period: SpendLimitPeriod`

      Period this row's effective limit and spend are reported for.

    - `period_to_date_spend: string`

      The member's spend so far in the current period, as a non-negative decimal string in the minor unit of `currency` (cents for USD). Metered usage is not rounded to whole cents, so the value may carry fractional minor units up to three decimal places (e.g. `"12050.5"`). Reads as `"0"` when the spend reading is temporarily unavailable.

    - `scope: SpendLimitUserScope or SpendLimitSeatTierScope or SpendLimitRBACGroupScope or 4 more`

      - `SpendLimitUserScope object`

        Scope selecting a single member of the organization.

        - `type: "user"`

          Scope type. Always `user` for this scope.

          default: user

        - `user_id: string`

          Tagged ID of the member the spend limit applies to.

      - `SpendLimitSeatTierScope object`

        - `type: "seat_tier"`

          default: seat_tier

        - `seat_tier: string`

      - `SpendLimitRBACGroupScope object`

        - `type: "rbac_group"`

          default: rbac_group

        - `rbac_group_id: string`

      - `SpendLimitOrganizationServiceScope object`

        - `type: "organization_service"`

          default: organization_service

        - `service: string`

      - `SpendLimitOrganizationScope object`

        - `type: "organization"`

          default: organization

      - `SpendLimitWorkspaceScope object`

        Scope selecting one workspace of a Claude Console organization.

        - `type: "workspace"`

          Scope type. Always `workspace` for this scope.

          default: workspace

        - `workspace_id: string`

          Tagged ID of the workspace the spend limit applies to.

      - `SpendLimitUsageTierScope object`

        Scope of the monthly spend cap Anthropic sets for a Claude Console
        organization from its usage tier, or a higher cap Anthropic granted the
        organization. Read-only. The limit's `created_at` and `updated_at` are the
        organization's creation time, so `amount` can change while `updated_at` stays
        the same.

        - `type: "usage_tier"`

          Scope type. Always `usage_tier` for this scope.

          default: usage_tier

    - `source: SpendLimitUserScope or SpendLimitSeatTierScope or SpendLimitRBACGroupScope or 4 more`

      - `SpendLimitUserScope object`

        Scope selecting a single member of the organization.

      - `SpendLimitSeatTierScope object`

      - `SpendLimitRBACGroupScope object`

      - `SpendLimitOrganizationServiceScope object`

      - `SpendLimitOrganizationScope object`

      - `SpendLimitWorkspaceScope object`

        Scope selecting one workspace of a Claude Console organization.

      - `SpendLimitUsageTierScope object`

        Scope of the monthly spend cap Anthropic sets for a Claude Console
        organization from its usage tier, or a higher cap Anthropic granted the
        organization. Read-only. The limit's `created_at` and `updated_at` are the
        organization's creation time, so `amount` can change while `updated_at` stays
        the same.

    - `spend_limit_id: string`

  - `status: SpendLimitIncreaseRequestStatus`

    - `"approved"`

    - `"denied"`

    - `"pending"`

- `next_page: string or null`
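
A row's `spend_summary.amount` is an integer string or `null`, while `period_to_date_spend` may carry up to three decimal places. A minimal sketch of computing the remaining headroom without floating-point rounding follows. It scales both values to integer thousandths of a minor unit. The helpers `to_milli` and `remaining_minor` are hypothetical, and clamping an overspend to zero is an assumption.

```bash
# Hypothetical helper: convert a minor-unit decimal string (up to three
# decimal places) into an integer count of thousandths.
to_milli() {
  case $1 in
    *.*) whole=${1%%.*}; frac=${1#*.} ;;
    *)   whole=$1; frac= ;;
  esac
  frac=$(printf '%.3s' "${frac}000")  # pad on the right to exactly three digits
  # The leading 1 stops the shell from reading a fraction like 050 as octal.
  echo $(( whole * 1000 + 1$frac - 1000 ))
}

# Hypothetical helper. Arguments: amount (or "null"), period_to_date_spend.
remaining_minor() {
  if [ "$1" = null ]; then
    echo uncapped  # no limit for this period; another period may still apply
    return 0
  fi
  left=$(( $(to_milli "$1") - $(to_milli "$2") ))
  if [ "$left" -lt 0 ]; then left=0; fi  # assumption: clamp overspend to zero
  printf '%d.%03d\n' $(( left / 1000 )) $(( left % 1000 ))
}

remaining_minor 50000 12050.5  # prints 37949.500 (cents, for USD)
```

Because `period_to_date_spend` reads as `"0"` when the reading is unavailable, a result equal to the full `amount` may overstate the real headroom.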

#### Example

```bash
curl https://api.anthropic.com/v1/organizations/spend_limit_increase_requests \
    -H 'anthropic-version: 2026-10-21' \
    -H "Authorization: Bearer $ANTHROPIC_API_KEY"
```

##### Response (200)

```json
{
  "data": [
    {
      "id": "id",
      "actor": {
        "deleted": true,
        "email_address": "email_address",
        "name": "name",
        "type": "user_actor",
        "user_id": "user_01WxYzAbCdEfGhJkMnPqRsTu"
      },
      "created_at": "2019-12-27T18:11:19.117Z",
      "period": "daily",
      "resolution": {
        "type": "decision"
      },
      "resolved_at": "2019-12-27T18:11:19.117Z",
      "resolved_by": {
        "deleted": true,
        "email_address": "email_address",
        "name": "name",
        "type": "user_actor",
        "user_id": "user_01WxYzAbCdEfGhJkMnPqRsTu"
      },
      "spend_summary": {
        "actor": {
          "deleted": true,
          "email_address": "email_address",
          "name": "name",
          "type": "user_actor",
          "user_id": "user_01WxYzAbCdEfGhJkMnPqRsTu"
        },
        "amount": "50000",
        "auto_raise": {
          "expires_at": "2019-12-27T18:11:19.117Z",
          "reverts_to": {
            "amount": "50000",
            "type": "amount"
          },
          "spend_limit_increase_request_id": "spend_limit_increase_request_id"
        },
        "currency": "USD",
        "period": "daily",
        "period_to_date_spend": "12050.5",
        "scope": {
          "type": "user",
          "user_id": "user_01WxYzAbCdEfGhJkMnPqRsTu"
        },
        "source": {
          "type": "user",
          "user_id": "user_01WxYzAbCdEfGhJkMnPqRsTu"
        },
        "spend_limit_id": "spend_limit_id"
      },
      "status": "approved",
      "type": "spend_limit_increase_request"
    }
  ],
  "next_page": "next_page"
}
```
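
The `next_page` value is a string or `null`. One way to read every page is to repeat the call until it is `null`, as in the sketch below. The function `list_all_requests` is hypothetical, and the cursor is sent back in this endpoint's `page` query parameter. The `sed` extraction is a simplification that avoids a JSON parser dependency.

```bash
# Hypothetical helper: print the body of every page, one after another.
list_all_requests() {
  url=https://api.anthropic.com/v1/organizations/spend_limit_increase_requests
  cursor=
  while :; do
    # The cursor is sent back in the "page" query parameter.
    if [ -n "$cursor" ]; then
      set -- -G --data-urlencode "page=$cursor"
    else
      set --
    fi
    body=$(curl -fsS "$@" "$url" \
        -H 'anthropic-version: 2026-10-21' \
        -H "Authorization: Bearer $ANTHROPIC_API_KEY") || return 1
    printf '%s\n' "$body"
    # Matches only a quoted value, so a JSON null leaves the cursor empty.
    cursor=$(printf '%s\n' "$body" |
        sed -n 's/.*"next_page"[[:space:]]*:[[:space:]]*"\([^"]*\)".*/\1/p')
    [ -n "$cursor" ] || break
  done
}
```

For example, `list_all_requests > requests.txt` saves the pages in order. A JSON tool such as `jq` is sturdier than `sed` for production scripts.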

### Get Spend Limit Increase Request

**GET** `/v1/organizations/spend_limit_increase_requests/{spend_limit_increase_request_id}`

Retrieve a spend limit increase request.

While the request is `pending`, the response includes a live `spend_summary`
for the requester, reported for the request's `period`.

#### Path parameters

- `spend_limit_increase_request_id: string`

  ID of the spend limit increase request.

#### Headers

- `"anthropic-version": optional string`

  The version of the Claude API you want to use.

  Read more about [versioning and our version history](https://platform.claude.com/docs/en/api/versioning?sdk=http).

#### Returns

- `SpendLimitIncreaseRequest object`

  - `type: "spend_limit_increase_request"`

    default: spend_limit_increase_request

  - `id: string`

  - `actor: SpendLimitIncreaseRequestActor`

    Who submitted the increase request.

    - `SpendLimitUserActor object`

      A user within the organization. `name` and `email_address` are
      null when the underlying account is unavailable or has been deleted;
      `deleted` is true only for deleted accounts.

      - `type: "user_actor"`

        Actor type. Always `user_actor`.

        default: user_actor

      - `deleted: boolean`

        True only when the underlying account has been deleted.

        default: false

      - `email_address: string or null`

        The user's email address. Null when the account is unavailable or has been deleted.

      - `name: string or null`

        The user's current display name. Null when the account is unavailable, has been deleted, or has no name set.

      - `user_id: string`

        Tagged ID of the user.

    - `SpendLimitScopedAPIKeyActor object`

      A scoped Admin API key acting on behalf of the organization.

      - `type: "scoped_api_key_actor"`

        default: scoped_api_key_actor

      - `scoped_api_key_id: string`

  - `created_at: string`

    format: date-time

  - `period: SpendLimitPeriod`

    - `"daily"`

    - `"monthly"`

    - `"weekly"`

  - `resolution: SpendLimitIncreaseRequestResolution or null`

    How the request was resolved, or `null` while it is pending.

    - `SpendLimitIncreaseRequestDecisionResolution object`

      The request was resolved in some way other than automatic approval: an
      approve or deny call to this API, an admin's action in claude.ai, or an
      action by Anthropic.

      - `type: "decision"`

        Always `decision` for this variant.

        default: decision

    - `SpendLimitIncreaseRequestAutoApprovalResolution object`

      The request was approved automatically under the organization's
      auto-approval setting. The member's per-user limit for the request's
      `period` was raised by a fixed amount for the rest of that period. While
      the raise is in place, that limit's `auto_raise` field says when it
      expires.

      - `type: "auto_approval"`

        Always `auto_approval` for this variant.

        default: auto_approval

      - `amount: string`

        The per-user limit the approval set, as a non-negative integer decimal string in the minor unit of `currency`.

      - `currency: string`

        ISO 4217 code of the currency of `amount` and `increase_amount`.

      - `increase_amount: string`

        The amount the approval added to the limit that blocked the member, as a non-negative integer decimal string in the minor unit of `currency`.

  - `resolved_at: string or null`

    format: date-time

  - `resolved_by: SpendLimitIncreaseRequestResolvedBy or null`

    Who approved or denied the increase request.

    - `SpendLimitUserActor object`

      A user within the organization. `name` and `email_address` are
      null when the underlying account is unavailable or has been deleted;
      `deleted` is true only for deleted accounts.

    - `SpendLimitScopedAPIKeyActor object`

      A scoped Admin API key acting on behalf of the organization.

  - `spend_summary: SpendSummary or null`

    Per-member effective-limit report row (`GET /spend_limits/effective`).

    - `actor: SpendLimitUserActor or SpendLimitScopedAPIKeyActor`

      - `SpendLimitUserActor object`

        A user within the organization. `name` and `email_address` are
        null when the underlying account is unavailable or has been deleted;
        `deleted` is true only for deleted accounts.

      - `SpendLimitScopedAPIKeyActor object`

        A scoped Admin API key acting on behalf of the organization.

    - `amount: string or null`

      Effective limit amount as a non-negative integer decimal string in the minor unit of `currency` (cents for USD). `null` means no limit applies for this row's `period`. Each period resolves independently, so another period may still cap this member.

    - `auto_raise: SpendLimitAutoRaise or null`

      The `auto_raise` of the limit that `spend_limit_id` identifies: `null` unless `source` is the member's own per-user limit (type `user`) and that limit has an automatic raise.

      - `expires_at: string`

        RFC 3339 datetime at which the raise expires: the start of the limit's next period. The limit keeps the raised amount until Anthropic reverts it some time later, so this can be in the past.

        format: date-time

      - `reverts_to: SpendLimitAutoRaiseRevertsTo`

        What the revert does: restore the member's earlier per-user amount, or remove this limit so an inherited one applies again.

        - `SpendLimitAutoRaiseRevertsToAmount object`

          The member had a per-user limit before the raise. The revert restores
          this amount.

          - `type: "amount"`

            Always `amount` for this variant.

            default: amount

          - `amount: string`

            The per-user limit the member had before the raise, as a non-negative integer decimal string in the minor unit of the limit's `currency`.

        - `SpendLimitAutoRaiseRevertsToInherited object`

          The member had no per-user limit for this period before the raise. The
          revert removes this limit, and any inherited limit applies again.

          - `type: "inherited"`

            Always `inherited` for this variant.

            default: inherited

      - `spend_limit_increase_request_id: string`

        Tagged ID (`slir_...`) of the spend-limit increase request whose automatic approval set this limit.

    - `currency: string`

      ISO 4217 code of the organization's billing currency; the unit for `amount` and `period_to_date_spend`.

    - `period: SpendLimitPeriod`

      Period this row's effective limit and spend are reported for.

    - `period_to_date_spend: string`

      The member's spend so far in the current period, as a non-negative decimal string in the minor unit of `currency` (cents for USD). Metered usage is not rounded to whole cents, so the value may carry fractional minor units up to three decimal places (e.g. `"12050.5"`). Reads as `"0"` when the spend reading is temporarily unavailable.

    - `scope: SpendLimitUserScope or SpendLimitSeatTierScope or SpendLimitRBACGroupScope or 4 more`

      - `SpendLimitUserScope object`

        Scope selecting a single member of the organization.

        - `type: "user"`

          Scope type. Always `user` for this scope.

          default: user

        - `user_id: string`

          Tagged ID of the member the spend limit applies to.

      - `SpendLimitSeatTierScope object`

        - `type: "seat_tier"`

          default: seat_tier

        - `seat_tier: string`

      - `SpendLimitRBACGroupScope object`

        - `type: "rbac_group"`

          default: rbac_group

        - `rbac_group_id: string`

      - `SpendLimitOrganizationServiceScope object`

        - `type: "organization_service"`

          default: organization_service

        - `service: string`

      - `SpendLimitOrganizationScope object`

        - `type: "organization"`

          default: organization

      - `SpendLimitWorkspaceScope object`

        Scope selecting one workspace of a Claude Console organization.

        - `type: "workspace"`

          Scope type. Always `workspace` for this scope.

          default: workspace

        - `workspace_id: string`

          Tagged ID of the workspace the spend limit applies to.

      - `SpendLimitUsageTierScope object`

        Scope of the monthly spend cap Anthropic sets for a Claude Console
        organization from its usage tier, or a higher cap Anthropic granted the
        organization. Read-only. The limit's `created_at` and `updated_at` are the
        organization's creation time, so `amount` can change while `updated_at` stays
        the same.

        - `type: "usage_tier"`

          Scope type. Always `usage_tier` for this scope.

          default: usage_tier

    - `source: SpendLimitUserScope or SpendLimitSeatTierScope or SpendLimitRBACGroupScope or 4 more`

      - `SpendLimitUserScope object`

        Scope selecting a single member of the organization.

      - `SpendLimitSeatTierScope object`

      - `SpendLimitRBACGroupScope object`

      - `SpendLimitOrganizationServiceScope object`

      - `SpendLimitOrganizationScope object`

      - `SpendLimitWorkspaceScope object`

        Scope selecting one workspace of a Claude Console organization.

      - `SpendLimitUsageTierScope object`

        Scope of the monthly spend cap Anthropic sets for a Claude Console
        organization from its usage tier, or a higher cap Anthropic granted the
        organization. Read-only. The limit's `created_at` and `updated_at` are the
        organization's creation time, so `amount` can change while `updated_at` stays
        the same.

    - `spend_limit_id: string`

  - `status: SpendLimitIncreaseRequestStatus`

    - `"approved"`

    - `"denied"`

    - `"pending"`
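
The `resolution` field is `null`, a `decision`, or an `auto_approval`. A minimal sketch of branching on it follows. For an automatic approval, it infers the limit that blocked the member as `amount` minus `increase_amount`. The function `describe_resolution`, its output wording, and the sample amounts are hypothetical.

```bash
# Hypothetical helper. Arguments: resolution type ("null" when absent), then
# amount, increase_amount, and currency for the auto_approval variant.
describe_resolution() {
  case $1 in
    null)
      echo "pending" ;;
    decision)
      # This variant covers approvals and denials; status tells them apart.
      echo "decision: check status" ;;
    auto_approval)
      # Both amounts are integer strings in minor units, so subtraction is exact.
      echo "auto-approved: $(( $2 - $3 )) to $2 (minor units of $4)" ;;
    *)
      echo "unknown resolution type: $1" >&2
      return 1 ;;
  esac
}

# Hypothetical values.
describe_resolution auto_approval 75000 25000 USD
# prints: auto-approved: 50000 to 75000 (minor units of USD)
```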

#### Example

```bash
curl "https://api.anthropic.com/v1/organizations/spend_limit_increase_requests/$SPEND_LIMIT_INCREASE_REQUEST_ID" \
    -H 'anthropic-version: 2026-10-21' \
    -H "Authorization: Bearer $ANTHROPIC_API_KEY"
```

##### Response (200)

```json
{
  "id": "id",
  "actor": {
    "deleted": true,
    "email_address": "email_address",
    "name": "name",
    "type": "user_actor",
    "user_id": "user_01WxYzAbCdEfGhJkMnPqRsTu"
  },
  "created_at": "2019-12-27T18:11:19.117Z",
  "period": "daily",
  "resolution": {
    "type": "decision"
  },
  "resolved_at": "2019-12-27T18:11:19.117Z",
  "resolved_by": {
    "deleted": true,
    "email_address": "email_address",
    "name": "name",
    "type": "user_actor",
    "user_id": "user_01WxYzAbCdEfGhJkMnPqRsTu"
  },
  "spend_summary": {
    "actor": {
      "deleted": true,
      "email_address": "email_address",
      "name": "name",
      "type": "user_actor",
      "user_id": "user_01WxYzAbCdEfGhJkMnPqRsTu"
    },
    "amount": "50000",
    "auto_raise": {
      "expires_at": "2019-12-27T18:11:19.117Z",
      "reverts_to": {
        "amount": "50000",
        "type": "amount"
      },
      "spend_limit_increase_request_id": "spend_limit_increase_request_id"
    },
    "currency": "USD",
    "period": "daily",
    "period_to_date_spend": "12050.5",
    "scope": {
      "type": "user",
      "user_id": "user_01WxYzAbCdEfGhJkMnPqRsTu"
    },
    "source": {
      "type": "user",
      "user_id": "user_01WxYzAbCdEfGhJkMnPqRsTu"
    },
    "spend_limit_id": "spend_limit_id"
  },
  "status": "approved",
  "type": "spend_limit_increase_request"
}
```
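
The approve and deny endpoints act on pending requests, so a script may want to read `status` first. The sketch below does that with the same call. The helpers `request_status` and `is_pending` are hypothetical, and the `sed` extraction assumes `status` appears only once in the body, as it does in the sample response.

```bash
# Hypothetical helper: print the status of one increase request.
request_status() {
  body=$(curl -fsS "https://api.anthropic.com/v1/organizations/spend_limit_increase_requests/$1" \
      -H 'anthropic-version: 2026-10-21' \
      -H "Authorization: Bearer $ANTHROPIC_API_KEY") || return 1
  # Assumption: "status" is the only key with that name in the response.
  printf '%s\n' "$body" |
      sed -n 's/.*"status"[[:space:]]*:[[:space:]]*"\([a-z]*\)".*/\1/p'
}

# Hypothetical helper: succeed only when the request is still pending.
is_pending() {
  [ "$(request_status "$1")" = pending ]
}
```

For example, `is_pending "$SPEND_LIMIT_INCREASE_REQUEST_ID" && echo 'awaiting a decision'`. The status can change after the check, so a later approve or deny call should still handle errors.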

### Approve Spend Limit Increase Request

**POST** `/v1/organizations/spend_limit_increase_requests/{spend_limit_increase_request_id}/approve`

Approve a pending spend limit increase request.

Writes a per-user spend limit at `amount` for the requester and
transitions the request to `approved`. `period` defaults to the period
the member was blocked on. Anthropic emails the requester unless
`suppress_notification` is set.

#### Path parameters

- `spend_limit_increase_request_id: string`

  ID of the spend limit increase request.

#### Headers

- `"anthropic-version": optional string`

  The version of the Claude API you want to use.

  Read more about [versioning and our version history](https://platform.claude.com/docs/en/api/versioning?sdk=http).

#### Body parameters

- `amount: string`

  New per-user spend limit as a non-negative integer decimal string in the minor unit of the organization's billing currency (cents for USD): `"50000"` is $500.00.

- `period: optional SpendLimitPeriod or null`

  Period of the new per-user limit. Defaults to the period the member was blocked on.

  - `"daily"`

  - `"monthly"`

  - `"weekly"`

- `suppress_notification: optional boolean`

  When set, Anthropic does not email the requester.
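
A minimal sketch of building this body from a dollar figure, assuming a USD organization (100 cents per dollar). It leaves out `period` and `suppress_notification` unless you ask for them, so the defaults apply. The helpers `usd_to_cents` and `approve_body`, and the `quiet` argument, are hypothetical.

```bash
# Hypothetical helper: convert "500.00" to "50000". Assumption: USD.
usd_to_cents() {
  case $1 in
    *[!0-9.]* | *.*.* | .* | 0[0-9]*) ;;  # malformed: report the error below
    *.[0-9][0-9])
      # The leading 1 stops the shell from reading cents like 08 as octal.
      echo $(( ${1%.*} * 100 + 1${1#*.} - 100 ))
      return 0 ;;
  esac
  echo "expected an amount like 500.00" >&2
  return 1
}

# Hypothetical helper. Arguments: dollars, optional period, optional "quiet".
approve_body() {
  cents=$(usd_to_cents "$1") || return 1
  extra=
  case ${2-} in
    '') ;;  # omit period so the API default applies
    daily | weekly | monthly) extra=", \"period\": \"$2\"" ;;
    *) echo "invalid period: $2" >&2; return 1 ;;
  esac
  if [ "${3-}" = quiet ]; then
    extra="$extra, \"suppress_notification\": true"
  fi
  # amount is sent as a JSON string, not a number.
  printf '{"amount": "%s"%s}\n' "$cents" "$extra"
}

approve_body 500.00 monthly quiet
# prints: {"amount": "50000", "period": "monthly", "suppress_notification": true}
```

The output can be passed to `curl` with `-d "$(approve_body 500.00 monthly)"`.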

#### Returns

- `type: "spend_limit_increase_request"`

  default: spend_limit_increase_request

- `id: string`

- `actor: SpendLimitIncreaseRequestActor`

  Who submitted the increase request.

  - `SpendLimitUserActor object`

    A user within the organization. `name` and `email_address` are
    null when the underlying account is unavailable or has been deleted;
    `deleted` is true only for deleted accounts.

    - `type: "user_actor"`

      Actor type. Always `user_actor`.

      default: user_actor

    - `deleted: boolean`

      True only when the underlying account has been deleted.

      default: false

    - `email_address: string or null`

      The user's email address. Null when the account is unavailable or has been deleted.

    - `name: string or null`

      The user's current display name. Null when the account is unavailable, has been deleted, or has no name set.

    - `user_id: string`

      Tagged ID of the user.

  - `SpendLimitScopedAPIKeyActor object`

    A scoped Admin API key acting on behalf of the organization.

    - `type: "scoped_api_key_actor"`

      default: scoped_api_key_actor

    - `scoped_api_key_id: string`

- `created_at: string`

  format: date-time

- `period: SpendLimitPeriod`

  - `"daily"`

  - `"monthly"`

  - `"weekly"`

- `resolution: SpendLimitIncreaseRequestResolution or null`

  How the request was resolved, or `null` while it is pending.

  - `SpendLimitIncreaseRequestDecisionResolution object`

    The request was resolved in some way other than automatic approval: an
    approve or deny call to this API, an admin's action in claude.ai, or an
    action by Anthropic.

    - `type: "decision"`

      Always `decision` for this variant.

      default: decision

  - `SpendLimitIncreaseRequestAutoApprovalResolution object`

    The request was approved automatically under the organization's
    auto-approval setting. The member's per-user limit for the request's
    `period` was raised by a fixed amount for the rest of that period. While
    the raise is in place, that limit's `auto_raise` field says when it
    expires.

    - `type: "auto_approval"`

      Always `auto_approval` for this variant.

      default: auto_approval

    - `amount: string`

      The per-user limit the approval set, as a non-negative integer decimal string in the minor unit of `currency`.

    - `currency: string`

      ISO 4217 code of the currency of `amount` and `increase_amount`.

    - `increase_amount: string`

      The amount the approval added to the limit that blocked the member, as a non-negative integer decimal string in the minor unit of `currency`.

- `resolved_at: string or null`

  format: date-time

- `resolved_by: SpendLimitIncreaseRequestResolvedBy or null`

  Who approved or denied the increase request.

  - `SpendLimitUserActor object`

    A user within the organization. `name` and `email_address` are
    null when the underlying account is unavailable or has been deleted;
    `deleted` is true only for deleted accounts.

  - `SpendLimitScopedAPIKeyActor object`

    A scoped Admin API key acting on behalf of the organization.

- `spend_limit: SpendLimit or null`

  A configured spend limit: a cap on metered spend for one scope and period.

  - `type: "spend_limit"`

    Object type. Always `spend_limit`.

    default: spend_limit

  - `id: string`

    Unique tagged ID of the spend limit (`spl_...`).

  - `amount: string or null`

    Limit amount as a non-negative integer decimal string in the minor unit of `currency` (cents for USD): `"50000"` is $500.00. `null` means no numeric cap is configured at this scope; see the effective report for whether a limit applies.

  - `auto_raise: SpendLimitAutoRaise or null`

    Read-only. The automatic raise on this limit, or `null` if it has none. Only a Claude Enterprise member's per-user limit can have one. The raise is set when the member's spend-limit increase request is approved automatically, and Anthropic reverts the limit some time after the raise's `expires_at`. Setting the limit to a different amount before the revert, through this API or in claude.ai, ends the raise for good: this field becomes `null` and the limit is not reverted, even if a later write sets the raised amount again. Setting the same amount leaves the raise in place, and the limit still reverts. A later period's automatic approval can start a new raise on the same limit.

    - `expires_at: string`

      RFC 3339 datetime at which the raise expires: the start of the limit's next period. The limit keeps the raised amount until Anthropic reverts it some time later, so this can be in the past.

      format: date-time

    - `reverts_to: SpendLimitAutoRaiseRevertsTo`

      What the revert does: restore the member's earlier per-user amount, or remove this limit so an inherited one applies again.

      - `SpendLimitAutoRaiseRevertsToAmount object`

        The member had a per-user limit before the raise. The revert restores
        this amount.

        - `type: "amount"`

          Always `amount` for this variant.

          default: amount

        - `amount: string`

          The per-user limit the member had before the raise, as a non-negative integer decimal string in the minor unit of the limit's `currency`.

      - `SpendLimitAutoRaiseRevertsToInherited object`

        The member had no per-user limit for this period before the raise. The
        revert removes this limit, and any inherited limit applies again.

        - `type: "inherited"`

          Always `inherited` for this variant.

          default: inherited

    - `spend_limit_increase_request_id: string`

      Tagged ID (`slir_...`) of the spend-limit increase request whose automatic approval set this limit.

  - `created_at: string`

    RFC 3339 datetime at which the spend limit was created.

    format: date-time

  - `currency: string`

    ISO 4217 code of the organization's billing currency; the unit for `amount`.

  - `is_enabled: boolean`

    Read-only. For the `organization` limit, `false` when extra usage is switched off for the organization; `amount` is kept and applies again when extra usage is switched back on. Always `true` for other limits.

  - `period: SpendLimitPeriod`

    Length of the window the limit resets over. `amount` caps spend within each period.

  - `scope: SpendLimitUserScope or SpendLimitSeatTierScope or SpendLimitRBACGroupScope or 4 more`

    What the limit applies to. A tagged union on `type`; each variant carries the identifier for its scope.

    - `SpendLimitUserScope object`

      Scope selecting a single member of the organization.

      - `type: "user"`

        Scope type. Always `user` for this scope.

        default: user

      - `user_id: string`

        Tagged ID of the member the spend limit applies to.

    - `SpendLimitSeatTierScope object`

      - `type: "seat_tier"`

        default: seat_tier

      - `seat_tier: string`

    - `SpendLimitRBACGroupScope object`

      - `type: "rbac_group"`

        default: rbac_group

      - `rbac_group_id: string`

    - `SpendLimitOrganizationServiceScope object`

      - `type: "organization_service"`

        default: organization_service

      - `service: string`

    - `SpendLimitOrganizationScope object`

      - `type: "organization"`

        default: organization

    - `SpendLimitWorkspaceScope object`

      Scope selecting one workspace of a Claude Console organization.

      - `type: "workspace"`

        Scope type. Always `workspace` for this scope.

        default: workspace

      - `workspace_id: string`

        Tagged ID of the workspace the spend limit applies to.

    - `SpendLimitUsageTierScope object`

      Scope of the monthly spend cap Anthropic sets for a Claude Console
      organization from its usage tier, or a higher cap Anthropic granted the
      organization. Read-only. The limit's `created_at` and `updated_at` are the
      organization's creation time, so `amount` can change while `updated_at` stays
      the same.

      - `type: "usage_tier"`

        Scope type. Always `usage_tier` for this scope.

        default: usage_tier

  - `updated_at: string`

    RFC 3339 datetime at which the spend limit was last modified.

    format: date-time

- `spend_summary: SpendSummary or null`

  Per-member effective-limit report row (`GET /spend_limits/effective`).

  - `actor: SpendLimitUserActor or SpendLimitScopedAPIKeyActor`

    - `SpendLimitUserActor object`

      A user within the organization. `name` and `email_address` are
      null when the underlying account is unavailable or has been deleted;
      `deleted` is true only for deleted accounts.

    - `SpendLimitScopedAPIKeyActor object`

      A scoped Admin API key acting on behalf of the organization.

  - `amount: string or null`

    Effective limit amount as a non-negative integer decimal string in the minor unit of `currency` (cents for USD). `null` means no limit applies for this row's `period`. Each period resolves independently, so another period may still cap this member.

  - `auto_raise: SpendLimitAutoRaise or null`

    The `auto_raise` of the limit that `spend_limit_id` identifies: `null` unless `source` is the member's own per-user limit (type `user`) and that limit has an automatic raise.

  - `currency: string`

    ISO 4217 code of the organization's billing currency; the unit for `amount` and `period_to_date_spend`.

  - `period: SpendLimitPeriod`

    Period this row's effective limit and spend are reported for.

  - `period_to_date_spend: string`

    The member's spend so far in the current period, as a non-negative decimal string in the minor unit of `currency` (cents for USD). Metered usage is not rounded to whole cents, so the value may carry fractional minor units up to three decimal places (e.g. `"12050.5"`). Reads as `"0"` when the spend reading is temporarily unavailable.

  - `scope: SpendLimitUserScope or SpendLimitSeatTierScope or SpendLimitRBACGroupScope or 4 more`

    - `SpendLimitUserScope object`

      Scope selecting a single member of the organization.

    - `SpendLimitSeatTierScope object`

    - `SpendLimitRBACGroupScope object`

    - `SpendLimitOrganizationServiceScope object`

    - `SpendLimitOrganizationScope object`

    - `SpendLimitWorkspaceScope object`

      Scope selecting one workspace of a Claude Console organization.

    - `SpendLimitUsageTierScope object`

      Scope of the monthly spend cap Anthropic sets for a Claude Console
      organization from its usage tier, or a higher cap Anthropic granted the
      organization. Read-only. The limit's `created_at` and `updated_at` are the
      organization's creation time, so `amount` can change while `updated_at` stays
      the same.

  - `source: SpendLimitUserScope or SpendLimitSeatTierScope or SpendLimitRBACGroupScope or 4 more`

    - `SpendLimitUserScope object`

      Scope selecting a single member of the organization.

    - `SpendLimitSeatTierScope object`

    - `SpendLimitRBACGroupScope object`

    - `SpendLimitOrganizationServiceScope object`

    - `SpendLimitOrganizationScope object`

    - `SpendLimitWorkspaceScope object`

      Scope selecting one workspace of a Claude Console organization.

    - `SpendLimitUsageTierScope object`

      Scope of the monthly spend cap Anthropic sets for a Claude Console
      organization from its usage tier, or a higher cap Anthropic granted the
      organization. Read-only. The limit's `created_at` and `updated_at` are the
      organization's creation time, so `amount` can change while `updated_at` stays
      the same.

  - `spend_limit_id: string`

- `status: SpendLimitIncreaseRequestStatus`

  - `"approved"`

  - `"denied"`

  - `"pending"`
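
The `spend_limit.auto_raise` rules depend on which amounts are written before the revert. The sketch below models those rules locally to predict what the per-user limit ends up as; it makes no API calls. The function `limit_after_revert`, the `-` placeholder, and the sample amounts are hypothetical.

```bash
# Hypothetical model of the auto_raise rules.
# Arguments: raised amount, reverts_to type, reverts_to amount ("-" if none),
# then each amount written before the revert, in order.
limit_after_revert() {
  current=$1; revert_type=$2; revert_amount=$3
  shift 3
  raise_active=yes
  for written in "$@"; do
    # A different amount ends the raise, and no later write restores it.
    if [ "$written" != "$current" ]; then raise_active=no; fi
    current=$written
  done
  if [ "$raise_active" = no ]; then
    echo "$current"        # no revert: the last written amount stays
  elif [ "$revert_type" = amount ]; then
    echo "$revert_amount"  # the earlier per-user limit is restored
  else
    echo inherited         # the limit is removed; any inherited one applies
  fi
}

# Hypothetical values.
limit_after_revert 75000 amount 50000 75000        # prints 50000
limit_after_revert 75000 amount 50000 80000 75000  # prints 75000
limit_after_revert 75000 inherited -               # prints inherited
```

The second call shows the non-obvious case: the limit is back at the raised amount, but the earlier write of `80000` already ended the raise.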

#### Errors

Any method can also return the general [HTTP errors](https://platform.claude.com/docs/en/api/errors?sdk=http).

Each code below is the value of `error.details.error_code` in the response body.

- `sandbox_egress_restricted` (HTTP status 403)

  The request came from a Claude sandbox with restricted network access, which is not allowed to make this request. Send it from outside the sandbox, or from a sandbox with unrestricted network access.
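
A minimal sketch of telling this error apart from other failures by checking both the HTTP status and `error_code`. The function `approve_request` and its return codes are hypothetical, and the `sed` extraction assumes `error_code` appears only once in the body.

```bash
# Hypothetical helper. Arguments: request ID, JSON body.
# Returns 0 on success, 2 for the sandbox error, 1 for anything else.
approve_request() {
  # -w appends the HTTP status on its own line after the body.
  response=$(curl -sS -w '\n%{http_code}' \
      "https://api.anthropic.com/v1/organizations/spend_limit_increase_requests/$1/approve" \
      -H 'Content-Type: application/json' \
      -H 'anthropic-version: 2026-10-21' \
      -H "Authorization: Bearer $ANTHROPIC_API_KEY" \
      -d "$2") || return 1
  http_status=$(printf '%s\n' "$response" | tail -n 1)
  body=$(printf '%s\n' "$response" | sed '$d')
  if [ "$http_status" = 200 ]; then
    printf '%s\n' "$body"
    return 0
  fi
  # Assumption: "error_code" appears once, under error.details.
  error_code=$(printf '%s\n' "$body" |
      sed -n 's/.*"error_code"[[:space:]]*:[[:space:]]*"\([^"]*\)".*/\1/p')
  if [ "$http_status" = 403 ] && [ "$error_code" = sandbox_egress_restricted ]; then
    echo "send this request from outside the restricted sandbox" >&2
    return 2
  fi
  echo "approve failed with HTTP $http_status: $body" >&2
  return 1
}
```

The separate return code lets a caller skip retries for this error, since the same sandbox would be refused again.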

#### Example

```bash
curl "https://api.anthropic.com/v1/organizations/spend_limit_increase_requests/$SPEND_LIMIT_INCREASE_REQUEST_ID/approve" \
    -H 'Content-Type: application/json' \
    -H 'anthropic-version: 2026-10-21' \
    -H "Authorization: Bearer $ANTHROPIC_API_KEY" \
    -d '{
          "amount": "50000",
          "period": "monthly"
        }'
```

##### Response (200)

```json
{
  "id": "id",
  "actor": {
    "deleted": true,
    "email_address": "email_address",
    "name": "name",
    "type": "user_actor",
    "user_id": "user_01WxYzAbCdEfGhJkMnPqRsTu"
  },
  "created_at": "2019-12-27T18:11:19.117Z",
  "period": "daily",
  "resolution": {
    "type": "decision"
  },
  "resolved_at": "2019-12-27T18:11:19.117Z",
  "resolved_by": {
    "deleted": true,
    "email_address": "email_address",
    "name": "name",
    "type": "user_actor",
    "user_id": "user_01WxYzAbCdEfGhJkMnPqRsTu"
  },
  "spend_limit": {
    "id": "id",
    "amount": "50000",
    "auto_raise": {
      "expires_at": "2019-12-27T18:11:19.117Z",
      "reverts_to": {
        "amount": "50000",
        "type": "amount"
      },
      "spend_limit_increase_request_id": "spend_limit_increase_request_id"
    },
    "created_at": "2019-12-27T18:11:19.117Z",
    "currency": "USD",
    "is_enabled": true,
    "period": "daily",
    "scope": {
      "type": "user",
      "user_id": "user_01WxYzAbCdEfGhJkMnPqRsTu"
    },
    "type": "spend_limit",
    "updated_at": "2019-12-27T18:11:19.117Z"
  },
  "spend_summary": {
    "actor": {
      "deleted": true,
      "email_address": "email_address",
      "name": "name",
      "type": "user_actor",
      "user_id": "user_01WxYzAbCdEfGhJkMnPqRsTu"
    },
    "amount": "50000",
    "auto_raise": {
      "expires_at": "2019-12-27T18:11:19.117Z",
      "reverts_to": {
        "amount": "50000",
        "type": "amount"
      },
      "spend_limit_increase_request_id": "spend_limit_increase_request_id"
    },
    "currency": "USD",
    "period": "daily",
    "period_to_date_spend": "12050.5",
    "scope": {
      "type": "user",
      "user_id": "user_01WxYzAbCdEfGhJkMnPqRsTu"
    },
    "source": {
      "type": "user",
      "user_id": "user_01WxYzAbCdEfGhJkMnPqRsTu"
    },
    "spend_limit_id": "spend_limit_id"
  },
  "status": "approved",
  "type": "spend_limit_increase_request"
}
```
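
The `auto_raise` field in this response tells a client what will happen to the limit later. The following is a minimal sketch of handling its variants. `describe_revert` and its output strings are hypothetical, and it assumes the field values were already extracted, with a missing value passed as the literal `null` (which is what `jq -r` prints).

```bash
# Hypothetical helper: describe what the pending revert will do.
#   $1 = auto_raise.reverts_to.type, or "null" when there is no raise
#   $2 = auto_raise.reverts_to.amount (only used when the type is "amount")
# Assumption: JSON null is passed in as the literal string "null".
describe_revert() {
  case "$1" in
    null)      echo "no automatic raise" ;;
    amount)    echo "reverts to $2 minor units" ;;
    inherited) echo "limit is removed; any inherited limit applies" ;;
    *)         echo "unknown revert type: $1" >&2; return 1 ;;
  esac
}

describe_revert amount 50000
# prints: reverts to 50000 minor units
```

The sketch deliberately ignores `expires_at`: the limit keeps the raised amount until Anthropic reverts it, so a past timestamp does not prove the revert has happened.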

### Deny Spend Limit Increase Request

**POST** `/v1/organizations/spend_limit_increase_requests/{spend_limit_increase_request_id}/deny`

Deny a pending spend limit increase request.

Denying a request that is already `denied` is idempotent; denying one that is
already `approved` returns HTTP 400. Anthropic emails the requester unless
`suppress_notification` is set.
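
These rules can be handled by branching on the HTTP status. This is a minimal sketch: `deny_request` and its exit codes are hypothetical, and it assumes a repeated deny returns 200 like the first one. A 400 can have other causes, so the message is hedged accordingly.

```bash
# Hypothetical helper: deny one request and report the outcome.
#   $1 = spend limit increase request ID
# Assumption: re-denying a denied request also returns 200.
deny_request() {
  http_status=$(curl -s -o /dev/null -w '%{http_code}' \
    "https://api.anthropic.com/v1/organizations/spend_limit_increase_requests/$1/deny" \
    -H 'Content-Type: application/json' \
    -H 'anthropic-version: 2026-10-21' \
    -H "Authorization: Bearer $ANTHROPIC_API_KEY" \
    -d '{}')
  case "$http_status" in
    200) echo "denied" ;;
    400) echo "HTTP 400: the request may already be approved" >&2; return 1 ;;
    *)   echo "unexpected HTTP status: $http_status" >&2; return 2 ;;
  esac
}
```

Call it as `deny_request "$SPEND_LIMIT_INCREASE_REQUEST_ID"`. Idempotency on `denied` makes it reasonable to retry after a network failure.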

#### Path parameters

- `spend_limit_increase_request_id: string`

  ID of the spend limit increase request.

#### Headers

- `"anthropic-version": optional string`

  The version of the Claude API you want to use.

  Read more about [versioning and our version history](https://platform.claude.com/docs/en/api/versioning?sdk=http).

#### Body parameters

- `suppress_notification: optional boolean`

  When set, Anthropic does not email the requester.

#### Returns

- `SpendLimitIncreaseRequest object`

  - `type: "spend_limit_increase_request"`

    default: spend_limit_increase_request

  - `id: string`

  - `actor: SpendLimitIncreaseRequestActor`

    Who submitted the increase request.

    - `SpendLimitUserActor object`

      A user within the organization. `name` and `email_address` are
      null when the underlying account is unavailable or has been deleted;
      `deleted` is true only for deleted accounts.

      - `type: "user_actor"`

        Actor type. Always `user_actor`.

        default: user_actor

      - `deleted: boolean`

        True only when the underlying account has been deleted.

        default: false

      - `email_address: string or null`

        The user's email address. Null when the account is unavailable or has been deleted.

      - `name: string or null`

        The user's current display name. Null when the account is unavailable, has been deleted, or has no name set.

      - `user_id: string`

        Tagged ID of the user.

    - `SpendLimitScopedAPIKeyActor object`

      A scoped Admin API key acting on behalf of the organization.

      - `type: "scoped_api_key_actor"`

        default: scoped_api_key_actor

      - `scoped_api_key_id: string`

  - `created_at: string`

    format: date-time

  - `period: SpendLimitPeriod`

    - `"daily"`

    - `"monthly"`

    - `"weekly"`

  - `resolution: SpendLimitIncreaseRequestResolution or null`

    How the request was resolved, or `null` while it is pending.

    - `SpendLimitIncreaseRequestDecisionResolution object`

      The request was resolved in some way other than automatic approval: an
      approve or deny call to this API, an admin's action in claude.ai, or an
      action by Anthropic.

      - `type: "decision"`

        Always `decision` for this variant.

        default: decision

    - `SpendLimitIncreaseRequestAutoApprovalResolution object`

      The request was approved automatically under the organization's
      auto-approval setting. The member's per-user limit for the request's
      `period` was raised by a fixed amount for the rest of that period. While
      the raise is in place, that limit's `auto_raise` field says when it
      expires.

      - `type: "auto_approval"`

        Always `auto_approval` for this variant.

        default: auto_approval

      - `amount: string`

        The per-user limit the approval set, as a non-negative integer decimal string in the minor unit of `currency`.

      - `currency: string`

        ISO 4217 code of the currency of `amount` and `increase_amount`.

      - `increase_amount: string`

        The amount the approval added to the limit that blocked the member, as a non-negative integer decimal string in the minor unit of `currency`.

  - `resolved_at: string or null`

    format: date-time

  - `resolved_by: SpendLimitIncreaseRequestResolvedBy or null`

    Who approved or denied the increase request.

    - `SpendLimitUserActor object`

      A user within the organization. `name` and `email_address` are
      null when the underlying account is unavailable or has been deleted;
      `deleted` is true only for deleted accounts.

    - `SpendLimitScopedAPIKeyActor object`

      A scoped Admin API key acting on behalf of the organization.

  - `spend_summary: SpendSummary or null`

    Per-member effective-limit report row (`GET /spend_limits/effective`).

    - `actor: SpendLimitUserActor or SpendLimitScopedAPIKeyActor`

      - `SpendLimitUserActor object`

        A user within the organization. `name` and `email_address` are
        null when the underlying account is unavailable or has been deleted;
        `deleted` is true only for deleted accounts.

      - `SpendLimitScopedAPIKeyActor object`

        A scoped Admin API key acting on behalf of the organization.

    - `amount: string or null`

      Effective limit amount as a non-negative integer decimal string in the minor unit of `currency` (cents for USD). `null` means no limit applies for this row's `period`. Each period resolves independently, so another period may still cap this member.

    - `auto_raise: SpendLimitAutoRaise or null`

      The `auto_raise` of the limit that `spend_limit_id` identifies: `null` unless `source` is the member's own per-user limit (type `user`) and that limit has an automatic raise.

      - `expires_at: string`

        RFC 3339 datetime at which the raise expires: the start of the limit's next period. The limit keeps the raised amount until Anthropic reverts it some time later, so this can be in the past.

        format: date-time

      - `reverts_to: SpendLimitAutoRaiseRevertsTo`

        What the revert does: restore the member's earlier per-user amount, or remove this limit so an inherited one applies again.

        - `SpendLimitAutoRaiseRevertsToAmount object`

          The member had a per-user limit before the raise. The revert restores
          this amount.

          - `type: "amount"`

            Always `amount` for this variant.

            default: amount

          - `amount: string`

            The per-user limit the member had before the raise, as a non-negative integer decimal string in the minor unit of the limit's `currency`.

        - `SpendLimitAutoRaiseRevertsToInherited object`

          The member had no per-user limit for this period before the raise. The
          revert removes this limit, and any inherited limit applies again.

          - `type: "inherited"`

            Always `inherited` for this variant.

            default: inherited

      - `spend_limit_increase_request_id: string`

        Tagged ID (`slir_...`) of the spend-limit increase request whose automatic approval set this limit.

    - `currency: string`

      ISO 4217 code of the organization's billing currency; the unit for `amount` and `period_to_date_spend`.

    - `period: SpendLimitPeriod`

      Period this row's effective limit and spend are reported for.

    - `period_to_date_spend: string`

      The member's spend so far in the current period, as a non-negative decimal string in the minor unit of `currency` (cents for USD). May carry fractional minor units up to three decimal places (e.g. `"12050.5"`), because metered usage is not rounded to whole cents. Reads as `"0"` when the spend reading is temporarily unavailable.

    - `scope: SpendLimitUserScope or SpendLimitSeatTierScope or SpendLimitRBACGroupScope or 4 more`

      - `SpendLimitUserScope object`

        Scope selecting a single member of the organization.

        - `type: "user"`

          Scope type. Always `user` for this scope.

          default: user

        - `user_id: string`

          Tagged ID of the member the spend limit applies to.

      - `SpendLimitSeatTierScope object`

        - `type: "seat_tier"`

          default: seat_tier

        - `seat_tier: string`

      - `SpendLimitRBACGroupScope object`

        - `type: "rbac_group"`

          default: rbac_group

        - `rbac_group_id: string`

      - `SpendLimitOrganizationServiceScope object`

        - `type: "organization_service"`

          default: organization_service

        - `service: string`

      - `SpendLimitOrganizationScope object`

        - `type: "organization"`

          default: organization

      - `SpendLimitWorkspaceScope object`

        Scope selecting one workspace of a Claude Console organization.

        - `type: "workspace"`

          Scope type. Always `workspace` for this scope.

          default: workspace

        - `workspace_id: string`

          Tagged ID of the workspace the spend limit applies to.

      - `SpendLimitUsageTierScope object`

        Scope of the monthly spend cap Anthropic sets for a Claude Console
        organization from its usage tier, or a higher cap Anthropic granted the
        organization. Read-only; its `created_at` and `updated_at` are the
        organization's creation time, so `amount` can change while `updated_at` stays
        the same.

        - `type: "usage_tier"`

          Scope type. Always `usage_tier` for this scope.

          default: usage_tier

    - `source: SpendLimitUserScope or SpendLimitSeatTierScope or SpendLimitRBACGroupScope or 4 more`

      - `SpendLimitUserScope object`

        Scope selecting a single member of the organization.

      - `SpendLimitSeatTierScope object`

      - `SpendLimitRBACGroupScope object`

      - `SpendLimitOrganizationServiceScope object`

      - `SpendLimitOrganizationScope object`

      - `SpendLimitWorkspaceScope object`

        Scope selecting one workspace of a Claude Console organization.

      - `SpendLimitUsageTierScope object`

        Scope of the monthly spend cap Anthropic sets for a Claude Console
        organization from its usage tier, or a higher cap Anthropic granted the
        organization. Read-only; its `created_at` and `updated_at` are the
        organization's creation time, so `amount` can change while `updated_at` stays
        the same.

    - `spend_limit_id: string`

  - `status: SpendLimitIncreaseRequestStatus`

    - `"approved"`

    - `"denied"`

    - `"pending"`
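
The `resolution` field has three shapes: `null`, `decision`, and `auto_approval`. The following is a minimal sketch of summarizing them. `summarize_resolution` and its output strings are hypothetical, JSON null is assumed to arrive as the literal `null`, and deriving the earlier limit as `amount` minus `increase_amount` is an inference from the two field descriptions.

```bash
# Hypothetical helper: summarize how a request was resolved.
#   $1 = status, $2 = resolution.type (or "null" while pending)
#   $3 = amount, $4 = increase_amount, $5 = currency (auto_approval only)
summarize_resolution() {
  case "$2" in
    null)     echo "pending" ;;
    decision) echo "$1 by decision" ;;
    auto_approval)
      # Assumption: the limit that blocked the member was amount - increase_amount.
      echo "auto-approved: $(($3 - $4)) -> $3 ($5 minor units)" ;;
    *)        echo "unknown resolution type: $2" >&2; return 1 ;;
  esac
}

summarize_resolution approved auto_approval 60000 10000 USD
# prints: auto-approved: 50000 -> 60000 (USD minor units)
```

A `decision` resolution does not say which way the decision went, so the sketch reads that from `status`.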

#### Errors

Any method can also return the general [HTTP errors](https://platform.claude.com/docs/en/api/errors?sdk=http).

Each code below is the value of `error.details.error_code` in the response body.

- `sandbox_egress_restricted` (HTTP status 403)

  The request came from a Claude sandbox with restricted network access, and such sandboxes cannot call this endpoint. Send the request from outside the sandbox, or from a sandbox with unrestricted network access.

#### Example

```bash
curl "https://api.anthropic.com/v1/organizations/spend_limit_increase_requests/$SPEND_LIMIT_INCREASE_REQUEST_ID/deny" \
    -H 'Content-Type: application/json' \
    -H 'anthropic-version: 2026-10-21' \
    -H "Authorization: Bearer $ANTHROPIC_API_KEY" \
    -d '{}'
```
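
To deny several requests without emailing the requesters, the same call can be looped with `suppress_notification` in the body. This is a minimal sketch: `deny_quietly` is a hypothetical name, and it assumes that passing `true` is what counts as setting the flag.

```bash
# Hypothetical helper: deny each request ID given as an argument, without email.
# Assumption: suppress_notification must be true to suppress the email.
deny_quietly() {
  for request_id in "$@"; do
    # --fail makes curl exit non-zero on HTTP 400 and above; stop at the first failure.
    curl -sS --fail \
      "https://api.anthropic.com/v1/organizations/spend_limit_increase_requests/$request_id/deny" \
      -H 'Content-Type: application/json' \
      -H 'anthropic-version: 2026-10-21' \
      -H "Authorization: Bearer $ANTHROPIC_API_KEY" \
      -d '{"suppress_notification": true}' || return 1
  done
}
```

If the loop stops partway, rerunning it with the same IDs should be safe for those already denied, since that case is idempotent.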

##### Response (200)

```json
{
  "id": "id",
  "actor": {
    "deleted": true,
    "email_address": "email_address",
    "name": "name",
    "type": "user_actor",
    "user_id": "user_01WxYzAbCdEfGhJkMnPqRsTu"
  },
  "created_at": "2019-12-27T18:11:19.117Z",
  "period": "daily",
  "resolution": {
    "type": "decision"
  },
  "resolved_at": "2019-12-27T18:11:19.117Z",
  "resolved_by": {
    "deleted": true,
    "email_address": "email_address",
    "name": "name",
    "type": "user_actor",
    "user_id": "user_01WxYzAbCdEfGhJkMnPqRsTu"
  },
  "spend_summary": {
    "actor": {
      "deleted": true,
      "email_address": "email_address",
      "name": "name",
      "type": "user_actor",
      "user_id": "user_01WxYzAbCdEfGhJkMnPqRsTu"
    },
    "amount": "50000",
    "auto_raise": {
      "expires_at": "2019-12-27T18:11:19.117Z",
      "reverts_to": {
        "amount": "50000",
        "type": "amount"
      },
      "spend_limit_increase_request_id": "spend_limit_increase_request_id"
    },
    "currency": "USD",
    "period": "daily",
    "period_to_date_spend": "12050.5",
    "scope": {
      "type": "user",
      "user_id": "user_01WxYzAbCdEfGhJkMnPqRsTu"
    },
    "source": {
      "type": "user",
      "user_id": "user_01WxYzAbCdEfGhJkMnPqRsTu"
    },
    "spend_limit_id": "spend_limit_id"
  },
  "status": "approved",
  "type": "spend_limit_increase_request"
}
```
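
The `spend_summary` values give the member's remaining headroom for the period. The following is a minimal sketch using the sample values from this response. `remaining_minor_units` and the `no limit` output are hypothetical, JSON null is assumed to arrive as the literal `null`, and awk's double-precision arithmetic is assumed to be accurate enough for display.

```bash
# Hypothetical helper: remaining headroom in minor units for one period.
#   $1 = spend_summary.amount (or "null")
#   $2 = spend_summary.period_to_date_spend (may be fractional)
# Assumption: floating-point precision is acceptable for display purposes.
remaining_minor_units() {
  if [ "$1" = "null" ]; then
    echo "no limit"   # another period may still cap the member
    return 0
  fi
  LC_ALL=C awk -v cap="$1" -v spent="$2" 'BEGIN {
    r = cap - spent
    if (r < 0) r = 0      # clamp to zero if spend exceeds the cap
    printf "%.3f\n", r    # spend carries up to three decimal places
  }'
}

remaining_minor_units 50000 12050.5
# prints: 37949.500
```

A `period_to_date_spend` of `"0"` can also mean the reading is temporarily unavailable, so a result equal to the full limit may overstate the real headroom.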