---
title: Summaries
url: https://platform.claude.com/docs/en/api/organization/analytics/summaries
---

# Summaries

## Get Activity Summaries

**GET** `/v1/organizations/analytics/summaries`

Get organization-wide activity summaries for a date range.

Returns one entry per day from `starting_date` (inclusive) to `ending_date`
(exclusive) in `data`, using the same `data` / `next_page` envelope as the
other analytics list endpoints. The series is currently returned in full, so
`next_page` is always null.

Data is typically available with a 1-day lag and may be revised by a few
percent over the following days. When `ending_date` is omitted, it defaults
to the most recent available day + 1, so the last entry covers the most
recent available day. The series can be scoped to an RBAC group via
`filter[]=rbac_group_id:{id}`.

Available to organizations on a Claude Enterprise plan. Requires an API key
with the `read:analytics` scope.
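
The inclusive start and exclusive end are easy to get wrong by one day. A minimal sketch of which days a range should cover, assuming GNU `date` is available; the `expected_days` helper is hypothetical and not part of the API:

```bash
# Hypothetical helper: print each UTC day in [starting_date, ending_date).
# Assumes GNU date (-d and @epoch parsing).
expected_days() {
  t=$(date -u -d "$1" +%s)      # inclusive start, as epoch seconds
  end=$(date -u -d "$2" +%s)    # exclusive end, as epoch seconds
  while [ "$t" -lt "$end" ]; do
    date -u -d "@$t" +%F
    t=$((t + 86400))            # advance one UTC day
  done
}

expected_days 2026-01-15 2026-01-18
# 2026-01-15
# 2026-01-16
# 2026-01-17
```

To include a given day as the last entry, pass the day after it as `ending_date`.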

### Query parameters

- `starting_date: string`

  UTC date in YYYY-MM-DD format. Start of the date range (inclusive). Must be no earlier than 2026-01-01. Data is typically available with a 1-day lag (this varies by query; the error for a too-recent date names the latest available day) and may be revised by a few percent over the following days.

  format: date

- `ending_date: optional string`

  UTC date in YYYY-MM-DD format. End of the date range (exclusive). Data is typically available with a 1-day lag, so this can be at most today. When omitted, it defaults to the most recent available day + 1 (today, under the typical lag), so the last entry covers the most recent available day. Data may be revised by a few percent over the following days. The range may span at most 366 days.

  format: date

- `"filter[]": optional array of string`

  Filters as `dimension:value`. Only `rbac_group_id` is supported (e.g. `filter[]=rbac_group_id:{id}`); repeat the parameter to OR across groups. Scopes the whole day series to members of the matching group(s), re-aggregated from member-level activity. Org-wide seat and invite fields, and the adoption rates derived from them, are null on scoped rows. `rbac_group_id` accepts the tagged id (`rbac_group_...`, as emitted in responses and by the spend-limits API) or a bare group UUID, and matches users who belonged to the group at any point during each UTC day (time-of-usage attribution). At most 100 entries.

  maxItems: 100

- `limit: optional number`

  Number of results per page (1-1000, default 100). The day series (at most 366 entries) is currently returned in full in a single page, so `limit` does not yet truncate it.

  minimum: 1, maximum: 1000

- `page: optional string`

  Opaque cursor from a previous response's `next_page` field. `next_page` is currently always null, so there is never a cursor to send.
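
Repeating `filter[]` to OR across groups can be sketched as below. The `fetch_group_summaries` helper and the group ids are hypothetical; the URL and headers follow this page's request format, and the sketch assumes `ANTHROPIC_API_KEY` holds a key with the `read:analytics` scope:

```bash
# Hypothetical helper: fetch summaries scoped to one or more RBAC groups.
# Usage: fetch_group_summaries START END GROUP_ID...
fetch_group_summaries() {
  start="$1"
  end="$2"
  shift 2
  if [ "$#" -gt 100 ]; then
    echo "at most 100 filter[] entries are allowed" >&2
    return 1
  fi
  # Replace each group id in the argument list with a curl flag pair.
  # curl encodes only the value, so the name filter[] is pre-encoded.
  for group in "$@"; do
    set -- "$@" --data-urlencode "filter%5B%5D=rbac_group_id:$group"
    shift
  done
  curl -G https://api.anthropic.com/v1/organizations/analytics/summaries \
      -H 'anthropic-version: 2026-10-21' \
      -H "Authorization: Bearer $ANTHROPIC_API_KEY" \
      -d "starting_date=$start" \
      -d "ending_date=$end" \
      "$@"
}
```

A call such as `fetch_group_summaries 2026-09-01 2026-09-08 "$GROUP_A" "$GROUP_B"` (placeholder variables) would request one week for members of either group.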

### Headers

- `"anthropic-version": optional string`

  The version of the Claude API you want to use.

  Read more about [versioning and our version history](https://platform.claude.com/docs/en/api/versioning?sdk=http).

### Returns

- `data: array of AnalyticsSingleDayActivitySummary`

  One entry per day in the requested range, ascending by date.

  - `assigned_seat_count: number or null`

    Number of seats currently assigned to members. Null when the response is scoped to an RBAC group, because seat assignment is org-wide and has no per-group analogue.

  - `cowork_daily_active_user_count: number`

    Number of users with Cowork activity on the requested day.

  - `cowork_monthly_active_user_count: number`

    Number of users with Cowork activity in the 30-day rolling window.

  - `cowork_weekly_active_user_count: number`

    Number of users with Cowork activity in the 7-day rolling window.

  - `daily_active_user_count: number`

    Number of users with token consumption on the requested day.

  - `daily_adoption_rate: number or null`

    Percentage of assigned seats with activity on the requested day (`DAU / assigned_seat_count * 100`). Null when the response is scoped to an RBAC group.

  - `ending_at: string`

    End of the aggregation period (exclusive), UTC midnight in RFC 3339 format (e.g. `2026-01-16T00:00:00Z`).

    format: date-time

  - `monthly_active_user_count: number`

    Number of users with token consumption in the 30-day rolling window.

  - `monthly_adoption_rate: number or null`

    Percentage of assigned seats with activity in the 30-day rolling window (`MAU / assigned_seat_count * 100`). Null when the response is scoped to an RBAC group.

  - `pending_invite_count: number or null`

    Number of pending invitations to join the organization. Null when the response is scoped to an RBAC group.

  - `starting_at: string`

    Start of the aggregation period (inclusive), UTC midnight in RFC 3339 format (e.g. `2026-01-15T00:00:00Z`).

    format: date-time

  - `weekly_active_user_count: number`

    Number of users with token consumption in the 7-day rolling window.

  - `weekly_adoption_rate: number or null`

    Percentage of assigned seats with activity in the 7-day rolling window (`WAU / assigned_seat_count * 100`). Null when the response is scoped to an RBAC group.

  - `chat_cowork_unified_daily_active_user_count: optional number or null`

    Number of users with activity in Chat and Cowork unified on the requested day. Omitted from the response where Chat and Cowork unified is not available.

  - `chat_cowork_unified_monthly_active_user_count: optional number or null`

    Number of users with activity in Chat and Cowork unified in the 28-day rolling window (30 days when the request filters by `rbac_group_id`). Omitted from the response where Chat and Cowork unified is not available.

  - `chat_cowork_unified_weekly_active_user_count: optional number or null`

    Number of users with activity in Chat and Cowork unified in the 7-day rolling window. Omitted from the response where Chat and Cowork unified is not available.

  - `chat_daily_active_user_count: optional number or null`

    Number of users with claude.ai (chat) activity on the requested day. Omitted from the response while the per-product breakdown is not enabled for this organization.

  - `chat_monthly_active_user_count: optional number or null`

    Number of users with claude.ai (chat) activity in the 30-day rolling window. Omitted from the response while the per-product breakdown is not enabled for this organization.

  - `chat_weekly_active_user_count: optional number or null`

    Number of users with claude.ai (chat) activity in the 7-day rolling window. Omitted from the response while the per-product breakdown is not enabled for this organization.

  - `claude_code_daily_active_user_count: optional number or null`

    Number of users with Claude Code activity on the requested day. Omitted from the response while the per-product breakdown is not enabled for this organization.

  - `claude_code_monthly_active_user_count: optional number or null`

    Number of users with Claude Code activity in the 30-day rolling window. Omitted from the response while the per-product breakdown is not enabled for this organization.

  - `claude_code_weekly_active_user_count: optional number or null`

    Number of users with Claude Code activity in the 7-day rolling window. Omitted from the response while the per-product breakdown is not enabled for this organization.

  - `claude_design_daily_active_user_count: optional number or null`

    Number of users with Claude Design activity on the requested day. Omitted from the response while the per-product breakdown is not enabled for this organization.

  - `claude_design_monthly_active_user_count: optional number or null`

    Number of users with Claude Design activity in the 30-day rolling window. Omitted from the response while the per-product breakdown is not enabled for this organization.

  - `claude_design_weekly_active_user_count: optional number or null`

    Number of users with Claude Design activity in the 7-day rolling window. Omitted from the response while the per-product breakdown is not enabled for this organization.

  - `claude_tag_daily_active_user_count: optional number or null`

    Number of Slack users active in Claude Tag on the requested day. Counts distinct Slack users, including users who have not linked a Claude account, so it can exceed `daily_active_user_count` and `assigned_seat_count`. Null on a day with no measured value, when Claude Tag data cannot be read for the request, or when the response is scoped to an RBAC group (an unlinked user belongs to no group). Omitted from the response on deployments that do not offer Claude Tag reporting.

  - `claude_tag_monthly_active_user_count: optional number or null`

    Number of Slack users active in Claude Tag in the 28-day rolling window. Counts distinct Slack users, including users who have not linked a Claude account, so it can exceed `daily_active_user_count` and `assigned_seat_count`. Null on a day with no measured value, when Claude Tag data cannot be read for the request, and when the response is scoped to an RBAC group, because an unlinked user belongs to no group. Omitted from the response on deployments that do not offer Claude Tag reporting.

  - `claude_tag_weekly_active_user_count: optional number or null`

    Number of Slack users active in Claude Tag in the 7-day rolling window. Counts distinct Slack users, including users who have not linked a Claude account, so it can exceed `daily_active_user_count` and `assigned_seat_count`. Null on a day with no measured value, when Claude Tag data cannot be read for the request, and when the response is scoped to an RBAC group, because an unlinked user belongs to no group. Omitted from the response on deployments that do not offer Claude Tag reporting.

  - `office_agent_daily_active_user_count: optional number or null`

    Number of users with Claude in Office activity on the requested day. Omitted from the response while the per-product breakdown is not enabled for this organization.

  - `office_agent_monthly_active_user_count: optional number or null`

    Number of users with Claude in Office activity in the 30-day rolling window. Omitted from the response while the per-product breakdown is not enabled for this organization.

  - `office_agent_weekly_active_user_count: optional number or null`

    Number of users with Claude in Office activity in the 7-day rolling window. Omitted from the response while the per-product breakdown is not enabled for this organization.

  - `science_daily_active_user_count: optional number or null`

    Number of users with Claude Science activity on the requested day. Omitted from the response while the per-product breakdown is not enabled for this organization.

  - `science_entitled_user_count: optional number or null`

    Number of users with a Claude Science seat entitlement (per-seat RBAC) at the time of the daily snapshot. This is the top of the funnel and is independent of the org-level Claude Science toggle. Null when the response is scoped to an RBAC group, because entitlement is org-wide and has no per-group analogue. Omitted from the response while the per-product breakdown is not enabled for this organization.

  - `science_monthly_active_user_count: optional number or null`

    Number of users with Claude Science activity in the 30-day rolling window. Omitted from the response while the per-product breakdown is not enabled for this organization.

  - `science_weekly_active_user_count: optional number or null`

    Number of users with Claude Science activity in the 7-day rolling window. Omitted from the response while the per-product breakdown is not enabled for this organization.

- `next_page: string or null`

  Opaque cursor for the next page, or null if no more results. Currently always null: the day series is returned in full.
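
The three adoption-rate fields share one formula, `active users / assigned_seat_count * 100`. A minimal sketch of it follows; the `adoption_rate` helper and the sample counts are hypothetical:

```bash
# Hypothetical helper: adoption_rate ACTIVE_USERS ASSIGNED_SEATS
# ACTIVE_USERS is the DAU, WAU, or MAU count.
adoption_rate() {
  # Seats are null on RBAC-scoped rows, so the rate is null too.
  if [ "$2" = "null" ]; then
    echo null
    return 0
  fi
  awk -v active="$1" -v seats="$2" 'BEGIN { print active / seats * 100 }'
}

adoption_rate 120 400    # 30
adoption_rate 120 null   # null
```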

### Example

```bash
curl -G https://api.anthropic.com/v1/organizations/analytics/summaries \
    -H 'anthropic-version: 2026-10-21' \
    -H "Authorization: Bearer $ANTHROPIC_API_KEY" \
    -d 'starting_date=2026-09-01'
```

#### Response (200)

```json
{
  "data": [
    {
      "assigned_seat_count": 0,
      "cowork_daily_active_user_count": 0,
      "cowork_monthly_active_user_count": 0,
      "cowork_weekly_active_user_count": 0,
      "daily_active_user_count": 0,
      "daily_adoption_rate": 0,
      "ending_at": "2019-12-27T18:11:19.117Z",
      "monthly_active_user_count": 0,
      "monthly_adoption_rate": 0,
      "pending_invite_count": 0,
      "starting_at": "2019-12-27T18:11:19.117Z",
      "weekly_active_user_count": 0,
      "weekly_adoption_rate": 0,
      "chat_cowork_unified_daily_active_user_count": 0,
      "chat_cowork_unified_monthly_active_user_count": 0,
      "chat_cowork_unified_weekly_active_user_count": 0,
      "chat_daily_active_user_count": 0,
      "chat_monthly_active_user_count": 0,
      "chat_weekly_active_user_count": 0,
      "claude_code_daily_active_user_count": 0,
      "claude_code_monthly_active_user_count": 0,
      "claude_code_weekly_active_user_count": 0,
      "claude_design_daily_active_user_count": 0,
      "claude_design_monthly_active_user_count": 0,
      "claude_design_weekly_active_user_count": 0,
      "claude_tag_daily_active_user_count": 0,
      "claude_tag_monthly_active_user_count": 0,
      "claude_tag_weekly_active_user_count": 0,
      "office_agent_daily_active_user_count": 0,
      "office_agent_monthly_active_user_count": 0,
      "office_agent_weekly_active_user_count": 0,
      "science_daily_active_user_count": 0,
      "science_entitled_user_count": 0,
      "science_monthly_active_user_count": 0,
      "science_weekly_active_user_count": 0
    }
  ],
  "next_page": "next_page"
}
```
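
Optional fields can be omitted, null, or numeric, and those three cases mean different things. One way to tell them apart when reading a response is sketched here, assuming `jq` is installed; the `field_by_day` helper and the `omitted` label are hypothetical:

```bash
# Hypothetical helper: read a response on stdin and print DATE<TAB>VALUE per day.
# Assumes jq is installed.
field_by_day() {
  jq -r --arg field "$1" '
    .data[]
    | [ .starting_at[0:10],
        (if (has($field) | not) then "omitted"
         elif .[$field] == null then "null"
         else (.[$field] | tostring) end) ]
    | @tsv'
}
```

With a response saved to a file (here the placeholder `summaries.json`), `field_by_day claude_tag_daily_active_user_count < summaries.json` would print one row per day. Checking `has` first matters because `jq` also returns null for a missing key.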