---
title: Telemetry Destinations
url: https://platform.claude.com/docs/en/api/organization/telemetry_destinations
---

# Telemetry Destinations

## Create a Telemetry Destination

**POST** `/v1/organizations/telemetry_destinations`

Register an OpenTelemetry destination for the organization.

The destination starts in state `enabled`. An organization can have at most 10 destinations, including disabled ones.

See the [OpenTelemetry export guide](https://platform.claude.com/docs/en/manage-claude/opentelemetry/api?sdk=http#add-a-destination) to learn more about adding a destination.

### Headers

- `"anthropic-version": optional string`

  The version of the Claude API you want to use.

  Read more about [versioning and our version history](https://platform.claude.com/docs/en/api/versioning?sdk=http).

### Body parameters

- `endpoint_url: string`

  The base URL of your collector's OTLP/HTTP endpoint, for example `https://gateway.example.com`.

  The URL must use `https` and a hostname, not an IP address. The port, if given, must be 443. The URL must not contain a query string, a fragment, or a username and password. At most 2,048 characters.

  A path prefix, such as `/otlp`, is allowed. Don't include the per-signal path (`/v1/traces`), because the API appends it on delivery. If your collector takes traces on another path, also set `traces.endpoint_url`.

  minLength: 1, maxLength: 2048

- `workspaces: TelemetryDestinationWorkspacesParams`

  Which of the organization's workspaces the destination covers.

  - `TelemetryDestinationWorkspacesAllParams object`

    Cover every workspace of the organization. Doesn't take `workspace_ids`.

    An update that sets `all` empties the destination's workspace list.

    - `type: "all"`

  - `TelemetryDestinationWorkspacesIncludeParams object`

    Cover only the workspaces on the list.

    - `type: "include"`

    - `workspace_ids: optional array of string`

      The IDs of the workspaces on the destination's list (`wrkspc_...`). At most 100 per request.

      On create, these workspaces become the destination's list. If you leave `workspace_ids` out, the list starts empty. If the API refuses one of the IDs, it doesn't create the destination.

      On update, `workspace_ids` replaces the whole list. A workspace that stays on the list keeps its entry and its `created_at`. An empty array empties the list. If you leave `workspace_ids` out and the type stays the same, the list doesn't change. If you leave it out and the type changes, the new list starts empty. After a change to `include` without `workspace_ids`, the destination doesn't cover any workspace until one is added. After a change to `exclude` without `workspace_ids`, it covers every workspace.

      An ID sent more than once is added once. An archived workspace can't be added to a list. An update can keep an archived workspace that is already on the list.

  - `TelemetryDestinationWorkspacesExcludeParams object`

    Cover every workspace of the organization except the workspaces on the list.

    - `type: "exclude"`

    - `workspace_ids: optional array of string`

      The IDs of the workspaces on the destination's list (`wrkspc_...`). At most 100 per request.

      On create, these workspaces become the destination's list. If you leave `workspace_ids` out, the list starts empty. If the API refuses one of the IDs, it doesn't create the destination.

      On update, `workspace_ids` replaces the whole list. A workspace that stays on the list keeps its entry and its `created_at`. An empty array empties the list. If you leave `workspace_ids` out and the type stays the same, the list doesn't change. If you leave it out and the type changes, the new list starts empty. After a change to `include` without `workspace_ids`, the destination doesn't cover any workspace until one is added. After a change to `exclude` without `workspace_ids`, it covers every workspace.

      An ID sent more than once is added once. An archived workspace can't be added to a list. An update can keep an archived workspace that is already on the list.

- `display_name: optional string or null`

  Human-readable name for the destination, 1 to 255 characters.

- `headers: optional map[string]`

  Request headers that the API sends with every delivery, typically your collector's authentication header (for example `authorization`).

  The API never returns the values. Reads show only `header_names`.

  At most 20 headers. Names are at most 128 characters. Two names can't differ only in case. Values are printable ASCII, at most 4,096 characters, and can't begin or end with a space. Names and values together are at most 16,384 bytes.

  Reserved names are rejected, for example `host`, `cookie`, `user-agent`, and names that start with `content-`, `proxy-`, `x-forwarded-`, or `anthropic-`. For this check, `_` in a name counts as `-`.

- `traces: optional TelemetryDestinationTracesParams or null`

  The settings for the traces that the destination receives. If you leave it out, every setting takes its default.

  - `content_mode: optional TelemetryDestinationContentMode or null`

    What the exported spans contain. Defaults to `metadata_only` on create.

    On update, `null` sets `metadata_only`.

    - `"metadata_only"`

      The spans contain identifiers, timing, status, token counts, and similar metadata. They don't contain prompt text, completion text, or tool inputs and outputs.

    - `"content"`

      The spans contain the same metadata as `metadata_only`, plus message and tool content.

      An organization with a data-handling restriction, such as one under HIPAA, can't choose this mode. The API exports only metadata for such an organization, even to a destination whose `content_mode` is already `content`.

  - `enabled: optional boolean`

    Whether the destination receives traces. Defaults to `true` on create. It can't be `null`.

  - `endpoint_url: optional string or null`

    The full URL of your collector's traces endpoint, for a collector that takes traces on a path other than `/v1/traces`. The API posts traces to it exactly as given and appends nothing.

    The same rules as for the destination's `endpoint_url` apply, except that any path is allowed. It must have the same scheme, host, and port as the destination's `endpoint_url`. At most 2,048 characters.

    On create, `null` is the same as leaving it out. On update, `null` removes it, and the API then posts traces to the destination's `endpoint_url` with `/v1/traces` appended. Changing only this URL keeps the registered headers.

    maxLength: 2048

  - `max_content_bytes: optional number or null`

    The maximum number of bytes of content that one exported span can contain, from 1 up to the API's maximum. `null` sets no bound, so only the API's maximum applies.

    On create, leaving it out is the same as `null`. The error for a value above the maximum states the maximum.

    format: int32
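
The `endpoint_url` rules above can be approximated on the client before you send a request. This is a minimal sketch: `check_endpoint_url`, `traces_url`, and their messages are hypothetical, the check only recognizes dotted IPv4 and bracketed IPv6 literals, and the API's own validation remains authoritative.

```bash
# Hypothetical helper: prints "ok" or the first endpoint_url rule that the URL breaks.
check_endpoint_url() {
  local url="$1" rest authority host
  [ "${#url}" -le 2048 ] || { echo "longer than 2,048 characters"; return 1; }
  case "$url" in
    https://*) rest="${url#https://}" ;;
    *) echo "scheme must be https"; return 1 ;;
  esac
  case "$rest" in
    *\?* | *\#*) echo "query string or fragment"; return 1 ;;
    */v1/traces | */v1/traces/) echo "remove the per-signal path"; return 1 ;;
  esac
  authority="${rest%%/*}"  # Everything before the optional path prefix.
  case "$authority" in
    *@*) echo "username or password"; return 1 ;;
    \[*) echo "IP address"; return 1 ;;  # Bracketed IPv6 literal.
    *:*) [ "${authority#*:}" = 443 ] || { echo "port must be 443"; return 1; } ;;
  esac
  host="${authority%%:*}"
  case "$host" in
    "") echo "missing hostname"; return 1 ;;
    *[!0-9.]*) echo "ok" ;;              # Not only digits and dots: a hostname.
    *) echo "IP address"; return 1 ;;    # Dotted IPv4 literal.
  esac
}

# Hypothetical helper: traces_url ENDPOINT_URL [TRACES_ENDPOINT_URL]
# Assumption: ENDPOINT_URL has no trailing slash.
traces_url() {
  if [ -n "${2:-}" ]; then
    printf '%s\n' "$2"            # traces.endpoint_url is used exactly as given.
  else
    printf '%s/v1/traces\n' "$1"  # Otherwise the per-signal path is appended.
  fi
}

check_endpoint_url "https://gateway.example.com/otlp"  # ok
traces_url "https://gateway.example.com/otlp"          # https://gateway.example.com/otlp/v1/traces
```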
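
The per-header rules for `headers` can be sketched in a similar client-side check. The helper `check_header` and its messages are hypothetical. It knows only the reserved names listed above, which are examples rather than the full set.

```bash
# Hypothetical helper: check_header NAME VALUE
# Prints "ok" or the first rule that the header breaks.
check_header() {
  local name="$1" value="$2" normalized
  [ "${#name}" -le 128 ] || { echo "name too long"; return 1; }
  [ "${#value}" -le 4096 ] || { echo "value too long"; return 1; }

  # For this check, "_" counts as "-".
  normalized=$(printf '%s' "$name" | tr '_' '-')
  case "$normalized" in
    host | cookie | user-agent | content-* | proxy-* | x-forwarded-* | anthropic-*)
      echo "reserved name"; return 1 ;;
  esac

  # Delete every printable ASCII byte (space through tilde). Nothing may remain.
  if [ "$(printf '%s' "$value" | LC_ALL=C tr -d ' -~' | wc -c)" -ne 0 ]; then
    echo "value is not printable ASCII"; return 1
  fi
  case "$value" in
    " "* | *" ") echo "leading or trailing space"; return 1 ;;
  esac
  echo "ok"
}

check_header authorization "Bearer example-token"  # ok
check_header content_type "text/plain" || true     # reserved name
```

The sketch looks at one header at a time, so it doesn't cover the rules for the whole map: the 20-header limit, names that differ only in case, and the 16,384-byte total.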
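
The update rules for `workspaces` reduce to four cases. The sketch below models them locally with space-separated ID lists. The helper `list_after_update` and the IDs `wrkspc_a` and `wrkspc_b` are hypothetical, and the sketch ignores the rules for archived workspaces.

```bash
# Hypothetical model: list_after_update OLD_TYPE OLD_IDS NEW_TYPE [NEW_IDS]
# Leaving out NEW_IDS stands for leaving out workspace_ids. "" stands for [].
list_after_update() {
  local ids id out=""
  if [ "$3" = all ]; then
    ids=""     # Setting "all" empties the list.
  elif [ "$#" -ge 4 ]; then
    ids="$4"   # workspace_ids replaces the whole list.
  elif [ "$1" = "$3" ]; then
    ids="$2"   # Same type, no workspace_ids: the list doesn't change.
  else
    ids=""     # New type, no workspace_ids: the new list starts empty.
  fi
  # An ID sent more than once is added once.
  for id in $ids; do
    case " $out " in
      *" $id "*) ;;
      *) out="${out:+$out }$id" ;;
    esac
  done
  echo "$out"
}

list_after_update include "wrkspc_a" include                               # wrkspc_a
list_after_update include "wrkspc_a" include "wrkspc_b wrkspc_b wrkspc_a"  # wrkspc_b wrkspc_a
list_after_update include "wrkspc_a" exclude                               # (empty line)
```

In the last call the list is empty and the type is `exclude`, so the destination would cover every workspace.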

### Returns

- `TelemetryDestination object`

  An OpenTelemetry destination: an OTLP/HTTP endpoint, the request headers sent with every delivery to it, what the exported spans contain, and which workspaces it covers. A destination belongs to an organization. A workspace's spans go to every enabled destination that covers it.

  - `type: "telemetry_destination"`

  - `id: string`

    The unique ID of the destination (`tdst_...`).

  - `created_at: string`

    Time the destination was created.

    format: date-time

  - `delivery_health: TelemetryDestinationDeliveryHealth`

    The most recent delivery results for this destination.

    - `traces: TelemetryDestinationSignalDeliveryHealth`

      The most recent results of span deliveries to this destination.

      - `last_error: string or null`

        A message that describes the most recent failed delivery to the destination, or `null` if no delivery has failed yet.

        Examples are `temporary DNS failure`, `TLS failure`, `timeout`, `connection failure`, `invalid address`, `HTTP error (status 503)`, and `redirect (status 301)`. The message is `invalid address` both for a hostname that doesn't exist and for an address that isn't publicly routable. It never contains the endpoint's response body, a header value, a network address, or TLS details.

        `last_error` and `last_error_at` always change together. A later successful delivery doesn't clear them. If `last_success_at` is later than `last_error_at`, a delivery has succeeded since this failure.

        See the [OpenTelemetry export guide](https://platform.claude.com/docs/en/manage-claude/opentelemetry/api?sdk=http#delivery-errors) to learn the likely cause of each error.

      - `last_error_at: string or null`

        Time of the failure that `last_error` describes, or `null` if no delivery has failed yet. Changes together with `last_error`.

        format: date-time

      - `last_success_at: string or null`

        Time of the most recent successful delivery to the destination, or `null` if no delivery has succeeded yet.

        format: date-time

  - `display_name: string or null`

    Human-readable name for the destination, or `null` if none was set.

  - `endpoint_url: string`

    The base URL of the destination's OTLP/HTTP endpoint, exactly as registered.

    The API appends the per-signal path, such as `/v1/traces`, on delivery, unless `traces.endpoint_url` is set.

  - `header_names: array of string`

    Names of the registered request headers. Header values are write-only and are never returned.

  - `state: TelemetryDestinationState`

    Whether the destination receives deliveries.

    - `TelemetryDestinationStateEnabled object`

      The telemetry destination receives the spans of the workspaces that it covers.

      - `type: "enabled"`

    - `TelemetryDestinationStateDisabled object`

      The API doesn't deliver anything to the telemetry destination.

      Spans produced while it is disabled aren't delivered later.

      - `type: "disabled"`

      - `reason: TelemetryDestinationDisabledReason`

        Whether a caller or the API disabled the destination and, when the API did, why. Read-only.

        - `TelemetryDestinationDisabledReasonCaller object`

          A caller disabled the destination with an update that set `state` to `disabled`.

          - `type: "caller"`

        - `TelemetryDestinationDisabledReasonSustainedFailure object`

          The API disabled the destination because deliveries to it kept failing, with no successful delivery in between, for longer than a threshold. Anthropic configures the threshold, and it is not part of this contract. If the most recent failure was caused by an invalid address, the reason is `invalid_address` instead.

          - `type: "sustained_failure"`

        - `TelemetryDestinationDisabledReasonInvalidAddress object`

          The API disabled the destination because deliveries to it failed for longer than the `sustained_failure` threshold, and the most recent failure was caused by an invalid address.

          An address is invalid when the DNS answer says that the endpoint's hostname doesn't exist or doesn't have an address, or when the address that the API would connect to isn't publicly routable or is reserved, for example a loopback, link-local, private-network, or cloud-metadata address. The API doesn't connect to such an address. It retries the delivery a bounded number of times, as it does after a timeout.

          A DNS lookup that times out or returns a server failure counts as a temporary DNS failure, not an invalid address.

          - `type: "invalid_address"`

        - `TelemetryDestinationDisabledReasonRedirect object`

          The API disabled the destination because the endpoint answered a delivery with a 3xx status. Redirects are never followed, and one such answer disables the destination at once.

          - `type: "redirect"`

  - `traces: TelemetryDestinationTraces`

    The destination's settings for the traces it receives.

    - `content_mode: TelemetryDestinationContentMode`

      What the exported spans contain.

      - `"metadata_only"`

        The spans contain identifiers, timing, status, token counts, and similar metadata. They don't contain prompt text, completion text, or tool inputs and outputs.

      - `"content"`

        The spans contain the same metadata as `metadata_only`, plus message and tool content.

        An organization with a data-handling restriction, such as one under HIPAA, can't choose this mode. The API exports only metadata for such an organization, even to a destination whose `content_mode` is already `content`.

    - `enabled: boolean`

      Whether the destination receives traces. A destination whose `enabled` is `false` keeps its other settings.

    - `endpoint_url: string or null`

      The full URL that the API posts traces to, exactly as registered, or `null` if the destination doesn't have one.

      When it is `null`, the API posts traces to the destination's `endpoint_url` with `/v1/traces` appended.

    - `max_content_bytes: number or null`

      The maximum number of bytes of content that one exported span can contain, or `null` if only the API's maximum applies.

      Content means model prompts and responses, and tool inputs and outputs. The API shortens longer content to this size before it delivers the span. A destination whose `content_mode` is `metadata_only` keeps this value, which takes effect once `content_mode` is `content`.

      format: int32

  - `updated_at: string`

    Time of the last change to the destination's configuration or state. Changes to `delivery_health` don't change it.

    An update that sets a header value always changes it, even when the value is the same as before. Adding a single workspace to the destination's list, or removing one from it, doesn't change it, but an update of the destination that changes the list does.

    format: date-time

  - `workspaces: TelemetryDestinationWorkspaces`

    Which of the organization's workspaces the destination covers.

    - `TelemetryDestinationWorkspacesAll object`

      The destination covers every workspace of the organization, including the default workspace, archived workspaces, and workspaces created later. It doesn't have a list.

      - `type: "all"`

    - `TelemetryDestinationWorkspacesInclude object`

      The destination covers the workspaces on its list, and no others.

      - `type: "include"`

    - `TelemetryDestinationWorkspacesExclude object`

      The destination covers every workspace of the organization except the workspaces on its list. A workspace created later is covered until it is added to the list.

      - `type: "exclude"`
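
Because a successful delivery doesn't clear `last_error`, reading `delivery_health` means comparing the two timestamps. A minimal sketch follows. The helper `delivery_status` and its labels are hypothetical, and it assumes both timestamps are in UTC with the same number of fractional digits, so that they sort as strings.

```bash
# Hypothetical helper: delivery_status LAST_ERROR_AT LAST_SUCCESS_AT
# An empty string stands for null.
delivery_status() {
  local error_at="$1" success_at="$2"
  if [ -z "$error_at" ] && [ -z "$success_at" ]; then
    echo "no deliveries yet"
  elif [ -z "$error_at" ]; then
    echo "healthy"    # No delivery has failed yet.
  elif [ -n "$success_at" ] && [ "$success_at" \> "$error_at" ]; then
    echo "recovered"  # Assumption: same-format UTC timestamps sort as strings.
  else
    echo "failing"    # No success since the most recent failure.
  fi
}

delivery_status "2019-12-27T18:11:19.117Z" "2019-12-27T18:15:00.000Z"  # recovered
delivery_status "2019-12-27T18:11:19.117Z" ""                          # failing
```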
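
The three reasons the API itself can set in `state.reason` differ in what failed and for how long. This sketch models that choice and is not the API's implementation. The helper `reason_after_failure` and the `none` label are hypothetical, the `yes` or `no` argument stands in for the unpublished threshold, and the sketch assumes the example `last_error` messages identify the failure type.

```bash
# Hypothetical model: reason_after_failure LAST_ERROR PAST_THRESHOLD
# PAST_THRESHOLD is "yes" when deliveries failed, with no success in between,
# for longer than the threshold that Anthropic configures.
reason_after_failure() {
  case "$1" in
    "redirect (status 3"*) echo "redirect"; return 0 ;;  # One 3xx answer is enough.
  esac
  if [ "$2" != yes ]; then
    echo "none"  # The destination stays enabled.
  elif [ "$1" = "invalid address" ]; then
    echo "invalid_address"
  else
    echo "sustained_failure"  # Includes temporary DNS failures.
  fi
}

reason_after_failure "redirect (status 301)" no   # redirect
reason_after_failure "invalid address" no         # none
reason_after_failure "temporary DNS failure" yes  # sustained_failure
```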

### Example

```bash
curl https://api.anthropic.com/v1/organizations/telemetry_destinations \
    -H 'Content-Type: application/json' \
    -H 'anthropic-version: 2026-10-21' \
    -H "Authorization: Bearer $ANTHROPIC_API_KEY" \
    -d '{
          "endpoint_url": "https://gateway.example.com",
          "workspaces": {
            "type": "all"
          }
        }'
```

#### Response (200)

```json
{
  "id": "id",
  "created_at": "2019-12-27T18:11:19.117Z",
  "delivery_health": {
    "traces": {
      "last_error": "last_error",
      "last_error_at": "2019-12-27T18:11:19.117Z",
      "last_success_at": "2019-12-27T18:11:19.117Z"
    }
  },
  "display_name": "display_name",
  "endpoint_url": "endpoint_url",
  "header_names": [
    "string"
  ],
  "state": {
    "type": "enabled"
  },
  "traces": {
    "content_mode": "metadata_only",
    "enabled": true,
    "endpoint_url": "endpoint_url",
    "max_content_bytes": 0
  },
  "type": "telemetry_destination",
  "updated_at": "2019-12-27T18:11:19.117Z",
  "workspaces": {
    "type": "all"
  }
}
```
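
### Example (headers, workspace list, and trace settings)

This sketch sends the optional body parameters in one request. The function name, `COLLECTOR_TOKEN`, `WORKSPACE_ID`, the display name, and the `/ingest/traces` path are hypothetical. It assumes 4,096 bytes is within the API's maximum for `max_content_bytes` and that the organization is allowed to choose `content`.

```bash
# Hypothetical wrapper. Assumption: COLLECTOR_TOKEN and WORKSPACE_ID contain
# no quotes or backslashes, because they are inserted into the JSON unescaped.
create_destination() {
  # "-d @-" makes curl read the request body from the here-document.
  curl https://api.anthropic.com/v1/organizations/telemetry_destinations \
      -H 'Content-Type: application/json' \
      -H 'anthropic-version: 2026-10-21' \
      -H "Authorization: Bearer $ANTHROPIC_API_KEY" \
      -d @- <<EOF
{
  "endpoint_url": "https://gateway.example.com",
  "display_name": "Production collector",
  "headers": {"authorization": "Bearer $COLLECTOR_TOKEN"},
  "workspaces": {"type": "include", "workspace_ids": ["$WORKSPACE_ID"]},
  "traces": {
    "content_mode": "content",
    "endpoint_url": "https://gateway.example.com/ingest/traces",
    "max_content_bytes": 4096
  }
}
EOF
}
```

Set the three variables, then run `create_destination`. The two URLs share a scheme, host, and port, as `traces.endpoint_url` requires. The response lists the header in `header_names` but never returns its value.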

### Example (Claude Platform on AWS)

```bash
curl "https://aws-external-anthropic.$AWS_REGION.api.aws/v1/organizations/telemetry_destinations" \
    -H 'Content-Type: application/json' \
    -H 'anthropic-version: 2026-10-21' \
    --aws-sigv4 "aws:amz:$AWS_REGION:aws-external-anthropic" \
    --user "$AWS_ACCESS_KEY_ID:$AWS_SECRET_ACCESS_KEY" \
    -H "x-amz-security-token: $AWS_SESSION_TOKEN" \
    -H "anthropic-workspace-id: $ANTHROPIC_AWS_WORKSPACE_ID" \
    -d '{
          "endpoint_url": "https://gateway.example.com",
          "workspaces": {
            "type": "all"
          }
        }'
```

### Example (Google Cloud, Anthropic managed)

```bash
curl "https://claude.googleapis.com/v1/projects/$ANTHROPIC_GOOGLE_CLOUD_PROJECT/locations/global/claudeOrganization/invoke/v1/organizations/telemetry_destinations" \
    -H 'Content-Type: application/json' \
    -H 'anthropic-version: 2026-10-21' \
    -H "Authorization: Bearer $(gcloud auth application-default print-access-token)" \
    -d '{
          "endpoint_url": "https://gateway.example.com",
          "workspaces": {
            "type": "all"
          }
        }'
```

## List Telemetry Destinations

**GET** `/v1/organizations/telemetry_destinations`

List the organization's destinations, newest first, optionally only those that cover given workspaces.

See the [OpenTelemetry export guide](https://platform.claude.com/docs/en/manage-claude/opentelemetry/api?sdk=http) to learn more about destinations.

### Query parameters

- `limit: optional number`

  Number of destinations to return per page, between 1 and 1,000. Defaults to 20.

  format: int32

- `page: optional string`

  Opaque cursor from a previous response's `next_page`. Leave it out to get the first page.

- `"workspace_ids[]": optional array of string`

  Return only the destinations that cover at least one of these workspaces (`wrkspc_...`).

  Send at most 100 IDs, as `workspace_ids[]`. A destination covers a workspace when its `workspaces.type` is `all`, when its `include` list has the workspace, or when its `exclude` list doesn't have it. Both enabled and disabled destinations can match. An ID that doesn't belong to one of the organization's workspaces doesn't match any destination, not even one whose type is `all`.
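
The coverage rule and the filter request can be sketched as follows. The helpers `covers` and `list_covering` and the IDs `wrkspc_a` and `wrkspc_b` are hypothetical. The sketch assumes one `workspace_ids[]` parameter per ID, and `covers` assumes the ID belongs to the organization.

```bash
# Hypothetical model: covers TYPE "SPACE-SEPARATED LIST" WORKSPACE_ID
# Succeeds when a destination with this type and list covers the workspace.
covers() {
  local listed=no
  case " $2 " in *" $3 "*) listed=yes ;; esac
  case "$1" in
    all) return 0 ;;
    include) [ "$listed" = yes ] ;;
    exclude) [ "$listed" = no ] ;;
    *) return 1 ;;
  esac
}

# Hypothetical wrapper: list_covering WORKSPACE_ID...
list_covering() {
  local id
  # Assumption: one query parameter per ID. %5B%5D is the URL-encoded "[]".
  for id in "$@"; do
    shift
    set -- "$@" --data-urlencode "workspace_ids%5B%5D=$id"
  done
  # -G sends the parameters in the query string of a GET request.
  curl -G https://api.anthropic.com/v1/organizations/telemetry_destinations \
      -H 'anthropic-version: 2026-10-21' \
      -H "Authorization: Bearer $ANTHROPIC_API_KEY" \
      "$@"
}

covers exclude "wrkspc_a" wrkspc_b && echo "covered"  # covered
```

For example, `list_covering wrkspc_a wrkspc_b` asks for the destinations that cover at least one of the two workspaces.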

### Headers

- `"anthropic-version": optional string`

  The version of the Claude API you want to use.

  Read more about [versioning and our version history](https://platform.claude.com/docs/en/api/versioning?sdk=http).

### Returns

- `data: array of TelemetryDestination`

  Destinations on this page, newest first.

  - `type: "telemetry_destination"`

  - `id: string`

    The unique ID of the destination (`tdst_...`).

  - `created_at: string`

    Time the destination was created.

    format: date-time

  - `delivery_health: TelemetryDestinationDeliveryHealth`

    The most recent delivery results for this destination.

    - `traces: TelemetryDestinationSignalDeliveryHealth`

      The most recent results of span deliveries to this destination.

      - `last_error: string or null`

        A message that describes the most recent failed delivery to the destination, or `null` if no delivery has failed yet.

        Examples are `temporary DNS failure`, `TLS failure`, `timeout`, `connection failure`, `invalid address`, `HTTP error (status 503)`, and `redirect (status 301)`. The message is `invalid address` both for a hostname that doesn't exist and for an address that isn't publicly routable. It never contains the endpoint's response body, a header value, a network address, or TLS details.

        `last_error` and `last_error_at` always change together. A later successful delivery doesn't clear them. If `last_success_at` is later than `last_error_at`, a delivery has succeeded since this failure.

        See the [OpenTelemetry export guide](https://platform.claude.com/docs/en/manage-claude/opentelemetry/api?sdk=http#delivery-errors) to learn the likely cause of each error.

      - `last_error_at: string or null`

        Time of the failure that `last_error` describes, or `null` if no delivery has failed yet. Changes together with `last_error`.

        format: date-time

      - `last_success_at: string or null`

        Time of the most recent successful delivery to the destination, or `null` if no delivery has succeeded yet.

        format: date-time

  - `display_name: string or null`

    Human-readable name for the destination, or `null` if none was set.

  - `endpoint_url: string`

    The base URL of the destination's OTLP/HTTP endpoint, exactly as registered.

    The API appends the per-signal path, such as `/v1/traces`, on delivery, unless `traces.endpoint_url` is set.

  - `header_names: array of string`

    Names of the registered request headers. Header values are write-only and are never returned.

  - `state: TelemetryDestinationState`

    Whether the destination receives deliveries.

    - `TelemetryDestinationStateEnabled object`

      The telemetry destination receives the spans of the workspaces that it covers.

      - `type: "enabled"`

    - `TelemetryDestinationStateDisabled object`

      The API doesn't deliver anything to the telemetry destination.

      Spans produced while it is disabled aren't delivered later.

      - `type: "disabled"`

      - `reason: TelemetryDestinationDisabledReason`

        Whether a caller or the API disabled the destination and, when the API did, why. Read-only.

        - `TelemetryDestinationDisabledReasonCaller object`

          A caller disabled the destination with an update that set `state` to `disabled`.

          - `type: "caller"`

        - `TelemetryDestinationDisabledReasonSustainedFailure object`

          The API disabled the destination because deliveries to it kept failing, with no successful delivery in between, for longer than a threshold. Anthropic configures the threshold, and it is not part of this contract. If the most recent failure was caused by an invalid address, the reason is `invalid_address` instead.

          - `type: "sustained_failure"`

        - `TelemetryDestinationDisabledReasonInvalidAddress object`

          The API disabled the destination because deliveries to it failed for longer than the `sustained_failure` threshold, and the most recent failure was caused by an invalid address.

          An address is invalid when the DNS answer says that the endpoint's hostname doesn't exist or doesn't have an address, or when the address that the API would connect to isn't publicly routable or is reserved, for example a loopback, link-local, private-network, or cloud-metadata address. The API doesn't connect to such an address. It retries the delivery a bounded number of times, as it does after a timeout.

          A DNS lookup that times out or returns a server failure counts as a temporary DNS failure, not an invalid address.

          - `type: "invalid_address"`

        - `TelemetryDestinationDisabledReasonRedirect object`

          The API disabled the destination because the endpoint answered a delivery with a 3xx status. Redirects are never followed, and one such answer disables the destination at once.

          - `type: "redirect"`

  - `traces: TelemetryDestinationTraces`

    The destination's settings for the traces it receives.

    - `content_mode: TelemetryDestinationContentMode`

      What the exported spans contain.

      - `"metadata_only"`

        The spans contain identifiers, timing, status, token counts, and similar metadata. They don't contain prompt text, completion text, or tool inputs and outputs.

      - `"content"`

        The spans contain the same metadata as `metadata_only`, plus message and tool content.

        An organization with a data-handling restriction, such as one under HIPAA, can't choose this mode. The API exports only metadata for such an organization, even to a destination whose `content_mode` is already `content`.

    - `enabled: boolean`

      Whether the destination receives traces. A destination whose `enabled` is `false` keeps its other settings.

    - `endpoint_url: string or null`

      The full URL that the API posts traces to, exactly as registered, or `null` if the destination doesn't have one.

      When it is `null`, the API posts traces to the destination's `endpoint_url` with `/v1/traces` appended.

    - `max_content_bytes: number or null`

      The maximum number of bytes of content that one exported span can contain, or `null` if only the API's maximum applies.

      Content means model prompts and responses, and tool inputs and outputs. The API shortens longer content to this size before it delivers the span. A destination whose `content_mode` is `metadata_only` keeps this value, which takes effect once `content_mode` is `content`.

      format: int32

  - `updated_at: string`

    Time of the last change to the destination's configuration or state. Changes to `delivery_health` don't change it.

    An update that sets a header value always changes it, even when the value is the same as before. Adding a single workspace to the destination's list, or removing one from it, doesn't change it, but an update of the destination that changes the list does.

    format: date-time

  - `workspaces: TelemetryDestinationWorkspaces`

    Which of the organization's workspaces the destination covers.

    - `TelemetryDestinationWorkspacesAll object`

      The destination covers every workspace of the organization, including the default workspace, archived workspaces, and workspaces created later. It doesn't have a list.

      - `type: "all"`

    - `TelemetryDestinationWorkspacesInclude object`

      The destination covers the workspaces on its list, and no others.

      - `type: "include"`

    - `TelemetryDestinationWorkspacesExclude object`

      The destination covers every workspace of the organization except the workspaces on its list. A workspace created later is covered until it is added to the list.

      - `type: "exclude"`

- `next_page: string or null`

  Cursor for the next page, or `null` on the last page.
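
To read every page, pass each `next_page` value back as `page` until it is `null`. A minimal sketch follows. The function `list_all_destinations` is hypothetical, and it extracts the cursor with `jq`.

```bash
# Hypothetical wrapper: list_all_destinations [LIMIT]
# Prints the JSON body of each page in order.
list_all_destinations() {
  local limit="${1:-20}" page="" body
  while :; do
    # The page parameter is sent only after the first request.
    body=$(curl -fsS -G https://api.anthropic.com/v1/organizations/telemetry_destinations \
        -H 'anthropic-version: 2026-10-21' \
        -H "Authorization: Bearer $ANTHROPIC_API_KEY" \
        --data-urlencode "limit=$limit" \
        ${page:+--data-urlencode "page=$page"}) || return 1
    printf '%s\n' "$body"
    # A null cursor prints nothing, so page is empty.
    page=$(printf '%s\n' "$body" | jq -r '.next_page // empty')
    [ -n "$page" ] || break
  done
}
```

An organization has at most 10 destinations and the default `limit` is 20, so the loop matters mainly for a smaller limit, as in `list_all_destinations 5`.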

### Example

```bash
curl https://api.anthropic.com/v1/organizations/telemetry_destinations \
    -H 'anthropic-version: 2026-10-21' \
    -H "Authorization: Bearer $ANTHROPIC_API_KEY"
```

#### Response (200)

```json
{
  "data": [
    {
      "id": "id",
      "created_at": "2019-12-27T18:11:19.117Z",
      "delivery_health": {
        "traces": {
          "last_error": "last_error",
          "last_error_at": "2019-12-27T18:11:19.117Z",
          "last_success_at": "2019-12-27T18:11:19.117Z"
        }
      },
      "display_name": "display_name",
      "endpoint_url": "endpoint_url",
      "header_names": [
        "string"
      ],
      "state": {
        "type": "enabled"
      },
      "traces": {
        "content_mode": "metadata_only",
        "enabled": true,
        "endpoint_url": "endpoint_url",
        "max_content_bytes": 0
      },
      "type": "telemetry_destination",
      "updated_at": "2019-12-27T18:11:19.117Z",
      "workspaces": {
        "type": "all"
      }
    }
  ],
  "next_page": "next_page"
}
```

### Example (Claude Platform on AWS)

```bash
curl "https://aws-external-anthropic.$AWS_REGION.api.aws/v1/organizations/telemetry_destinations" \
    -H 'anthropic-version: 2026-10-21' \
    --aws-sigv4 "aws:amz:$AWS_REGION:aws-external-anthropic" \
    --user "$AWS_ACCESS_KEY_ID:$AWS_SECRET_ACCESS_KEY" \
    -H "x-amz-security-token: $AWS_SESSION_TOKEN" \
    -H "anthropic-workspace-id: $ANTHROPIC_AWS_WORKSPACE_ID"
```

### Example (Google Cloud, Anthropic managed)

```bash
curl "https://claude.googleapis.com/v1/projects/$ANTHROPIC_GOOGLE_CLOUD_PROJECT/locations/global/claudeOrganization/invoke/v1/organizations/telemetry_destinations" \
    -H 'anthropic-version: 2026-10-21' \
    -H "Authorization: Bearer $(gcloud auth application-default print-access-token)"
```

## Retrieve a Telemetry Destination

**GET** `/v1/organizations/telemetry_destinations/{destination_id}`

Read a destination's configuration, state, and most recent delivery results.

See the [OpenTelemetry export guide](https://platform.claude.com/docs/en/manage-claude/opentelemetry/api?sdk=http#delivery-and-health) to learn how the API delivers spans and when it disables a destination.

### Path parameters

- `destination_id: string`

  ID of the destination (`tdst_...`).

### Headers

- `"anthropic-version": optional string`

  The version of the Claude API you want to use.

  Read more about [versioning and our version history](https://platform.claude.com/docs/en/api/versioning?sdk=http).

### Returns

- `TelemetryDestination object`

  An OpenTelemetry destination: an OTLP/HTTP endpoint, the request headers sent with every delivery to it, what the exported spans contain, and which workspaces it covers. A destination belongs to an organization. A workspace's spans go to every enabled destination that covers it.

  - `type: "telemetry_destination"`

  - `id: string`

    The unique ID of the destination (`tdst_...`).

  - `created_at: string`

    Time the destination was created.

    format: date-time

  - `delivery_health: TelemetryDestinationDeliveryHealth`

    The most recent delivery results for this destination.

    - `traces: TelemetryDestinationSignalDeliveryHealth`

      The most recent results of span deliveries to this destination.

      - `last_error: string or null`

        A message that describes the most recent failed delivery to the destination, or `null` if no delivery has failed yet.

        Examples are `temporary DNS failure`, `TLS failure`, `timeout`, `connection failure`, `invalid address`, `HTTP error (status 503)`, and `redirect (status 301)`. The message is `invalid address` both for a hostname that doesn't exist and for an address that isn't publicly routable. It never contains the endpoint's response body, a header value, a network address, or TLS details.

        `last_error` and `last_error_at` always change together. A later successful delivery doesn't clear them. If `last_success_at` is later than `last_error_at`, a delivery has succeeded since this failure.

        See the [OpenTelemetry export guide](https://platform.claude.com/docs/en/manage-claude/opentelemetry/api?sdk=http#delivery-errors) to learn the likely cause of each error.

      - `last_error_at: string or null`

        Time of the failure that `last_error` describes, or `null` if no delivery has failed yet. Changes together with `last_error`.

        format: date-time

      - `last_success_at: string or null`

        Time of the most recent successful delivery to the destination, or `null` if no delivery has succeeded yet.

        format: date-time

  - `display_name: string or null`

    Human-readable name for the destination, or `null` if none was set.

  - `endpoint_url: string`

    The base URL of the destination's OTLP/HTTP endpoint, exactly as registered.

    The API appends the per-signal path, such as `/v1/traces`, on delivery, unless `traces.endpoint_url` is set.

  - `header_names: array of string`

    Names of the registered request headers. Header values are write-only and are never returned.

  - `state: TelemetryDestinationState`

    Whether the destination receives deliveries.

    - `TelemetryDestinationStateEnabled object`

      The telemetry destination receives the spans of the workspaces that it covers.

      - `type: "enabled"`

    - `TelemetryDestinationStateDisabled object`

      The API doesn't deliver anything to the telemetry destination.

      Spans produced while it is disabled aren't delivered later.

      - `type: "disabled"`

      - `reason: TelemetryDestinationDisabledReason`

        Whether a caller or the API disabled the destination and, when the API did, why. Read-only.

        - `TelemetryDestinationDisabledReasonCaller object`

          A caller disabled the destination with an update that set `state` to `disabled`.

          - `type: "caller"`

        - `TelemetryDestinationDisabledReasonSustainedFailure object`

          The API disabled the destination because deliveries to it kept failing, with no successful delivery in between, for longer than a threshold. Anthropic configures the threshold, and it is not part of this contract. If the most recent failure was caused by an invalid address, the reason is `invalid_address` instead.

          - `type: "sustained_failure"`

        - `TelemetryDestinationDisabledReasonInvalidAddress object`

          The API disabled the destination because deliveries to it failed for longer than the `sustained_failure` threshold, and the most recent failed delivery failed with an invalid address.

          An address is invalid when the DNS answer says that the endpoint's hostname doesn't exist or doesn't have an address. It is also invalid when the address that the API would connect to isn't publicly routable or is reserved, for example a loopback, link-local, private-network, or cloud-metadata address. The API doesn't connect to such an address. It retries the delivery a bounded number of times, as it does after a timeout.

          A DNS lookup that times out or ends in a server failure is a temporary DNS failure, not an invalid address.

          - `type: "invalid_address"`

        - `TelemetryDestinationDisabledReasonRedirect object`

          The API disabled the destination because the endpoint answered a delivery with a 3xx status. Redirects are never followed, and one such answer disables the destination at once.

          - `type: "redirect"`

  - `traces: TelemetryDestinationTraces`

    The destination's settings for the traces it receives.

    - `content_mode: TelemetryDestinationContentMode`

      What the exported spans contain.

      - `"metadata_only"`

        The spans contain identifiers, timing, status, token counts, and similar metadata. They don't contain prompt text, completion text, or tool inputs and outputs.

      - `"content"`

        The spans contain the same metadata as `metadata_only`, plus message and tool content.

        An organization with a data-handling restriction, such as under HIPAA, can't choose this mode. The API exports only metadata for such an organization, even to a destination that already has `content`.

    - `enabled: boolean`

      Whether the destination receives traces. A destination whose `enabled` is `false` keeps its other settings.

    - `endpoint_url: string or null`

      The full URL that the API posts traces to, exactly as registered, or `null` if the destination doesn't have one.

      When it is `null`, the API posts traces to the destination's `endpoint_url` with `/v1/traces` appended.

    - `max_content_bytes: number or null`

      The most bytes of content that one exported span can contain, or `null` if only the API's maximum applies.

      Content means model prompts and responses, and tool inputs and outputs. The API shortens longer content to this size before it delivers the span. A destination whose `content_mode` is `metadata_only` keeps this value, but the value applies only once `content_mode` is `content`.

      format: int32

  - `updated_at: string`

    Time of the last change to the destination's configuration or state. Changes to `delivery_health` don't change it.

    An update that sets a header value always changes `updated_at`, even when the value is the same as before. An update that changes the workspace list also changes it, but adding or removing a single workspace on the list doesn't.

    format: date-time

  - `workspaces: TelemetryDestinationWorkspaces`

    Which of the organization's workspaces the destination covers.

    - `TelemetryDestinationWorkspacesAll object`

      The destination covers every workspace of the organization, including the default workspace, archived workspaces, and workspaces created later. It doesn't have a list.

      - `type: "all"`

    - `TelemetryDestinationWorkspacesInclude object`

      The destination covers the workspaces on its list, and no others.

      - `type: "include"`

    - `TelemetryDestinationWorkspacesExclude object`

      The destination covers every workspace of the organization except the workspaces on its list. A workspace created later is covered until it is added to the list.

      - `type: "exclude"`
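
The two `endpoint_url` fields together decide where traces go. The following is a minimal sketch of that rule, to help you check a destination against your collector's routes. The `traces_url` helper and the example URLs are hypothetical.

```bash
# Hypothetical helper: print the URL that traces would be posted to.
# $1: the destination's endpoint_url
# $2: traces.endpoint_url, or an empty string when it is null
traces_url() {
  if [ -n "${2:-}" ]; then
    # A traces URL is used exactly as registered, with nothing appended.
    printf '%s\n' "$2"
  else
    printf '%s/v1/traces\n' "$1"
  fi
}

traces_url 'https://gateway.example.com/otlp' ''
# https://gateway.example.com/otlp/v1/traces
traces_url 'https://gateway.example.com' 'https://gateway.example.com/ingest'
# https://gateway.example.com/ingest
```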

### Example

```bash
curl https://api.anthropic.com/v1/organizations/telemetry_destinations/$DESTINATION_ID \
    -H 'anthropic-version: 2026-10-21' \
    -H "Authorization: Bearer $ANTHROPIC_API_KEY"
```

#### Response (200)

```json
{
  "id": "id",
  "created_at": "2019-12-27T18:11:19.117Z",
  "delivery_health": {
    "traces": {
      "last_error": "last_error",
      "last_error_at": "2019-12-27T18:11:19.117Z",
      "last_success_at": "2019-12-27T18:11:19.117Z"
    }
  },
  "display_name": "display_name",
  "endpoint_url": "endpoint_url",
  "header_names": [
    "string"
  ],
  "state": {
    "type": "enabled"
  },
  "traces": {
    "content_mode": "metadata_only",
    "enabled": true,
    "endpoint_url": "endpoint_url",
    "max_content_bytes": 0
  },
  "type": "telemetry_destination",
  "updated_at": "2019-12-27T18:11:19.117Z",
  "workspaces": {
    "type": "all"
  }
}
```
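
A successful delivery doesn't clear `last_error`, so a non-null error alone doesn't mean that deliveries are failing now. One way to read `delivery_health.traces` is to compare the two timestamps, as in this sketch. The `traces_health` helper, its labels, and the sample times are hypothetical. It assumes that both timestamps are in UTC with the same precision, so that text order matches time order.

```bash
# Hypothetical helper: summarize delivery_health.traces.
# $1: last_error_at, or an empty string when it is null
# $2: last_success_at, or an empty string when it is null
traces_health() {
  if [ -z "$1" ] && [ -z "$2" ]; then
    echo 'no results yet'
  elif [ -z "$1" ]; then
    echo 'healthy'
  elif [ -z "$2" ]; then
    echo 'failing'
  else
    # Assumption: same-format UTC timestamps sort in time order as text.
    latest=$(printf '%s\n%s\n' "$1" "$2" | LC_ALL=C sort | tail -n 1)
    if [ "$latest" = "$2" ] && [ "$1" != "$2" ]; then
      echo 'recovered'
    else
      echo 'failing'
    fi
  fi
}

traces_health '2019-12-27T18:11:19.117Z' '2019-12-27T18:20:00.000Z'
# recovered
```

If you have `jq`, a filter such as `jq -r '.delivery_health.traces.last_error_at // ""'` turns a `null` timestamp into the empty string that the helper expects.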

### Example (Claude Platform on AWS)

```bash
curl https://aws-external-anthropic.$AWS_REGION.api.aws/v1/organizations/telemetry_destinations/$DESTINATION_ID \
    -H 'anthropic-version: 2026-10-21' \
    --aws-sigv4 "aws:amz:$AWS_REGION:aws-external-anthropic" \
    --user "$AWS_ACCESS_KEY_ID:$AWS_SECRET_ACCESS_KEY" \
    -H "x-amz-security-token: $AWS_SESSION_TOKEN" \
    -H "anthropic-workspace-id: $ANTHROPIC_AWS_WORKSPACE_ID"
```

### Example (Google Cloud, Anthropic managed)

```bash
curl https://claude.googleapis.com/v1/projects/$ANTHROPIC_GOOGLE_CLOUD_PROJECT/locations/global/claudeOrganization/invoke/v1/organizations/telemetry_destinations/$DESTINATION_ID \
    -H 'anthropic-version: 2026-10-21' \
    -H "Authorization: Bearer $(gcloud auth application-default print-access-token)"
```

## Update a Telemetry Destination

**POST** `/v1/organizations/telemetry_destinations/{destination_id}`

Change a telemetry destination's settings, its state, or which workspaces it covers.

Send at least one field. Omitted fields keep their stored values, with one exception: a change of the endpoint's hostname or port removes the registered headers. Only `display_name`, `traces`, `traces.endpoint_url`, `traces.content_mode`, `traces.max_content_bytes`, and individual `headers` values accept `null`.
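
Because a new hostname removes the registered headers, a move to another collector usually sends the new URL and its headers together. This minimal sketch does that for a single header and clears `traces.endpoint_url`, so that no traces URL points at the old host. The `move_endpoint_body` and `move_endpoint` helpers are hypothetical, and they assume that the arguments contain no characters that need JSON escaping.

```bash
# Hypothetical helper: build the update body.
# $1: new endpoint_url, $2: header name, $3: header value
# Assumption: no argument contains a quote, backslash, or control character.
move_endpoint_body() {
  printf '{"endpoint_url": "%s", "headers": {"%s": "%s"}, "traces": {"endpoint_url": null}}' \
    "$1" "$2" "$3"
}

# Hypothetical helper: send the new URL and header in one update request.
move_endpoint() {
  curl -sS "https://api.anthropic.com/v1/organizations/telemetry_destinations/$DESTINATION_ID" \
    -H 'Content-Type: application/json' \
    -H 'anthropic-version: 2026-10-21' \
    -H "Authorization: Bearer $ANTHROPIC_API_KEY" \
    -d "$(move_endpoint_body "$1" "$2" "$3")"
}
```

For example, `move_endpoint https://otel.example.com x-collector-key "$COLLECTOR_KEY"`, where the URL, the header name, and `COLLECTOR_KEY` are placeholders for your own values.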

If another request changes the destination while the update runs, the API returns a 409 `conflict_error`. Read the destination again, then retry the update.
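
The read-then-retry loop can be sketched as follows. The `update_with_retry` and `clear_display_name` helpers are hypothetical, and the limit of three attempts is an arbitrary choice, not an API rule.

```bash
# Hypothetical helper: read the destination, build a body, and update it.
# $1: name of a command that reads the current destination JSON on stdin
#     and prints the update body.
# Prints the last HTTP status and succeeds only when it is 200.
update_with_retry() {
  url="https://api.anthropic.com/v1/organizations/telemetry_destinations/$DESTINATION_ID"
  attempt=1
  while [ "$attempt" -le 3 ]; do  # Assumption: three attempts are enough.
    # Read the destination on every attempt, so the body uses fresh state.
    current=$(curl -sS --fail "$url" \
      -H 'anthropic-version: 2026-10-21' \
      -H "Authorization: Bearer $ANTHROPIC_API_KEY") || return 1
    body=$(printf '%s' "$current" | "$1") || return 1
    http_status=$(curl -sS -o /dev/null -w '%{http_code}' "$url" \
      -H 'Content-Type: application/json' \
      -H 'anthropic-version: 2026-10-21' \
      -H "Authorization: Bearer $ANTHROPIC_API_KEY" \
      -d "$body") || return 1
    # Only a 409 conflict is retried.
    [ "$http_status" = 409 ] || break
    attempt=$((attempt + 1))
  done
  echo "$http_status"
  [ "$http_status" = 200 ]
}

# Hypothetical body builder: ignores the current state and clears the name.
clear_display_name() {
  cat > /dev/null
  printf '{"display_name": null}'
}
```

Call it as `update_with_retry clear_display_name`. Passing a builder instead of a fixed body lets each retry take the other request's change into account.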

See the [OpenTelemetry export guide](https://platform.claude.com/docs/en/manage-claude/opentelemetry/api?sdk=http#delivery-and-health) to learn more about changing a destination.

### Path parameters

- `destination_id: string`

  ID of the destination (`tdst_...`).

### Headers

- `"anthropic-version": optional string`

  The version of the Claude API you want to use.

  Read more about versioning and our version history [here](https://platform.claude.com/docs/en/api/versioning?sdk=http).

### Body parameters

- `display_name: optional string or null`

  New human-readable name, 1 to 255 characters. `null` clears it.

- `endpoint_url: optional string`

  The new base URL of the destination's OTLP/HTTP endpoint. The same rules as on create apply.

  A change of hostname or port first removes every registered header, so send the headers for the new endpoint in the same request. When the destination has a `traces.endpoint_url`, such a change must also set `traces.endpoint_url` to a URL with the new hostname and port, or to `null`. A change of the path alone keeps the headers.

  maxLength: 2048

- `headers: optional map[string] or null`

  Headers to set or remove. The API merges them into the destination's headers by name.

  Names compare case-insensitively. A string value sets or replaces that header. A `null` value removes it. Headers that you omit don't change. The field itself can't be `null`.

  A request that sets a header value must also include `endpoint_url`. The current URL is accepted.

  The resulting set must stay within the same limits as on create. When the request sets a value, each stored value that it doesn't set counts as 4,096 bytes toward the 16,384-byte limit, because you can't read its real length. Four such values already reach the limit. To change one header of a destination that has four or more other headers, send the values of the others again in the same request.

- `state: optional TelemetryDestinationStateParams`

  Whether the destination receives deliveries after the update. The field can't be `null`.

  - `TelemetryDestinationStateEnabledParams object`

    Start deliveries to the telemetry destination again.

    This doesn't reset `delivery_health`.

    - `type: "enabled"`

  - `TelemetryDestinationStateDisabledParams object`

    Stop deliveries to the telemetry destination.

    Spans produced while it is disabled aren't delivered later. A destination that is already disabled keeps its `reason`.

    - `type: "disabled"`

- `traces: optional TelemetryDestinationTracesParams or null`

  The traces settings to change. Omitted settings keep their stored values.

  `null` sets every traces setting to its create default.

  - `content_mode: optional TelemetryDestinationContentMode or null`

    What the exported spans contain. Defaults to `metadata_only` on create.

    On update, `null` sets `metadata_only`.

    - `"metadata_only"`

      The spans contain identifiers, timing, status, token counts, and similar metadata. They don't contain prompt text, completion text, or tool inputs and outputs.

    - `"content"`

      The spans contain the same metadata as `metadata_only`, plus message and tool content.

      An organization with a data-handling restriction, such as under HIPAA, can't choose this mode. The API exports only metadata for such an organization, even to a destination that already has `content`.

  - `enabled: optional boolean`

    Whether the destination receives traces. Defaults to `true` on create. The field can't be `null`.

  - `endpoint_url: optional string or null`

    The full URL of your collector's traces endpoint, for a collector that takes traces on a path other than `/v1/traces`. The API posts traces to it exactly as given and appends nothing.

    The same rules as for the destination's `endpoint_url` apply, except that any path is allowed. It must have the same scheme, host, and port as the destination's `endpoint_url`. At most 2,048 characters.

    On create, `null` is the same as leaving it out. On update, `null` removes it. The API then posts traces to the destination's `endpoint_url` with `/v1/traces` appended. A change of this URL alone keeps the registered headers.

    maxLength: 2048

  - `max_content_bytes: optional number or null`

    The most bytes of content that one exported span can contain, from 1 up to the API's maximum. `null` sets no bound, so only the API's maximum applies.

    On create, leaving it out is the same as `null`. The error for a value above the maximum states the maximum.

    format: int32

- `workspaces: optional TelemetryDestinationWorkspacesParams`

  The new workspace scope, in the same form as on create. The field can't be `null`.

  The API refuses an update that changes the type or sends `workspace_ids` while the destination's list has more than 750 workspaces.

  - `TelemetryDestinationWorkspacesAllParams object`

    Cover every workspace of the organization. Doesn't take `workspace_ids`.

    An update that sets `all` empties the destination's workspace list.

    - `type: "all"`

  - `TelemetryDestinationWorkspacesIncludeParams object`

    Cover only the workspaces on the list.

    - `type: "include"`

    - `workspace_ids: optional array of string`

      The IDs of the workspaces on the destination's list (`wrkspc_...`). At most 100 per request.

      On create, these workspaces become the destination's list. If you leave `workspace_ids` out, the list starts empty. If the API refuses one of the IDs, it doesn't create the destination.

      On update, `workspace_ids` replaces the whole list. A workspace that stays on the list keeps its entry and its `created_at`. An empty array empties the list.

      If you leave `workspace_ids` out and the type stays the same, the list doesn't change. If you leave it out and the type changes, the new list starts empty. After a change to `include` without `workspace_ids`, the destination doesn't cover any workspace until one is added. After a change to `exclude` without `workspace_ids`, it covers every workspace.

      An ID sent more than once is added once. An archived workspace can't be added to a list. An update can keep an archived workspace that is already on the list.

  - `TelemetryDestinationWorkspacesExcludeParams object`

    Cover every workspace of the organization except the workspaces on the list.

    - `type: "exclude"`

    - `workspace_ids: optional array of string`

      The IDs of the workspaces on the destination's list (`wrkspc_...`). At most 100 per request.

      On create, these workspaces become the destination's list. If you leave `workspace_ids` out, the list starts empty. If the API refuses one of the IDs, it doesn't create the destination.

      On update, `workspace_ids` replaces the whole list. A workspace that stays on the list keeps its entry and its `created_at`. An empty array empties the list.

      If you leave `workspace_ids` out and the type stays the same, the list doesn't change. If you leave it out and the type changes, the new list starts empty. After a change to `include` without `workspace_ids`, the destination doesn't cover any workspace until one is added. After a change to `exclude` without `workspace_ids`, it covers every workspace.

      An ID sent more than once is added once. An archived workspace can't be added to a list. An update can keep an archived workspace that is already on the list.
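
The `workspaces` rules above can be modeled locally to predict the list that an update leaves behind. This is a sketch of those rules, not the API's implementation. The `list_after_update` helper and the workspace IDs are hypothetical, and the checks for archived workspaces and list size are left out.

```bash
# Hypothetical helper: print the workspace list after an update.
# $1: current type, $2: current list (space-separated IDs)
# $3: new type, $4: workspace_ids (omit the argument to omit the field)
list_after_update() {
  if [ "$3" = all ]; then
    # Setting `all` empties the list.
    echo ''
  elif [ "$#" -ge 4 ]; then
    # workspace_ids replaces the whole list, and duplicates are added once.
    # $4 is unquoted on purpose, to split it into one ID per line.
    printf '%s\n' $4 | awk '!seen[$0]++' | paste -s -d ' ' -
  elif [ "$1" = "$3" ]; then
    # Same type and no workspace_ids: the list doesn't change.
    echo "$2"
  else
    # New type and no workspace_ids: the new list starts empty.
    echo ''
  fi
}

list_after_update include 'wrkspc_a wrkspc_b' include 'wrkspc_b wrkspc_c wrkspc_c'
# wrkspc_b wrkspc_c
list_after_update include 'wrkspc_a wrkspc_b' include
# wrkspc_a wrkspc_b
```

An empty result means opposite things for the two list types: `include` then covers no workspace, and `exclude` covers every workspace.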

### Returns

- `TelemetryDestination object`

  An OpenTelemetry destination: an OTLP/HTTP endpoint, the request headers sent with every delivery to it, what the exported spans contain, and which workspaces it covers. A destination belongs to an organization. A workspace's spans go to every enabled destination that covers it.

  - `type: "telemetry_destination"`

  - `id: string`

    The unique ID of the destination (`tdst_...`).

  - `created_at: string`

    Time the destination was created.

    format: date-time

  - `delivery_health: TelemetryDestinationDeliveryHealth`

    The most recent delivery results for this destination.

    - `traces: TelemetryDestinationSignalDeliveryHealth`

      The most recent results of span deliveries to this destination.

      - `last_error: string or null`

        A message that describes the most recent failed delivery to the destination, or `null` if no delivery has failed yet.

        Examples are `temporary DNS failure`, `TLS failure`, `timeout`, `connection failure`, `invalid address`, `HTTP error (status 503)`, and `redirect (status 301)`. The message is `invalid address` both for a hostname that doesn't exist and for an address that isn't publicly routable. It never contains the endpoint's response body, a header value, a network address, or TLS details.

        `last_error` and `last_error_at` always change together. A later successful delivery doesn't clear them. If `last_success_at` is later than `last_error_at`, a delivery has succeeded since this failure.

        See the [OpenTelemetry export guide](https://platform.claude.com/docs/en/manage-claude/opentelemetry/api?sdk=http#delivery-errors) to learn the likely cause of each error.

      - `last_error_at: string or null`

        Time of the failure that `last_error` describes, or `null` if no delivery has failed yet. Changes together with `last_error`.

        format: date-time

      - `last_success_at: string or null`

        Time of the most recent successful delivery to the destination, or `null` if no delivery has succeeded yet.

        format: date-time

  - `display_name: string or null`

    Human-readable name for the destination, or `null` if none is set.

  - `endpoint_url: string`

    The base URL of the destination's OTLP/HTTP endpoint, exactly as registered.

    The API appends the per-signal path, such as `/v1/traces`, on delivery, unless `traces.endpoint_url` is set.

  - `header_names: array of string`

    Names of the registered request headers. Header values are write-only and are never returned.

  - `state: TelemetryDestinationState`

    Whether the destination receives deliveries.

    - `TelemetryDestinationStateEnabled object`

      The telemetry destination receives the spans of the workspaces that it covers.

      - `type: "enabled"`

    - `TelemetryDestinationStateDisabled object`

      The API doesn't deliver anything to the telemetry destination.

      Spans produced while it is disabled aren't delivered later.

      - `type: "disabled"`

      - `reason: TelemetryDestinationDisabledReason`

        Who disabled the destination: a caller or the API. When the API disabled it, the type also says why. Read-only.

        - `TelemetryDestinationDisabledReasonCaller object`

          A caller disabled the destination with an update that set `state` to `disabled`.

          - `type: "caller"`

        - `TelemetryDestinationDisabledReasonSustainedFailure object`

          The API disabled the destination because deliveries to it kept failing, with no successful delivery in between, for longer than a threshold. Anthropic configures the threshold, and it is not part of this contract.

          If the most recent failed delivery failed with an invalid address, the reason is `invalid_address` instead.

          - `type: "sustained_failure"`

        - `TelemetryDestinationDisabledReasonInvalidAddress object`

          The API disabled the destination because deliveries to it failed for longer than the `sustained_failure` threshold, and the most recent failed delivery failed with an invalid address.

          An address is invalid when the DNS answer says that the endpoint's hostname doesn't exist or doesn't have an address. It is also invalid when the address that the API would connect to isn't publicly routable or is reserved, for example a loopback, link-local, private-network, or cloud-metadata address. The API doesn't connect to such an address. It retries the delivery a bounded number of times, as it does after a timeout.

          A DNS lookup that times out or ends in a server failure is a temporary DNS failure, not an invalid address.

          - `type: "invalid_address"`

        - `TelemetryDestinationDisabledReasonRedirect object`

          The API disabled the destination because the endpoint answered a delivery with a 3xx status. Redirects are never followed, and one such answer disables the destination at once.

          - `type: "redirect"`

  - `traces: TelemetryDestinationTraces`

    The destination's settings for the traces it receives.

    - `content_mode: TelemetryDestinationContentMode`

      What the exported spans contain.

      - `"metadata_only"`

        The spans contain identifiers, timing, status, token counts, and similar metadata. They don't contain prompt text, completion text, or tool inputs and outputs.

      - `"content"`

        The spans contain the same metadata as `metadata_only`, plus message and tool content.

        An organization with a data-handling restriction, such as under HIPAA, can't choose this mode. The API exports only metadata for such an organization, even to a destination that already has `content`.

    - `enabled: boolean`

      Whether the destination receives traces. A destination whose `enabled` is `false` keeps its other settings.

    - `endpoint_url: string or null`

      The full URL that the API posts traces to, exactly as registered, or `null` if the destination doesn't have one.

      When it is `null`, the API posts traces to the destination's `endpoint_url` with `/v1/traces` appended.

    - `max_content_bytes: number or null`

      The most bytes of content that one exported span can contain, or `null` if only the API's maximum applies.

      Content means model prompts and responses, and tool inputs and outputs. The API shortens longer content to this size before it delivers the span. A destination whose `content_mode` is `metadata_only` keeps this value, but the value applies only once `content_mode` is `content`.

      format: int32

  - `updated_at: string`

    Time of the last change to the destination's configuration or state. Changes to `delivery_health` don't change it.

    An update that sets a header value always changes `updated_at`, even when the value is the same as before. An update that changes the workspace list also changes it, but adding or removing a single workspace on the list doesn't.

    format: date-time

  - `workspaces: TelemetryDestinationWorkspaces`

    Which of the organization's workspaces the destination covers.

    - `TelemetryDestinationWorkspacesAll object`

      The destination covers every workspace of the organization, including the default workspace, archived workspaces, and workspaces created later. It doesn't have a list.

      - `type: "all"`

    - `TelemetryDestinationWorkspacesInclude object`

      The destination covers the workspaces on its list, and no others.

      - `type: "include"`

    - `TelemetryDestinationWorkspacesExclude object`

      The destination covers every workspace of the organization except the workspaces on its list. A workspace created later is covered until it is added to the list.

      - `type: "exclude"`
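
The three workspace types reduce to a small membership check, sketched here. The `covers` helper and the workspace IDs are hypothetical. The object above reports only the type, so the sketch assumes that you already have the destination's list from elsewhere.

```bash
# Hypothetical helper: succeed when the destination covers a workspace.
# $1: workspaces.type, $2: the list (space-separated IDs), $3: workspace ID
# Assumption: the caller obtained the list separately.
covers() {
  # Pad with spaces so that only whole IDs match.
  case " $2 " in
    *" $3 "*) listed=yes ;;
    *) listed=no ;;
  esac
  case $1 in
    all) return 0 ;;
    include) [ "$listed" = yes ] ;;
    exclude) [ "$listed" = no ] ;;
    *) echo "unknown type: $1" >&2; return 2 ;;
  esac
}

# A workspace created later isn't on the list, so `exclude` covers it.
if covers exclude 'wrkspc_a' wrkspc_new; then echo covered; fi
# covered
```

Coverage alone isn't enough for delivery: the destination's `state` must also be `enabled`, and `traces.enabled` must be `true`.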

### Example

```bash
curl https://api.anthropic.com/v1/organizations/telemetry_destinations/$DESTINATION_ID \
    -H 'Content-Type: application/json' \
    -H 'anthropic-version: 2026-10-21' \
    -H "Authorization: Bearer $ANTHROPIC_API_KEY" \
    -d '{}'
```

#### Response (200)

```json
{
  "id": "id",
  "created_at": "2019-12-27T18:11:19.117Z",
  "delivery_health": {
    "traces": {
      "last_error": "last_error",
      "last_error_at": "2019-12-27T18:11:19.117Z",
      "last_success_at": "2019-12-27T18:11:19.117Z"
    }
  },
  "display_name": "display_name",
  "endpoint_url": "endpoint_url",
  "header_names": [
    "string"
  ],
  "state": {
    "type": "enabled"
  },
  "traces": {
    "content_mode": "metadata_only",
    "enabled": true,
    "endpoint_url": "endpoint_url",
    "max_content_bytes": 0
  },
  "type": "telemetry_destination",
  "updated_at": "2019-12-27T18:11:19.117Z",
  "workspaces": {
    "type": "all"
  }
}
```
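
Before an update that sets a header value, you can estimate the size that counts toward the 16,384-byte limit. This sketch applies the 4,096-byte rule from the `headers` parameter. The `header_bytes` helper, the `x-` header names, and the token are hypothetical. Header names and values together count toward the limit.

```bash
# Hypothetical helper: estimate the bytes that count toward the limit.
# $1: number of stored headers that the request leaves unchanged
# Remaining arguments: the name of every header in the resulting set,
# and the header values that the request sets
header_bytes() {
  total=$(($1 * 4096))  # Each unchanged stored value counts as 4,096 bytes.
  shift
  for item in "$@"; do
    bytes=$(printf '%s' "$item" | wc -c)  # Length in bytes, not characters.
    total=$((total + $bytes))
  done
  echo "$total"
}

header_bytes 3 x-a x-b x-c authorization 'Bearer new-token'      # 12326, under the limit
header_bytes 4 x-a x-b x-c x-d authorization 'Bearer new-token'  # 16425, over the limit
```

In the second case, resending the other values makes them count at their real length. Either way, the request must also include `endpoint_url`, and the current URL is accepted.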

### Example (Claude Platform on AWS)

```bash
curl https://aws-external-anthropic.$AWS_REGION.api.aws/v1/organizations/telemetry_destinations/$DESTINATION_ID \
    -H 'Content-Type: application/json' \
    -H 'anthropic-version: 2026-10-21' \
    --aws-sigv4 "aws:amz:$AWS_REGION:aws-external-anthropic" \
    --user "$AWS_ACCESS_KEY_ID:$AWS_SECRET_ACCESS_KEY" \
    -H "x-amz-security-token: $AWS_SESSION_TOKEN" \
    -H "anthropic-workspace-id: $ANTHROPIC_AWS_WORKSPACE_ID" \
    -d '{}'
```

### Example (Google Cloud, Anthropic managed)

```bash
curl https://claude.googleapis.com/v1/projects/$ANTHROPIC_GOOGLE_CLOUD_PROJECT/locations/global/claudeOrganization/invoke/v1/organizations/telemetry_destinations/$DESTINATION_ID \
    -H 'Content-Type: application/json' \
    -H 'anthropic-version: 2026-10-21' \
    -H "Authorization: Bearer $(gcloud auth application-default print-access-token)" \
    -d '{}'
```

## Delete a Telemetry Destination

**DELETE** `/v1/organizations/telemetry_destinations/{destination_id}`

Delete a destination and its workspace list.

The API stops sending spans to the destination. The spans of the workspaces it covered still go to the other destinations that cover them. A deleted destination can't be read, listed, or restored.
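
Because a delete can't be undone, you may prefer to disable a destination when you only want to pause it. A minimal sketch that uses the update endpoint's `state` field follows. The `set_destination_state` helper is hypothetical.

```bash
# Hypothetical helper: pause or resume deliveries without deleting.
# $1: enabled or disabled
set_destination_state() {
  case $1 in
    enabled|disabled) ;;
    *) echo 'usage: set_destination_state enabled|disabled' >&2; return 2 ;;
  esac
  # curl sends a POST when -d is given, so this calls the update endpoint.
  curl -sS "https://api.anthropic.com/v1/organizations/telemetry_destinations/$DESTINATION_ID" \
    -H 'Content-Type: application/json' \
    -H 'anthropic-version: 2026-10-21' \
    -H "Authorization: Bearer $ANTHROPIC_API_KEY" \
    -d "{\"state\": {\"type\": \"$1\"}}"
}
```

A disabled destination still counts toward the organization's limit of 10, and spans produced while it is disabled aren't delivered later.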

See the [OpenTelemetry export guide](https://platform.claude.com/docs/en/manage-claude/opentelemetry/api?sdk=http#delivery-and-health) to learn more about managing a destination.

### Path parameters

- `destination_id: string`

  ID of the destination (`tdst_...`).

### Headers

- `"anthropic-version": optional string`

  The version of the Claude API you want to use.

  Read more about versioning and our version history [here](https://platform.claude.com/docs/en/api/versioning?sdk=http).

### Returns

- `DeletedTelemetryDestination object`

  Confirmation that a destination was deleted.

  - `type: "telemetry_destination_deleted"`

  - `telemetry_destination_id: string`

    ID of the deleted destination (`tdst_...`).

### Example

```bash
curl https://api.anthropic.com/v1/organizations/telemetry_destinations/$DESTINATION_ID \
    -X DELETE \
    -H 'anthropic-version: 2026-10-21' \
    -H "Authorization: Bearer $ANTHROPIC_API_KEY"
```

#### Response (200)

```json
{
  "telemetry_destination_id": "telemetry_destination_id",
  "type": "telemetry_destination_deleted"
}
```

### Example (Claude Platform on AWS)

```bash
curl https://aws-external-anthropic.$AWS_REGION.api.aws/v1/organizations/telemetry_destinations/$DESTINATION_ID \
    -X DELETE \
    -H 'anthropic-version: 2026-10-21' \
    --aws-sigv4 "aws:amz:$AWS_REGION:aws-external-anthropic" \
    --user "$AWS_ACCESS_KEY_ID:$AWS_SECRET_ACCESS_KEY" \
    -H "x-amz-security-token: $AWS_SESSION_TOKEN" \
    -H "anthropic-workspace-id: $ANTHROPIC_AWS_WORKSPACE_ID"
```

### Example (Google Cloud, Anthropic managed)

```bash
curl https://claude.googleapis.com/v1/projects/$ANTHROPIC_GOOGLE_CLOUD_PROJECT/locations/global/claudeOrganization/invoke/v1/organizations/telemetry_destinations/$DESTINATION_ID \
    -X DELETE \
    -H 'anthropic-version: 2026-10-21' \
    -H "Authorization: Bearer $(gcloud auth application-default print-access-token)"
```

## Test a Telemetry Destination

**POST** `/v1/organizations/telemetry_destinations/{destination_id}/test`

Send one test span, named `anthropic.test`, to the destination and report the destination's answer.

The API sends the span once, with the destination's registered headers and without retries. The response status is 200 whether or not the destination answered with a 2xx status. The `result` has the type `success`, or the type `failure` with the reason in `error`.

A test doesn't change the destination's configuration, `state`, or `delivery_health`. You can also test a disabled destination.

Wait 10 seconds between tests of one destination. A request that comes sooner may get a 429 response.
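
A script that runs tests back to back can handle the 429 case by waiting and trying once more, as in this sketch. The `send_test_span` helper is hypothetical, and the single retry is an arbitrary choice.

```bash
# Hypothetical helper: send a test span and print the response body.
# Succeeds when the HTTP status is 200, which doesn't imply delivery.
send_test_span() {
  url="https://api.anthropic.com/v1/organizations/telemetry_destinations/$DESTINATION_ID/test"
  for attempt in 1 2; do  # Assumption: one retry is enough.
    # -w appends the HTTP status as the last line of the output.
    response=$(curl -sS -w '\n%{http_code}' "$url" \
      -X POST \
      -H 'Content-Length: 0' \
      -H 'anthropic-version: 2026-10-21' \
      -H "Authorization: Bearer $ANTHROPIC_API_KEY") || return 1
    http_status=$(printf '%s\n' "$response" | tail -n 1)
    if [ "$http_status" = 429 ] && [ "$attempt" = 1 ]; then
      sleep 10  # Wait out the interval between tests, then retry.
    else
      break
    fi
  done
  printf '%s\n' "$response" | sed '$d'  # Drop the status line.
  [ "$http_status" = 200 ]
}
```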

### Path parameters

- `destination_id: string`

  ID of the destination to test (`tdst_...`).

### Headers

- `"anthropic-version": optional string`

  The version of the Claude API you want to use.

  Read more about versioning and our version history [here](https://platform.claude.com/docs/en/api/versioning?sdk=http).

### Returns

- `TelemetryDestinationTestResponse object`

  The result of one test span sent to a destination.

  - `type: "telemetry_destination_test"`

  - `result: TelemetryDestinationTestResult`

    The outcome of the test: `success` when the destination answered with a 2xx status, otherwise `failure` with the reason.

    - `TelemetryDestinationTestSuccess object`

      The destination answered the test span with a 2xx status.

      - `type: "success"`

    - `TelemetryDestinationTestFailure object`

      The test span was not delivered.

      - `type: "failure"`

      - `error: string`

        A message that describes why the test span was not delivered, including the HTTP status code when the destination returned one. Examples: `HTTP error (status 403)`, `timeout`, `TLS failure`. It has the same form as the destination's `delivery_health.last_error` and never contains the destination's response body, any header value, a network address, or TLS details.

### Example

```bash
curl https://api.anthropic.com/v1/organizations/telemetry_destinations/$DESTINATION_ID/test \
    -X POST \
    -H 'Content-Length: 0' \
    -H 'anthropic-version: 2026-10-21' \
    -H "Authorization: Bearer $ANTHROPIC_API_KEY"
```

#### Response (200)

```json
{
  "result": {
    "type": "success"
  },
  "type": "telemetry_destination_test"
}
```
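
Since a failed test also returns 200, a script has to look at `result` rather than at the HTTP status. This sketch turns the response body into an exit code. The `report_test_result` helper is hypothetical. It assumes the body of a 200 response, and it matches text with `grep` and `sed` instead of parsing JSON, so a JSON tool is the safer choice where one is available.

```bash
# Hypothetical helper: read a test response on stdin and report the result.
# Assumption: the input is the body of a 200 response, and `error` has no
# escaped quotes.
report_test_result() {
  body=$(cat)
  if printf '%s\n' "$body" | grep -Eq '"type"[[:space:]]*:[[:space:]]*"success"'; then
    echo 'delivered'
  else
    # Extract the string value of the `error` field.
    reason=$(printf '%s\n' "$body" |
      sed -n 's/.*"error"[[:space:]]*:[[:space:]]*"\([^"]*\)".*/\1/p')
    echo "not delivered: $reason"
    return 1
  fi
}

echo '{"result": {"type": "failure", "error": "timeout"}, "type": "telemetry_destination_test"}' |
  report_test_result || true
# not delivered: timeout
```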

### Example (Claude Platform on AWS)

```bash
curl https://aws-external-anthropic.$AWS_REGION.api.aws/v1/organizations/telemetry_destinations/$DESTINATION_ID/test \
    -X POST \
    -H 'anthropic-version: 2026-10-21' \
    --aws-sigv4 "aws:amz:$AWS_REGION:aws-external-anthropic" \
    --user "$AWS_ACCESS_KEY_ID:$AWS_SECRET_ACCESS_KEY" \
    -H "x-amz-security-token: $AWS_SESSION_TOKEN" \
    -H "anthropic-workspace-id: $ANTHROPIC_AWS_WORKSPACE_ID"
```

### Example (Google Cloud, Anthropic managed)

```bash
curl https://claude.googleapis.com/v1/projects/$ANTHROPIC_GOOGLE_CLOUD_PROJECT/locations/global/claudeOrganization/invoke/v1/organizations/telemetry_destinations/$DESTINATION_ID/test \
    -X POST \
    -H 'Content-Length: 0' \
    -H 'anthropic-version: 2026-10-21' \
    -H "Authorization: Bearer $(gcloud auth application-default print-access-token)"
```

## Domain types

### Deleted Telemetry Destination

- `DeletedTelemetryDestination object`

  Confirmation that a destination was deleted.

  - `type: "telemetry_destination_deleted"`

  - `telemetry_destination_id: string`

    ID of the deleted destination (`tdst_...`).

### Telemetry Destination

- `TelemetryDestination object`

  An OpenTelemetry destination: an OTLP/HTTP endpoint, the request headers sent with every delivery to it, what the exported spans contain, and which workspaces it covers. A destination belongs to an organization. A workspace's spans go to every enabled destination that covers it.

  - `type: "telemetry_destination"`

  - `id: string`

    The unique ID of the destination (`tdst_...`).

  - `created_at: string`

    Time the destination was created.

    format: date-time

  - `delivery_health: TelemetryDestinationDeliveryHealth`

    The most recent delivery results for this destination.

    - `traces: TelemetryDestinationSignalDeliveryHealth`

      The most recent results of span deliveries to this destination.

      - `last_error: string or null`

        A message that describes the most recent failed delivery to the destination, or `null` if no delivery has failed yet.

        Examples are `temporary DNS failure`, `TLS failure`, `timeout`, `connection failure`, `invalid address`, `HTTP error (status 503)`, and `redirect (status 301)`. The message is `invalid address` both for a hostname that doesn't exist and for an address that isn't publicly routable. It never contains the endpoint's response body, a header value, a network address, or TLS details.

        `last_error` and `last_error_at` always change together. A later successful delivery doesn't clear them. If `last_success_at` is later than `last_error_at`, a delivery has succeeded since this failure.

        See the [OpenTelemetry export guide](https://platform.claude.com/docs/en/manage-claude/opentelemetry/api?sdk=http#delivery-errors) to learn the likely cause of each error.

      - `last_error_at: string or null`

        Time of the failure that `last_error` describes, or `null` if no delivery has failed yet. Changes together with `last_error`.

        format: date-time

      - `last_success_at: string or null`

        Time of the most recent successful delivery to the destination, or `null` if no delivery has succeeded yet.

        format: date-time

  - `display_name: string or null`

    Human-readable name for the destination, or `null` if none is set.

  - `endpoint_url: string`

    The base URL of the destination's OTLP/HTTP endpoint, exactly as registered.

    The API appends the per-signal path, such as `/v1/traces`, on delivery, unless `traces.endpoint_url` is set.

  - `header_names: array of string`

    Names of the registered request headers. Header values are write-only and are never returned.

  - `state: TelemetryDestinationState`

    Whether the destination receives deliveries.

    - `TelemetryDestinationStateEnabled object`

      The telemetry destination receives the spans of the workspaces that it covers.

      - `type: "enabled"`

    - `TelemetryDestinationStateDisabled object`

      The API doesn't deliver anything to the telemetry destination.

      Spans produced while it is disabled aren't delivered later.

      - `type: "disabled"`

      - `reason: TelemetryDestinationDisabledReason`

        Who disabled the destination: a caller or the API. When the API disabled it, the type also says why. Read-only.

        - `TelemetryDestinationDisabledReasonCaller object`

          A caller disabled the destination with an update that set `state` to `disabled`.

          - `type: "caller"`

        - `TelemetryDestinationDisabledReasonSustainedFailure object`

          The API disabled the destination because deliveries to it kept failing, with no successful delivery in between, for longer than a threshold. Anthropic configures the threshold, and it is not part of this contract. If the most recent failure was an invalid address, the reason is `invalid_address` instead.

          - `type: "sustained_failure"`

        - `TelemetryDestinationDisabledReasonInvalidAddress object`

          The API disabled the destination because deliveries to it failed for longer than the `sustained_failure` threshold, and the most recent failure was an invalid address.

          An address is invalid when the DNS answer says that the endpoint's hostname doesn't exist or doesn't have an address, or when the address that the API would connect to is reserved or isn't publicly routable, for example a loopback, link-local, private-network, or cloud-metadata address. The API doesn't connect to such an address. It retries the delivery a bounded number of times, as it does after a timeout.

          A DNS lookup that times out or ends in a server failure counts as a temporary DNS failure, not an invalid address.

          - `type: "invalid_address"`

        - `TelemetryDestinationDisabledReasonRedirect object`

          The API disabled the destination because the endpoint answered a delivery with a 3xx status. Redirects are never followed, and one such answer disables the destination at once.

          - `type: "redirect"`

  - `traces: TelemetryDestinationTraces`

    The destination's settings for the traces it receives.

    - `content_mode: TelemetryDestinationContentMode`

      What the exported spans contain.

      - `"metadata_only"`

        The spans contain identifiers, timing, status, token counts, and similar metadata. They don't contain prompt text, completion text, or tool inputs and outputs.

      - `"content"`

        The spans contain the same metadata as `metadata_only`, plus message and tool content.

        An organization with a data-handling restriction, such as under HIPAA, can't choose this mode. The API exports only metadata for such an organization, even to a destination that already has `content`.

    - `enabled: boolean`

      Whether the destination receives traces. A destination whose `enabled` is `false` keeps its other settings.

    - `endpoint_url: string or null`

      The full URL that the API posts traces to, exactly as registered, or `null` if the destination doesn't have one.

      When it is `null`, the API posts traces to the destination's `endpoint_url` with `/v1/traces` appended.

    - `max_content_bytes: number or null`

      The maximum number of bytes of content that one exported span can contain, or `null` if only the API's maximum applies.

      Content means model prompts and responses, and tool inputs and outputs. The API shortens longer content to this size before it delivers the span. A destination whose `content_mode` is `metadata_only` keeps this value, which takes effect once `content_mode` is `content`.

      format: int32

  - `updated_at: string`

    Time of the last change to the destination's configuration or state. Changes to `delivery_health` don't change it.

    An update that sets a header value always changes `updated_at`, even when the value is the same as before. Adding or removing a single workspace on the destination's list doesn't change it, but an update of the destination that changes the list does.

    format: date-time

  - `workspaces: TelemetryDestinationWorkspaces`

    Which of the organization's workspaces the destination covers.

    - `TelemetryDestinationWorkspacesAll object`

      The destination covers every workspace of the organization, including the default workspace, archived workspaces, and workspaces created later. It doesn't have a list.

      - `type: "all"`

    - `TelemetryDestinationWorkspacesInclude object`

      The destination covers the workspaces on its list, and no others.

      - `type: "include"`

    - `TelemetryDestinationWorkspacesExclude object`

      The destination covers every workspace of the organization except the workspaces on its list. A workspace created later is covered until it is added to the list.

      - `type: "exclude"`
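
Several of these fields together decide whether traces are delivered and where they go. The following is a minimal sketch of reading them from a destination object. The helper name `traces_target` and the sample values are hypothetical.

```python
from typing import Optional


def traces_target(destination: dict) -> Optional[str]:
    """Hypothetical helper: the URL that receives traces, or None if none does."""
    traces = destination["traces"]
    # Both the destination and its traces signal must be enabled.
    if destination["state"]["type"] != "enabled" or not traces["enabled"]:
        return None
    # A traces-specific URL is used exactly as registered.
    if traces["endpoint_url"] is not None:
        return traces["endpoint_url"]
    # Otherwise, /v1/traces is appended to the base URL.
    return destination["endpoint_url"] + "/v1/traces"


# Hypothetical destination, reduced to the fields used above.
example = {
    "endpoint_url": "https://gateway.example.com/otlp",
    "state": {"type": "enabled"},
    "traces": {"enabled": True, "endpoint_url": None},
}
print(traces_target(example))  # https://gateway.example.com/otlp/v1/traces
```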

### Telemetry Destination Content Mode

- `TelemetryDestinationContentMode = "metadata_only" or "content"`

  What the spans that the API exports to a telemetry destination contain.

  See the [OpenTelemetry export guide](https://platform.claude.com/docs/en/manage-claude/opentelemetry?sdk=http#choose-a-content-mode) to learn what the spans contain in each content mode.

  - `"metadata_only"`

    The spans contain identifiers, timing, status, token counts, and similar metadata. They don't contain prompt text, completion text, or tool inputs and outputs.

  - `"content"`

    The spans contain the same metadata as `metadata_only`, plus message and tool content.

    An organization with a data-handling restriction, such as under HIPAA, can't choose this mode. The API exports only metadata for such an organization, even to a destination that already has `content`.
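
The stored `content_mode` and what the API exports can therefore differ. A minimal sketch of that rule follows. The function and its `org_restricted` flag are hypothetical and stand in for your own knowledge of the organization's data-handling restriction. Neither is part of the API.

```python
def exported_content_mode(content_mode: str, org_restricted: bool) -> str:
    """Hypothetical helper: the mode that exported spans follow in practice."""
    if content_mode not in ("metadata_only", "content"):
        raise ValueError(f"unknown content mode: {content_mode}")
    # org_restricted is a hypothetical input, not an API field.
    # A restricted organization gets metadata only, whatever is stored.
    return "metadata_only" if org_restricted else content_mode


print(exported_content_mode("content", org_restricted=True))  # metadata_only
```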

### Telemetry Destination Delivery Health

- `TelemetryDestinationDeliveryHealth object`

  The most recent delivery results that the API records for a telemetry destination.

  Changes to the destination's configuration or state don't reset these fields. Changes to these fields don't change `updated_at`. The values can lag behind the latest deliveries.

  See the [OpenTelemetry export guide](https://platform.claude.com/docs/en/manage-claude/opentelemetry/api?sdk=http#delivery-and-health) to learn how the API delivers spans and when it disables a destination.

  - `traces: TelemetryDestinationSignalDeliveryHealth`

    The most recent results of span deliveries to this destination.

    - `last_error: string or null`

      A message that describes the most recent failed delivery to the destination, or `null` if no delivery has failed yet.

      Examples are `temporary DNS failure`, `TLS failure`, `timeout`, `connection failure`, `invalid address`, `HTTP error (status 503)`, and `redirect (status 301)`. The message is `invalid address` both for a hostname that doesn't exist and for an address that isn't publicly routable. It never contains the endpoint's response body, a header value, a network address, or TLS details.

      `last_error` and `last_error_at` always change together. A later successful delivery doesn't clear them. If `last_success_at` is later than `last_error_at`, a delivery has succeeded since this failure.

      See the [OpenTelemetry export guide](https://platform.claude.com/docs/en/manage-claude/opentelemetry/api?sdk=http#delivery-errors) to learn the likely cause of each error.

    - `last_error_at: string or null`

      Time of the failure that `last_error` describes, or `null` if no delivery has failed yet. Changes together with `last_error`.

      format: date-time

    - `last_success_at: string or null`

      Time of the most recent successful delivery to the destination, or `null` if no delivery has succeeded yet.

      format: date-time
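
Because a successful delivery doesn't clear `last_error`, a non-null value alone doesn't mean that deliveries are failing now. A minimal sketch that compares the two timestamps instead is shown here. The helper names, the returned labels, and the sample values are hypothetical, and the sketch assumes timestamps that `datetime.fromisoformat` can parse once a trailing `Z` is rewritten.

```python
from datetime import datetime


def parse_time(value: str) -> datetime:
    # Assumption: RFC 3339 input. Rewrite "Z" so Python before 3.11 accepts it.
    return datetime.fromisoformat(value.replace("Z", "+00:00"))


def latest_outcome(health: dict) -> str:
    """Hypothetical helper: summarize one signal's delivery health."""
    failed_at, succeeded_at = health["last_error_at"], health["last_success_at"]
    if failed_at is None:
        return "no results yet" if succeeded_at is None else "healthy"
    if succeeded_at is not None and parse_time(succeeded_at) > parse_time(failed_at):
        return "recovered"  # A delivery succeeded after the recorded failure.
    return "failing: " + health["last_error"]


# Hypothetical delivery_health["traces"] value.
sample = {
    "last_error": "timeout",
    "last_error_at": "2025-01-01T10:00:00Z",
    "last_success_at": "2025-01-01T10:05:00Z",
}
print(latest_outcome(sample))  # recovered
```

The values can lag behind the latest deliveries, so treat the result as a recent summary rather than a live status.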

### Telemetry Destination Disabled Reason

- `TelemetryDestinationDisabledReason = TelemetryDestinationDisabledReasonCaller or TelemetryDestinationDisabledReasonSustainedFailure or TelemetryDestinationDisabledReasonInvalidAddress or TelemetryDestinationDisabledReasonRedirect`

  Why the destination is disabled: `caller` when a caller disabled it, or the reason the API disabled it automatically (`sustained_failure`, `invalid_address`, or `redirect`). Every automatic disable is reversible with an update that sets `state` to `enabled`. An update that sets `disabled` on a destination that is already disabled keeps its reason.

  - `TelemetryDestinationDisabledReasonCaller object`

    A caller disabled the destination with an update that set `state` to `disabled`.

    - `type: "caller"`

  - `TelemetryDestinationDisabledReasonSustainedFailure object`

    The API disabled the destination because deliveries to it kept failing, with no successful delivery in between, for longer than a threshold. Anthropic configures the threshold, and it is not part of this contract. If the most recent failure was an invalid address, the reason is `invalid_address` instead.

    - `type: "sustained_failure"`

  - `TelemetryDestinationDisabledReasonInvalidAddress object`

    The API disabled the destination because deliveries to it failed for longer than the `sustained_failure` threshold, and the most recent failure was an invalid address.

    An address is invalid when the DNS answer says that the endpoint's hostname doesn't exist or doesn't have an address, or when the address that the API would connect to is reserved or isn't publicly routable, for example a loopback, link-local, private-network, or cloud-metadata address. The API doesn't connect to such an address. It retries the delivery a bounded number of times, as it does after a timeout.

    A DNS lookup that times out or ends in a server failure counts as a temporary DNS failure, not an invalid address.

    - `type: "invalid_address"`

  - `TelemetryDestinationDisabledReasonRedirect object`

    The API disabled the destination because the endpoint answered a delivery with a 3xx status. Redirects are never followed, and one such answer disables the destination at once.

    - `type: "redirect"`
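
A monitoring script can branch on the reason to separate deliberate disables from automatic ones. The following is one possible sketch. The `triage` helper and its hint texts are hypothetical suggestions, not API output.

```python
from typing import Optional, Tuple

# Hypothetical hints for an operator, one per automatic reason.
HINTS = {
    "sustained_failure": "check delivery_health.traces.last_error",
    "invalid_address": "point the hostname at a publicly routable address",
    "redirect": "register the final URL instead of one that redirects",
}


def triage(state: dict) -> Tuple[str, Optional[dict]]:
    """Hypothetical helper: a hint, plus the update body to send after the fix."""
    if state["type"] == "enabled":
        return "nothing to do", None
    reason = state["reason"]["type"]
    if reason == "caller":
        # A caller chose this state, so don't propose undoing it.
        return "disabled by a caller", None
    hint = HINTS.get(reason, "unrecognized reason: " + reason)
    # Every automatic disable is reversible by setting state to enabled.
    return hint, {"state": {"type": "enabled"}}


print(triage({"type": "disabled", "reason": {"type": "redirect"}}))
```

Fix the cause before you re-enable. A destination whose endpoint still redirects, for example, is disabled again by the next 3xx answer.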

### Telemetry Destination Disabled Reason Caller

- `TelemetryDestinationDisabledReasonCaller object`

  A caller disabled the destination with an update that set `state` to `disabled`.

  - `type: "caller"`

### Telemetry Destination Disabled Reason Invalid Address

- `TelemetryDestinationDisabledReasonInvalidAddress object`

  The API disabled the destination because deliveries to it failed for longer than the `sustained_failure` threshold, and the most recent failure was an invalid address.

  An address is invalid when the DNS answer says that the endpoint's hostname doesn't exist or doesn't have an address, or when the address that the API would connect to is reserved or isn't publicly routable, for example a loopback, link-local, private-network, or cloud-metadata address. The API doesn't connect to such an address. It retries the delivery a bounded number of times, as it does after a timeout.

  A DNS lookup that times out or ends in a server failure counts as a temporary DNS failure, not an invalid address.

  - `type: "invalid_address"`
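
You can approximate this check before you register a hostname. The sketch below uses Python's `socket` and `ipaddress` modules as a stand-in for the API's own rules, which may differ in detail. The helper name `classify_host` is hypothetical. The API checks the address that it would connect to, and this helper checks every address that the hostname resolves to.

```python
import ipaddress
import socket


def classify_host(hostname: str, resolve=socket.getaddrinfo) -> str:
    """Hypothetical preflight check. Approximates, not mirrors, the API's rules."""
    try:
        records = resolve(hostname, 443, type=socket.SOCK_STREAM)
    except socket.gaierror as exc:
        # A DNS timeout or server failure is not an invalid address.
        if exc.errno in (socket.EAI_AGAIN, socket.EAI_FAIL):
            return "temporary DNS failure"
        return "invalid address"  # For example, the name doesn't exist.
    for *_, sockaddr in records:
        address = ipaddress.ip_address(sockaddr[0])
        # is_global is False for loopback, link-local, and private ranges.
        if not address.is_global or address.is_multicast or address.is_reserved:
            return "invalid address"
    return "ok"
```

Call it as `classify_host("gateway.example.com")` from outside your private network. A resolver inside it can return different answers than the API sees.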

### Telemetry Destination Disabled Reason Redirect

- `TelemetryDestinationDisabledReasonRedirect object`

  The API disabled the destination because the endpoint answered a delivery with a 3xx status. Redirects are never followed, and one such answer disables the destination at once.

  - `type: "redirect"`
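
Since a single 3xx answer is enough, it can help to probe the traces URL with a client that doesn't follow redirects. A minimal sketch with `http.client`, which never follows them, looks like this. The helper names are hypothetical, and sending an empty protobuf body is an assumption about what your collector accepts, not a description of the API's requests.

```python
import http.client
from typing import Optional
from urllib.parse import urlsplit


def probe_status(url: str, headers: Optional[dict] = None) -> int:
    """Hypothetical helper: POST to the URL once and return the status code."""
    parts = urlsplit(url)
    connection = http.client.HTTPSConnection(
        parts.hostname, parts.port or 443, timeout=10
    )
    try:
        # Assumption: the collector accepts an empty OTLP protobuf request.
        request_headers = {"Content-Type": "application/x-protobuf", **(headers or {})}
        connection.request("POST", parts.path or "/", body=b"", headers=request_headers)
        return connection.getresponse().status
    finally:
        connection.close()


def is_redirect(status: int) -> bool:
    """True for any 3xx status, the kind that disables a destination at once."""
    return 300 <= status <= 399
```

For example, `is_redirect(probe_status("https://gateway.example.com/v1/traces"))` tells you whether that URL redirects.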

### Telemetry Destination Disabled Reason Sustained Failure

- `TelemetryDestinationDisabledReasonSustainedFailure object`

  The API disabled the destination because deliveries to it kept failing, with no successful delivery in between, for longer than a threshold. Anthropic configures the threshold, and it is not part of this contract. If the most recent failure was an invalid address, the reason is `invalid_address` instead.

  - `type: "sustained_failure"`
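
The three automatic reasons can be modeled as one pass over the delivery history. This is a rough sketch of the documented rules, not the API's implementation. The function, the input format, and the 60-minute threshold are hypothetical.

```python
from datetime import datetime, timedelta
from typing import List, Optional, Tuple


def auto_disable_reason(
    attempts: List[Tuple[datetime, Optional[str]]], threshold: timedelta
) -> Optional[str]:
    """Hypothetical model. Attempts are (time, error) pairs, oldest first.

    An error of None marks a successful delivery.
    """
    failing_since = None
    for at, error in attempts:
        if error is None:
            failing_since = None  # A success ends the run of failures.
            continue
        if error.startswith("redirect"):
            return "redirect"  # One 3xx answer disables at once.
        if failing_since is None:
            failing_since = at
        if at - failing_since > threshold:
            if error == "invalid address":
                return "invalid_address"
            return "sustained_failure"
    return None


start = datetime(2025, 1, 1)
history = [(start, "timeout"), (start + timedelta(minutes=90), "TLS failure")]
# The threshold is made up. The real value is not part of the contract.
print(auto_disable_reason(history, timedelta(minutes=60)))  # sustained_failure
```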

### Telemetry Destination Signal Delivery Health

- `TelemetryDestinationSignalDeliveryHealth object`

  The most recent delivery results that the API records for one signal of a telemetry destination.

  Changes to the destination's configuration or state don't reset these fields. Changes to these fields don't change `updated_at`. The values can lag behind the latest deliveries.

  See the [OpenTelemetry export guide](https://platform.claude.com/docs/en/manage-claude/opentelemetry/api?sdk=http#delivery-and-health) to learn how the API delivers data and when it disables a destination.

  - `last_error: string or null`

    A message that describes the most recent failed delivery to the destination, or `null` if no delivery has failed yet.

    Examples are `temporary DNS failure`, `TLS failure`, `timeout`, `connection failure`, `invalid address`, `HTTP error (status 503)`, and `redirect (status 301)`. The message is `invalid address` both for a hostname that doesn't exist and for an address that isn't publicly routable. It never contains the endpoint's response body, a header value, a network address, or TLS details.

    `last_error` and `last_error_at` always change together. A later successful delivery doesn't clear them. If `last_success_at` is later than `last_error_at`, a delivery has succeeded since this failure.

    See the [OpenTelemetry export guide](https://platform.claude.com/docs/en/manage-claude/opentelemetry/api?sdk=http#delivery-errors) to learn the likely cause of each error.

  - `last_error_at: string or null`

    Time of the failure that `last_error` describes, or `null` if no delivery has failed yet. Changes together with `last_error`.

    format: date-time

  - `last_success_at: string or null`

    Time of the most recent successful delivery to the destination, or `null` if no delivery has succeeded yet.

    format: date-time

### Telemetry Destination State

- `TelemetryDestinationState = TelemetryDestinationStateEnabled or TelemetryDestinationStateDisabled`

  Whether a telemetry destination receives deliveries.

  A caller can set either state. The API also disables an enabled destination on its own in some cases. The `reason` of the disabled state says whether a caller or the API disabled the destination and, when the API did, why.

  See the [OpenTelemetry export guide](https://platform.claude.com/docs/en/manage-claude/opentelemetry/api?sdk=http#delivery-and-health) to learn when the API disables a destination.

  - `TelemetryDestinationStateEnabled object`

    The telemetry destination receives the spans of the workspaces that it covers.

    - `type: "enabled"`

  - `TelemetryDestinationStateDisabled object`

    The API doesn't deliver anything to the telemetry destination.

    Spans produced while it is disabled aren't delivered later.

    - `type: "disabled"`

    - `reason: TelemetryDestinationDisabledReason`

      Whether a caller or the API disabled the destination and, when the API did, why. Read-only.

      - `TelemetryDestinationDisabledReasonCaller object`

        A caller disabled the destination with an update that set `state` to `disabled`.

        - `type: "caller"`

      - `TelemetryDestinationDisabledReasonSustainedFailure object`

        The API disabled the destination because deliveries to it kept failing, with no successful delivery in between, for longer than a threshold. Anthropic configures the threshold, and it is not part of this contract. If the most recent failure was an invalid address, the reason is `invalid_address` instead.

        - `type: "sustained_failure"`

      - `TelemetryDestinationDisabledReasonInvalidAddress object`

        The API disabled the destination because deliveries to it failed for longer than the `sustained_failure` threshold, and the most recent failure was an invalid address.

        An address is invalid when the DNS answer says that the endpoint's hostname doesn't exist or doesn't have an address, or when the address that the API would connect to is reserved or isn't publicly routable, for example a loopback, link-local, private-network, or cloud-metadata address. The API doesn't connect to such an address. It retries the delivery a bounded number of times, as it does after a timeout.

        A DNS lookup that times out or ends in a server failure counts as a temporary DNS failure, not an invalid address.

        - `type: "invalid_address"`

      - `TelemetryDestinationDisabledReasonRedirect object`

        The API disabled the destination because the endpoint answered a delivery with a 3xx status. Redirects are never followed, and one such answer disables the destination at once.

        - `type: "redirect"`

### Telemetry Destination State Disabled

- `TelemetryDestinationStateDisabled object`

  The API doesn't deliver anything to the telemetry destination.

  Spans produced while it is disabled aren't delivered later.

  - `type: "disabled"`

  - `reason: TelemetryDestinationDisabledReason`

    Whether a caller or the API disabled the destination and, when the API did, why. Read-only.

    - `TelemetryDestinationDisabledReasonCaller object`

      A caller disabled the destination with an update that set `state` to `disabled`.

      - `type: "caller"`

    - `TelemetryDestinationDisabledReasonSustainedFailure object`

      The API disabled the destination because deliveries to it kept failing, with no successful delivery in between, for longer than a threshold. Anthropic configures the threshold, and it is not part of this contract. If the most recent failure was an invalid address, the reason is `invalid_address` instead.

      - `type: "sustained_failure"`

    - `TelemetryDestinationDisabledReasonInvalidAddress object`

      The API disabled the destination because deliveries to it failed for longer than the `sustained_failure` threshold, and the most recent failure was an invalid address.

      An address is invalid when the DNS answer says that the endpoint's hostname doesn't exist or doesn't have an address, or when the address that the API would connect to is reserved or isn't publicly routable, for example a loopback, link-local, private-network, or cloud-metadata address. The API doesn't connect to such an address. It retries the delivery a bounded number of times, as it does after a timeout.

      A DNS lookup that times out or ends in a server failure counts as a temporary DNS failure, not an invalid address.

      - `type: "invalid_address"`

    - `TelemetryDestinationDisabledReasonRedirect object`

      The API disabled the destination because the endpoint answered a delivery with a 3xx status. Redirects are never followed, and one such answer disables the destination at once.

      - `type: "redirect"`

### Telemetry Destination State Disabled Params

- `TelemetryDestinationStateDisabledParams object`

  Stop deliveries to the telemetry destination.

  Spans produced while it is disabled aren't delivered later. A destination that is already disabled keeps its `reason`.

  - `type: "disabled"`

### Telemetry Destination State Enabled

- `TelemetryDestinationStateEnabled object`

  The telemetry destination receives the spans of the workspaces that it covers.

  - `type: "enabled"`

### Telemetry Destination State Enabled Params

- `TelemetryDestinationStateEnabledParams object`

  Start deliveries to the telemetry destination again.

  This doesn't reset `delivery_health`.

  - `type: "enabled"`

### Telemetry Destination State Params

- `TelemetryDestinationStateParams = TelemetryDestinationStateEnabledParams or TelemetryDestinationStateDisabledParams`

  The state to set on a telemetry destination, by `type` alone.

  A caller can't set the `reason` of a disabled state. Only the API sets it.

  - `TelemetryDestinationStateEnabledParams object`

    Start deliveries to the telemetry destination again.

    This doesn't reset `delivery_health`.

    - `type: "enabled"`

  - `TelemetryDestinationStateDisabledParams object`

    Stop deliveries to the telemetry destination.

    Spans produced while it is disabled aren't delivered later. A destination that is already disabled keeps its `reason`.

    - `type: "disabled"`
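
The resulting state depends on both the request and the current state. A minimal local model of these rules follows. The function is hypothetical, and raising an error for extra keys is a local safeguard rather than a statement of how the API responds.

```python
def apply_state_update(current: dict, params: dict) -> dict:
    """Hypothetical model of the state after an update that sets `state`."""
    # Local safeguard: a caller sends `type` alone and never a `reason`.
    if set(params) != {"type"} or params["type"] not in ("enabled", "disabled"):
        raise ValueError("state takes only a type of enabled or disabled")
    if params["type"] == "enabled":
        return {"type": "enabled"}
    if current["type"] == "disabled":
        return current  # Already disabled, so the existing reason is kept.
    return {"type": "disabled", "reason": {"type": "caller"}}


redirected = {"type": "disabled", "reason": {"type": "redirect"}}
print(apply_state_update(redirected, {"type": "disabled"})["reason"])  # {'type': 'redirect'}
```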

### Telemetry Destination Test Failure

- `TelemetryDestinationTestFailure object`

  The test span was not delivered.

  - `type: "failure"`

  - `error: string`

    A message that describes why the test span was not delivered, including the HTTP status code when the destination returned one. Examples: `HTTP error (status 403)`, `timeout`, `TLS failure`. It has the same form as the destination's `delivery_health.last_error` and never contains the destination's response body, any header value, a network address, or TLS details.

### Telemetry Destination Test Response

- `TelemetryDestinationTestResponse object`

  The result of one test span sent to a destination.

  - `type: "telemetry_destination_test"`

  - `result: TelemetryDestinationTestResult`

    The outcome of the test: `success` when the destination answered with a 2xx status, otherwise `failure` with the reason.

    - `TelemetryDestinationTestSuccess object`

      The destination answered the test span with a 2xx status.

      - `type: "success"`

    - `TelemetryDestinationTestFailure object`

      The test span was not delivered.

      - `type: "failure"`

      - `error: string`

        A message that describes why the test span was not delivered, including the HTTP status code when the destination returned one. Examples: `HTTP error (status 403)`, `timeout`, `TLS failure`. It has the same form as the destination's `delivery_health.last_error` and never contains the destination's response body, any header value, a network address, or TLS details.
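
The outcome is in `result.type`, and only a failure carries `error`. A minimal sketch of reading it follows. The helper name is hypothetical, and extracting the code with a pattern assumes the `(status N)` form seen in the example messages.

```python
import json
import re
from typing import Optional, Tuple


def read_test_result(body: str) -> Tuple[bool, Optional[str], Optional[int]]:
    """Hypothetical helper: return (delivered, error message, HTTP status)."""
    result = json.loads(body)["result"]
    if result["type"] == "success":
        return True, None, None
    # Assumption: a status code appears in the message as "(status N)".
    match = re.search(r"\(status (\d{3})\)", result["error"])
    return False, result["error"], (int(match.group(1)) if match else None)


# Hypothetical response body.
failure = json.dumps({
    "type": "telemetry_destination_test",
    "result": {"type": "failure", "error": "HTTP error (status 403)"},
})
print(read_test_result(failure))  # (False, 'HTTP error (status 403)', 403)
```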

### Telemetry Destination Test Result

- `TelemetryDestinationTestResult = TelemetryDestinationTestSuccess or TelemetryDestinationTestFailure`

  The outcome of a test: `success`, or `failure` with the reason.

  - `TelemetryDestinationTestSuccess object`

    The destination answered the test span with a 2xx status.

    - `type: "success"`

  - `TelemetryDestinationTestFailure object`

    The test span was not delivered.

    - `type: "failure"`

    - `error: string`

      A message that describes why the test span was not delivered, including the HTTP status code when the destination returned one. Examples: `HTTP error (status 403)`, `timeout`, `TLS failure`. It has the same form as the destination's `delivery_health.last_error` and never contains the destination's response body, any header value, a network address, or TLS details.

### Telemetry Destination Test Success

- `TelemetryDestinationTestSuccess object`

  The destination answered the test span with a 2xx status.

  - `type: "success"`

### Telemetry Destination Traces

- `TelemetryDestinationTraces object`

  A telemetry destination's settings for the traces it receives.

  - `content_mode: TelemetryDestinationContentMode`

    What the exported spans contain.

    - `"metadata_only"`

      The spans contain identifiers, timing, status, token counts, and similar metadata. They don't contain prompt text, completion text, or tool inputs and outputs.

    - `"content"`

      The spans contain the same metadata as `metadata_only`, plus message and tool content.

      An organization with a data-handling restriction, such as under HIPAA, can't choose this mode. The API exports only metadata for such an organization, even to a destination that already has `content`.

  - `enabled: boolean`

    Whether the destination receives traces. A destination whose `enabled` is `false` keeps its other settings.

  - `endpoint_url: string or null`

    The full URL that the API posts traces to, exactly as registered, or `null` if the destination doesn't have one.

    When it is `null`, the API posts traces to the destination's `endpoint_url` with `/v1/traces` appended.

  - `max_content_bytes: number or null`

    The maximum number of bytes of content that one exported span can contain, or `null` if only the API's maximum applies.

    Content means model prompts and responses, and tool inputs and outputs. The API shortens longer content to this size before it delivers the span. A destination whose `content_mode` is `metadata_only` keeps this value, which takes effect once `content_mode` is `content`.

    format: int32

### Telemetry Destination Traces Params

- `TelemetryDestinationTracesParams object`

  The settings for the traces that a telemetry destination receives, as a create or update request sets them. An omitted field takes its default on create and keeps its stored value on update.

  - `content_mode: optional TelemetryDestinationContentMode or null`

    What the exported spans contain. Defaults to `metadata_only` on create.

    On update, `null` sets `metadata_only`.

    - `"metadata_only"`

      The spans contain identifiers, timing, status, token counts, and similar metadata. They don't contain prompt text, completion text, or tool inputs and outputs.

    - `"content"`

      The spans contain the same metadata as `metadata_only`, plus message and tool content.

      An organization with a data-handling restriction, such as under HIPAA, can't choose this mode. The API exports only metadata for such an organization, even to a destination that already has `content`.

  - `enabled: optional boolean`

    Whether the destination receives traces. Defaults to `true` on create. It can't be `null`.

  - `endpoint_url: optional string or null`

    The full URL of your collector's traces endpoint, for a collector that takes traces on a path other than `/v1/traces`. The API posts traces to it exactly as given and appends nothing.

    The rules for the destination's `endpoint_url` also apply here, except that any path is allowed. The URL must have the same scheme, host, and port as the destination's `endpoint_url`. At most 2,048 characters.

    On create, `null` is the same as leaving it out. On update, `null` removes the URL, and the API then posts traces to the destination's `endpoint_url` with `/v1/traces` appended. Changing only this URL keeps the registered headers.

    maxLength: 2048

  - `max_content_bytes: optional number or null`

    The maximum number of bytes of content that one exported span can contain, from 1 up to the API's maximum. `null` sets no bound, so only the API's maximum applies.

    On create, leaving it out is the same as `null`. The error for a value above the maximum states the maximum.

    format: int32
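
Leaving a field out and sending `null` have different effects on update. A minimal local model of these rules is sketched here. The helper names are hypothetical.

```python
from typing import Optional
from urllib.parse import urlsplit

CREATE_DEFAULTS = {
    "content_mode": "metadata_only",
    "enabled": True,
    "endpoint_url": None,
    "max_content_bytes": None,
}


def origin(url: str) -> tuple:
    parts = urlsplit(url)
    return parts.scheme, parts.hostname, parts.port


def apply_traces_params(base_url: str, params: dict, stored: Optional[dict] = None) -> dict:
    """Hypothetical model. Pass stored=None for a create."""
    # Omitted fields take the default on create and the stored value on update.
    traces = {**(CREATE_DEFAULTS if stored is None else stored), **params}
    if traces["enabled"] is None:
        raise ValueError("enabled can't be null")
    if stored is not None and traces["content_mode"] is None:
        # On update, null sets metadata_only.
        traces["content_mode"] = "metadata_only"
    url = traces["endpoint_url"]
    if url is not None and origin(url) != origin(base_url):
        raise ValueError("scheme, host, and port must match the base URL")
    return traces


base = "https://gateway.example.com"
created = apply_traces_params(
    base, {"content_mode": "content", "endpoint_url": base + "/ingest"}
)
# null removes the traces URL. The omitted content_mode keeps its value.
updated = apply_traces_params(base, {"endpoint_url": None}, stored=created)
print(updated["endpoint_url"], updated["content_mode"])  # None content
```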

### Telemetry Destination Workspaces

- `TelemetryDestinationWorkspaces = TelemetryDestinationWorkspacesAll or TelemetryDestinationWorkspacesInclude or TelemetryDestinationWorkspacesExclude`

  Which of the organization's workspaces a telemetry destination covers.

  Several destinations can cover the same workspace. Each destination receives the workspace's spans while that destination is enabled.

  The workspace list of an `include` or `exclude` destination isn't part of the destination object. List the destination's workspaces to read it. Add or remove one workspace at a time, or replace the whole list with an update. A list holds at most 1,000 workspaces.

  - `TelemetryDestinationWorkspacesAll object`

    The destination covers every workspace of the organization, including the default workspace, archived workspaces, and workspaces created later. It doesn't have a list.

    - `type: "all"`

  - `TelemetryDestinationWorkspacesInclude object`

    The destination covers the workspaces on its list, and no others.

    - `type: "include"`

  - `TelemetryDestinationWorkspacesExclude object`

    The destination covers every workspace of the organization except the workspaces on its list. A workspace created later is covered until it is added to the list.

    - `type: "exclude"`
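
The three types reduce to a short membership rule. The following sketch assumes that you have already read the destination's workspace list into a set. The `covers` helper and the workspace IDs are hypothetical.

```python
from typing import Set


def covers(workspaces_type: str, listed_ids: Set[str], workspace_id: str) -> bool:
    """Hypothetical helper: whether the destination covers the workspace."""
    if workspaces_type == "all":
        return True  # There is no list to consult.
    if workspaces_type == "include":
        return workspace_id in listed_ids
    if workspaces_type == "exclude":
        return workspace_id not in listed_ids
    raise ValueError(f"unknown workspaces type: {workspaces_type}")


listed = {"wrkspc_a"}  # Hypothetical IDs.
# A new workspace is on no list yet: exclude covers it, include doesn't.
print(covers("exclude", listed, "wrkspc_new"))  # True
print(covers("include", listed, "wrkspc_new"))  # False
```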

### Telemetry Destination Workspaces All

- `TelemetryDestinationWorkspacesAll object`

  The destination covers every workspace of the organization, including the default workspace, archived workspaces, and workspaces created later. It doesn't have a list.

  - `type: "all"`

### Telemetry Destination Workspaces All Params

- `TelemetryDestinationWorkspacesAllParams object`

  Cover every workspace of the organization. Doesn't take `workspace_ids`.

  An update that sets `all` empties the destination's workspace list.

  - `type: "all"`

### Telemetry Destination Workspaces Exclude

- `TelemetryDestinationWorkspacesExclude object`

  The destination covers every workspace of the organization except the workspaces on its list. A workspace created later is covered until it is added to the list.

  - `type: "exclude"`

### Telemetry Destination Workspaces Exclude Params

- `TelemetryDestinationWorkspacesExcludeParams object`

  Cover every workspace of the organization except the workspaces on the list.

  - `type: "exclude"`

  - `workspace_ids: optional array of string`

    The IDs of the workspaces on the destination's list (`wrkspc_...`). At most 100 per request.

    On create, these workspaces become the destination's list. If you leave `workspace_ids` out, the list starts empty. If the API refuses one of the IDs, it doesn't create the destination.

    On update, `workspace_ids` replaces the whole list. A workspace that stays on the list keeps its entry and its `created_at`. An empty array empties the list.

    If you leave `workspace_ids` out and the type stays the same, the list doesn't change. If you leave it out and the type changes, the new list starts empty. After a change to `include` without `workspace_ids`, the destination doesn't cover any workspace until one is added. After a change to `exclude` without `workspace_ids`, it covers every workspace.

    An ID sent more than once is added once. An archived workspace can't be added to a list. An update can keep an archived workspace that is already on the list.

### Telemetry Destination Workspaces Include

- `TelemetryDestinationWorkspacesInclude object`

  The destination covers the workspaces on its list, and no others.

  - `type: "include"`

### Telemetry Destination Workspaces Include Params

- `TelemetryDestinationWorkspacesIncludeParams object`

  Cover only the workspaces on the list.

  - `type: "include"`

  - `workspace_ids: optional array of string`

    The IDs of the workspaces on the destination's list (`wrkspc_...`). At most 100 per request.

    On create, these workspaces become the destination's list. If you leave `workspace_ids` out, the list starts empty. If the API refuses one of the IDs, it doesn't create the destination.

    On update, `workspace_ids` replaces the whole list. A workspace that stays on the list keeps its entry and its `created_at`. An empty array empties the list.

    If you leave `workspace_ids` out and the type stays the same, the list doesn't change. If you leave it out and the type changes, the new list starts empty. After a change to `include` without `workspace_ids`, the destination doesn't cover any workspace until one is added. After a change to `exclude` without `workspace_ids`, it covers every workspace.

    An ID sent more than once is added once. An archived workspace can't be added to a list. An update can keep an archived workspace that is already on the list.
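
A list can hold 1,000 workspaces, but one request takes at most 100 IDs, and each update replaces the whole list. Sending several updates therefore doesn't accumulate IDs. One possible approach, sketched here with a hypothetical `plan_include` helper, is to send the first 100 and add the rest one at a time.

```python
from typing import List, Tuple

MAX_PER_REQUEST = 100
MAX_PER_LIST = 1000


def plan_include(workspace_ids: List[str]) -> Tuple[dict, List[str]]:
    """Hypothetical helper: the request body, plus the IDs to add one by one."""
    unique = list(dict.fromkeys(workspace_ids))  # Drop repeats, keep order.
    if len(unique) > MAX_PER_LIST:
        raise ValueError("a list holds at most 1,000 workspaces")
    body = {
        "workspaces": {"type": "include", "workspace_ids": unique[:MAX_PER_REQUEST]}
    }
    return body, unique[MAX_PER_REQUEST:]


# Hypothetical IDs.
body, remaining = plan_include([f"wrkspc_{n}" for n in range(130)])
print(len(body["workspaces"]["workspace_ids"]), len(remaining))  # 100 30
```

With this approach, the remaining workspaces aren't covered until they are added. For a small change to a long list, adding or removing single workspaces avoids that gap.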

### Telemetry Destination Workspaces Params

- `TelemetryDestinationWorkspacesParams = TelemetryDestinationWorkspacesAllParams or TelemetryDestinationWorkspacesIncludeParams or TelemetryDestinationWorkspacesExcludeParams`

  Which of the organization's workspaces a telemetry destination covers, as a create or update request sets it.

  - `TelemetryDestinationWorkspacesAllParams object`

    Cover every workspace of the organization. Doesn't take `workspace_ids`.

    An update that sets `all` empties the destination's workspace list.

    - `type: "all"`

  - `TelemetryDestinationWorkspacesIncludeParams object`

    Cover only the workspaces on the list.

    - `type: "include"`

    - `workspace_ids: optional array of string`

      The IDs of the workspaces on the destination's list (`wrkspc_...`). At most 100 per request.

      On create, these workspaces become the destination's list. If you leave `workspace_ids` out, the list starts empty. If the API refuses one of the IDs, it doesn't create the destination.

      On update, `workspace_ids` replaces the whole list. A workspace that stays on the list keeps its entry and its `created_at`. An empty array empties the list.

      If you leave `workspace_ids` out and the type stays the same, the list doesn't change. If you leave it out and the type changes, the new list starts empty. After a change to `include` without `workspace_ids`, the destination doesn't cover any workspace until one is added. After a change to `exclude` without `workspace_ids`, it covers every workspace.

      An ID sent more than once is added once. An archived workspace can't be added to a list. An update can keep an archived workspace that is already on the list.

  - `TelemetryDestinationWorkspacesExcludeParams object`

    Cover every workspace of the organization except the workspaces on the list.

    - `type: "exclude"`

    - `workspace_ids: optional array of string`

      The IDs of the workspaces on the destination's list (`wrkspc_...`). At most 100 per request.

      On create, these workspaces become the destination's list. If you leave `workspace_ids` out, the list starts empty. If the API refuses one of the IDs, it doesn't create the destination.

      On update, `workspace_ids` replaces the whole list. A workspace that stays on the list keeps its entry and its `created_at`. An empty array empties the list.

      If you leave `workspace_ids` out and the type stays the same, the list doesn't change. If you leave it out and the type changes, the new list starts empty. After a change to `include` without `workspace_ids`, the destination doesn't cover any workspace until one is added. After a change to `exclude` without `workspace_ids`, it covers every workspace.

      An ID sent more than once is added once. An archived workspace can't be added to a list. An update can keep an archived workspace that is already on the list.
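
The three variants above differ only in `type` and in whether they take `workspace_ids`. The following sketch builds the JSON value for the `workspaces` body parameter. `workspaces_param` is a hypothetical helper, the IDs are placeholders, and the sketch assumes workspace IDs contain no characters that need JSON escaping.

```bash
# Hypothetical helper; not part of the API.
# Usage: workspaces_param all | include [ID...] | exclude [ID...]
workspaces_param() {
  local type="$1" ids="" id
  shift
  case "$type" in
    all)
      # "all" doesn't take workspace_ids.
      [ $# -eq 0 ] || { echo "all doesn't take workspace_ids" >&2; return 1; }
      echo '{"type":"all"}'
      ;;
    include|exclude)
      # A request carries at most 100 IDs.
      [ $# -le 100 ] || { echo "at most 100 IDs per request" >&2; return 1; }
      # Assumption: IDs need no JSON escaping.
      for id in "$@"; do ids="${ids:+$ids,}\"$id\""; done
      printf '{"type":"%s","workspace_ids":[%s]}\n' "$type" "$ids"
      ;;
    *)
      echo "unknown type: $type" >&2
      return 1
      ;;
  esac
}

workspaces_param include wrkspc_a wrkspc_b
# prints: {"type":"include","workspace_ids":["wrkspc_a","wrkspc_b"]}
```

This helper always sends `workspace_ids` for `include` and `exclude`, so calling it without IDs produces an empty array, which empties the list on update.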

## Telemetry Destinations › Workspaces

### List Telemetry Destination Workspaces

**GET** `/v1/organizations/telemetry_destinations/{destination_id}/workspaces`

List the workspaces on a destination's workspace list, newest entry first.

A destination whose `workspaces.type` is `all` doesn't have a list, so the response contains no entries. The list includes archived workspaces.

See the [OpenTelemetry export guide](https://platform.claude.com/docs/en/manage-claude/opentelemetry/api?sdk=http#choose-workspaces-for-a-destination) to learn more about choosing workspaces for a destination.

#### Path parameters

- `destination_id: string`

  ID of the destination (`tdst_...`).

#### Query parameters

- `limit: optional number`

  Number of entries to return per page, between 1 and 1,000. Defaults to 20.

  format: int32

- `page: optional string`

  Opaque cursor from a previous response's `next_page`. Leave it out to get the first page.

#### Headers

- `"anthropic-version": optional string`

  The version of the Claude API you want to use.

  Read more about versioning and our version history [here](https://platform.claude.com/docs/en/api/versioning?sdk=http).

#### Returns

- `data: array of TelemetryDestinationWorkspace`

  Entries on this page, newest first.

  - `type: "telemetry_destination_workspace"`

  - `created_at: string`

    Time the workspace was added to the list.

    format: date-time

  - `telemetry_destination_id: string`

    ID of the telemetry destination (`tdst_...`).

  - `workspace_id: string`

    ID of the workspace (`wrkspc_...`).

- `next_page: string or null`

  Cursor for the next page. Null on the last page.
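
To read a whole list, pass each response's `next_page` back as `page` until it is null. A minimal sketch follows. `list_destination_workspaces` is a hypothetical helper, and it extracts fields with `grep` and `sed` on the assumption that IDs and cursors contain no quote characters; a JSON parser is safer in production.

```bash
# Hypothetical helper; prints one workspace ID per line, newest entry first.
# Usage: list_destination_workspaces "$DESTINATION_ID"
list_destination_workspaces() {
  local destination_id="$1" page="" body
  while :; do
    # -G sends the --data-urlencode values as query parameters.
    # The page parameter is left out on the first request.
    body=$(curl -fsS -G "https://api.anthropic.com/v1/organizations/telemetry_destinations/$destination_id/workspaces" \
        --data-urlencode "limit=1000" \
        ${page:+--data-urlencode "page=$page"} \
        -H 'anthropic-version: 2026-10-21' \
        -H "Authorization: Bearer $ANTHROPIC_API_KEY") || return 1

    # Assumption: values contain no quote characters.
    printf '%s\n' "$body" | grep -o '"workspace_id": *"[^"]*"' | cut -d'"' -f4

    # A null next_page doesn't match the pattern, so page becomes empty.
    page=$(printf '%s\n' "$body" | sed -n 's/.*"next_page": *"\([^"]*\)".*/\1/p')
    [ -n "$page" ] || break
  done
}
```

The cursor is opaque, so the sketch URL-encodes it and passes it back unchanged.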

#### Example

```bash
curl https://api.anthropic.com/v1/organizations/telemetry_destinations/$DESTINATION_ID/workspaces \
    -H 'anthropic-version: 2026-10-21' \
    -H "Authorization: Bearer $ANTHROPIC_API_KEY"
```

##### Response (200)

```json
{
  "data": [
    {
      "created_at": "2019-12-27T18:11:19.117Z",
      "telemetry_destination_id": "telemetry_destination_id",
      "type": "telemetry_destination_workspace",
      "workspace_id": "workspace_id"
    }
  ],
  "next_page": "next_page"
}
```

#### Example (Claude Platform on AWS)

```bash
curl https://aws-external-anthropic.$AWS_REGION.api.aws/v1/organizations/telemetry_destinations/$DESTINATION_ID/workspaces \
    -H 'anthropic-version: 2026-10-21' \
    --aws-sigv4 "aws:amz:$AWS_REGION:aws-external-anthropic" \
    --user "$AWS_ACCESS_KEY_ID:$AWS_SECRET_ACCESS_KEY" \
    -H "x-amz-security-token: $AWS_SESSION_TOKEN" \
    -H "anthropic-workspace-id: $ANTHROPIC_AWS_WORKSPACE_ID"
```

#### Example (Google Cloud, Anthropic managed)

```bash
curl https://claude.googleapis.com/v1/projects/$ANTHROPIC_GOOGLE_CLOUD_PROJECT/locations/global/claudeOrganization/invoke/v1/organizations/telemetry_destinations/$DESTINATION_ID/workspaces \
    -H 'anthropic-version: 2026-10-21' \
    -H "Authorization: Bearer $(gcloud auth application-default print-access-token)"
```

### Add a Telemetry Destination Workspace

**POST** `/v1/organizations/telemetry_destinations/{destination_id}/workspaces/{workspace_id}`

Add one workspace to a destination's workspace list.

Under `include`, the workspace's spans start going to the destination. Under `exclude`, they stop. A list holds at most 1,000 workspaces.

Adding a workspace that is already on the list changes nothing and returns the existing entry. An archived workspace that isn't on the list yet can't be added. A destination whose `workspaces.type` is `all` doesn't have a list, so the API returns 400. To change which workspaces such a destination covers, update its `workspaces`.

See the [OpenTelemetry export guide](https://platform.claude.com/docs/en/manage-claude/opentelemetry/api?sdk=http#choose-workspaces-for-a-destination) to learn more about choosing workspaces for a destination.
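
A create or update request carries at most 100 IDs, while a list holds up to 1,000, so one way to build a longer list is to call this endpoint once per workspace. The sketch below does that. `add_workspaces` is a hypothetical helper, and it assumes that any status other than 200 means the workspace wasn't added.

```bash
# Hypothetical helper; adds each workspace and reports the ones that fail.
# Usage: add_workspaces "$DESTINATION_ID" wrkspc_a wrkspc_b
add_workspaces() {
  local destination_id="$1" workspace_id status failed=0
  shift
  for workspace_id in "$@"; do
    # Discard the body and keep only the HTTP status code.
    status=$(curl -sS -o /dev/null -w '%{http_code}' \
        "https://api.anthropic.com/v1/organizations/telemetry_destinations/$destination_id/workspaces/$workspace_id" \
        -X POST \
        -H 'Content-Length: 0' \
        -H 'anthropic-version: 2026-10-21' \
        -H "Authorization: Bearer $ANTHROPIC_API_KEY")
    # Assumption: every status other than 200 is a failure.
    if [ "$status" != 200 ]; then
      echo "$workspace_id: HTTP $status" >&2
      failed=1
    fi
  done
  return "$failed"
}
```

Because adding a workspace that is already on the list changes nothing, you can rerun the whole loop after a partial failure.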

#### Path parameters

- `destination_id: string`

  ID of the destination (`tdst_...`).

- `workspace_id: string`

  ID of the workspace to add (`wrkspc_...`).

#### Headers

- `"anthropic-version": optional string`

  The version of the Claude API you want to use.

  Read more about versioning and our version history [here](https://platform.claude.com/docs/en/api/versioning?sdk=http).

#### Returns

- `TelemetryDestinationWorkspace object`

  A workspace on a telemetry destination's workspace list.

  Under `include`, the destination covers the workspace. Under `exclude`, the destination doesn't cover it. The entry doesn't have an `id`. Its `telemetry_destination_id` and `workspace_id` together identify it.

  - `type: "telemetry_destination_workspace"`

  - `created_at: string`

    Time the workspace was added to the list.

    format: date-time

  - `telemetry_destination_id: string`

    ID of the telemetry destination (`tdst_...`).

  - `workspace_id: string`

    ID of the workspace (`wrkspc_...`).
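
What an entry means depends on the destination's `workspaces.type`. The following sketch expresses that rule as a local check. `covers` is a hypothetical helper, the IDs are placeholders, and the sketch looks only at the type and the list, not at whether the destination is enabled.

```bash
# Hypothetical helper; exits 0 if the destination covers the workspace.
# Usage: covers TYPE WORKSPACE_ID [LISTED_ID...]
covers() {
  local type="$1" workspace_id="$2" listed=no id
  shift 2
  # Check whether the workspace has an entry on the list.
  for id in "$@"; do
    if [ "$id" = "$workspace_id" ]; then listed=yes; fi
  done
  case "$type" in
    all)     return 0 ;;              # no list, every workspace is covered
    include) [ "$listed" = yes ] ;;   # only listed workspaces are covered
    exclude) [ "$listed" = no ] ;;    # listed workspaces are left out
    *)       return 2 ;;              # unknown type
  esac
}

if covers exclude wrkspc_c wrkspc_a wrkspc_b; then echo covered; fi  # prints: covered
```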

#### Example

```bash
curl https://api.anthropic.com/v1/organizations/telemetry_destinations/$DESTINATION_ID/workspaces/$WORKSPACE_ID \
    -X POST \
    -H 'Content-Length: 0' \
    -H 'anthropic-version: 2026-10-21' \
    -H "Authorization: Bearer $ANTHROPIC_API_KEY"
```

##### Response (200)

```json
{
  "created_at": "2019-12-27T18:11:19.117Z",
  "telemetry_destination_id": "telemetry_destination_id",
  "type": "telemetry_destination_workspace",
  "workspace_id": "workspace_id"
}
```

#### Example (Claude Platform on AWS)

```bash
curl https://aws-external-anthropic.$AWS_REGION.api.aws/v1/organizations/telemetry_destinations/$DESTINATION_ID/workspaces/$WORKSPACE_ID \
    -X POST \
    -H 'anthropic-version: 2026-10-21' \
    --aws-sigv4 "aws:amz:$AWS_REGION:aws-external-anthropic" \
    --user "$AWS_ACCESS_KEY_ID:$AWS_SECRET_ACCESS_KEY" \
    -H "x-amz-security-token: $AWS_SESSION_TOKEN" \
    -H "anthropic-workspace-id: $ANTHROPIC_AWS_WORKSPACE_ID"
```

#### Example (Google Cloud, Anthropic managed)

```bash
curl https://claude.googleapis.com/v1/projects/$ANTHROPIC_GOOGLE_CLOUD_PROJECT/locations/global/claudeOrganization/invoke/v1/organizations/telemetry_destinations/$DESTINATION_ID/workspaces/$WORKSPACE_ID \
    -X POST \
    -H 'Content-Length: 0' \
    -H 'anthropic-version: 2026-10-21' \
    -H "Authorization: Bearer $(gcloud auth application-default print-access-token)"
```

### Remove a Telemetry Destination Workspace

**DELETE** `/v1/organizations/telemetry_destinations/{destination_id}/workspaces/{workspace_id}`

Remove one workspace from a destination's workspace list.

Under `include`, the workspace's spans stop going to the destination. Under `exclude`, they start going to it. An archived workspace can be removed too.

The API returns 404 when the workspace isn't on the list. A destination whose `workspaces.type` is `all` doesn't have a list, so the API returns 400.

See the [OpenTelemetry export guide](https://platform.claude.com/docs/en/manage-claude/opentelemetry/api?sdk=http#choose-workspaces-for-a-destination) to learn more about choosing workspaces for a destination.
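
Unlike a repeated add, a repeated remove returns 404. A script that only needs the workspace to be off the list can treat that status as success, as in this minimal sketch. `remove_workspace` is a hypothetical helper, and it assumes the destination ID is valid, so that a 404 refers to the list entry rather than the destination.

```bash
# Hypothetical helper; makes sure a workspace is off a destination's list.
# Usage: remove_workspace "$DESTINATION_ID" "$WORKSPACE_ID"
remove_workspace() {
  local destination_id="$1" workspace_id="$2" status
  # Discard the body and keep only the HTTP status code.
  status=$(curl -sS -o /dev/null -w '%{http_code}' \
      "https://api.anthropic.com/v1/organizations/telemetry_destinations/$destination_id/workspaces/$workspace_id" \
      -X DELETE \
      -H 'anthropic-version: 2026-10-21' \
      -H "Authorization: Bearer $ANTHROPIC_API_KEY")
  case "$status" in
    200) echo "removed" ;;
    # Assumption: the destination exists, so 404 means "not on the list".
    404) echo "not on the list" ;;
    # 400 is what a destination of type "all" returns.
    *)   echo "failed: HTTP $status" >&2; return 1 ;;
  esac
}
```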

#### Path parameters

- `destination_id: string`

  ID of the destination (`tdst_...`).

- `workspace_id: string`

  ID of the workspace to remove (`wrkspc_...`).

#### Headers

- `"anthropic-version": optional string`

  The version of the Claude API you want to use.

  Read more about versioning and our version history [here](https://platform.claude.com/docs/en/api/versioning?sdk=http).

#### Returns

- `DeletedTelemetryDestinationWorkspace object`

  Confirmation that a workspace was removed from a destination's list.

  - `type: "telemetry_destination_workspace_deleted"`

  - `telemetry_destination_id: string`

    ID of the telemetry destination (`tdst_...`).

  - `workspace_id: string`

    ID of the workspace that was removed (`wrkspc_...`).

#### Example

```bash
curl https://api.anthropic.com/v1/organizations/telemetry_destinations/$DESTINATION_ID/workspaces/$WORKSPACE_ID \
    -X DELETE \
    -H 'anthropic-version: 2026-10-21' \
    -H "Authorization: Bearer $ANTHROPIC_API_KEY"
```

##### Response (200)

```json
{
  "telemetry_destination_id": "telemetry_destination_id",
  "type": "telemetry_destination_workspace_deleted",
  "workspace_id": "workspace_id"
}
```

#### Example (Claude Platform on AWS)

```bash
curl https://aws-external-anthropic.$AWS_REGION.api.aws/v1/organizations/telemetry_destinations/$DESTINATION_ID/workspaces/$WORKSPACE_ID \
    -X DELETE \
    -H 'anthropic-version: 2026-10-21' \
    --aws-sigv4 "aws:amz:$AWS_REGION:aws-external-anthropic" \
    --user "$AWS_ACCESS_KEY_ID:$AWS_SECRET_ACCESS_KEY" \
    -H "x-amz-security-token: $AWS_SESSION_TOKEN" \
    -H "anthropic-workspace-id: $ANTHROPIC_AWS_WORKSPACE_ID"
```

#### Example (Google Cloud, Anthropic managed)

```bash
curl https://claude.googleapis.com/v1/projects/$ANTHROPIC_GOOGLE_CLOUD_PROJECT/locations/global/claudeOrganization/invoke/v1/organizations/telemetry_destinations/$DESTINATION_ID/workspaces/$WORKSPACE_ID \
    -X DELETE \
    -H 'anthropic-version: 2026-10-21' \
    -H "Authorization: Bearer $(gcloud auth application-default print-access-token)"
```