---
title: Test a Telemetry Destination
url: https://platform.claude.com/docs/en/api/organization/telemetry_destinations/test
---

# Test a Telemetry Destination

**POST** `/v1/organizations/telemetry_destinations/{destination_id}/test`

Send one test span, named `anthropic.test`, to the destination and report how the destination answered. The span is sent once, without retries, and carries the destination's registered headers.

The response status is 200 whether or not the destination answered with a 2xx status. Read the outcome from `result`: its type is either `success`, or `failure` with the reason in `error`.

A test does not change the destination's configuration, `state`, or `delivery_health`, and a disabled destination can also be tested. Wait 10 seconds between tests of the same destination; a request that comes sooner may be answered with status 429.
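
The 10-second interval matters mostly when a script tests the same destination more than once. The following is a minimal sketch of one way to handle it: wait 10 seconds after a 429, then try again. The URL and headers are the ones used on this page. The function name `test_destination` and the default of three attempts are hypothetical choices, not part of the API.

```bash
# Hypothetical helper: prints the response body when the API answers 200.
# Usage: test_destination DESTINATION_ID [MAX_ATTEMPTS]
test_destination() {
  local destination_id="$1"
  local max_attempts="${2:-3}" # Assumption: three attempts is an arbitrary default.
  local url="https://api.anthropic.com/v1/organizations/telemetry_destinations/${destination_id}/test"
  local attempt=1
  local response http_code

  while [ "$attempt" -le "$max_attempts" ]; do
    # -w appends the HTTP status code on its own line after the body.
    response=$(curl -sS "$url" \
      -X POST \
      -H 'Content-Length: 0' \
      -H 'anthropic-version: 2026-10-21' \
      -H "Authorization: Bearer $ANTHROPIC_API_KEY" \
      -w '\n%{http_code}') || return 1
    http_code=$(printf '%s\n' "$response" | tail -n 1)

    case "$http_code" in
      200)
        # Drop the status line and print only the body.
        printf '%s\n' "$response" | sed '$d'
        return 0
        ;;
      429)
        # Too soon after the previous test: wait, unless this was the last attempt.
        if [ "$attempt" -lt "$max_attempts" ]; then sleep 10; fi
        ;;
      *)
        echo "unexpected HTTP status $http_code" >&2
        return 1
        ;;
    esac
    attempt=$((attempt + 1))
  done

  echo "still rate limited after $max_attempts attempts" >&2
  return 1
}
```

Call it as `test_destination "$DESTINATION_ID"`. An exit status of 0 only means that the API answered 200; whether the span was delivered is in the `result` field of the printed body.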

## Path parameters

- `destination_id: string`

  ID of the destination to test (starts with `tdst_`).

## Headers

- `"anthropic-version": optional string`

  The version of the Claude API you want to use.

  Read more about [versioning and our version history](https://platform.claude.com/docs/en/api/versioning?sdk=http).

## Returns

- `TelemetryDestinationTestResponse object`

  The result of one test span sent to a destination.

  - `type: "telemetry_destination_test"`

  - `result: TelemetryDestinationTestResult`

    The outcome of the test: `success` when the destination answered with a 2xx status, otherwise `failure` with the reason.

    - `TelemetryDestinationTestSuccess object`

      The destination answered the test span with a 2xx status.

      - `type: "success"`

    - `TelemetryDestinationTestFailure object`

      The test span was not delivered.

      - `type: "failure"`

      - `error: string`

        A message that describes why the test span was not delivered, including the HTTP status code when the destination returned one. Examples: `HTTP error (status 403)`, `timeout`, `TLS failure`. It has the same form as the destination's `delivery_health.last_error` and never contains the destination's response body, any header value, a network address, or TLS details.
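
Both outcomes arrive with status 200, so a caller has to branch on `result.type`. The sketch below turns a response body into a message and an exit status. The function name `check_test_result` and its messages are hypothetical. It uses text matching instead of a JSON parser, and it assumes that `result` is the only object whose type can be `success` and that `error` contains no escaped quotes.

```bash
# Hypothetical helper: reads a test response body on stdin.
# Returns 0 when the span was delivered and 1 otherwise.
check_test_result() {
  local body reason
  # Join the body into one line so pretty-printed JSON also matches.
  body=$(tr -d '\n')

  # Assumption: only `result` can have the type "success".
  if printf '%s\n' "$body" | grep -Eq '"type"[[:space:]]*:[[:space:]]*"success"'; then
    echo "delivered"
    return 0
  fi

  # Assumption: the error message contains no escaped double quotes.
  reason=$(printf '%s\n' "$body" | sed -n 's/.*"error"[[:space:]]*:[[:space:]]*"\([^"]*\)".*/\1/p')
  echo "not delivered: ${reason:-unknown reason}"
  return 1
}

# Illustrative body; `|| true` keeps the expected failure from stopping a script.
echo '{"result":{"type":"failure","error":"timeout"},"type":"telemetry_destination_test"}' |
  check_test_result || true
# → not delivered: timeout
```

Where a JSON parser such as `jq` is available, reading `.result.type` and `.result.error` with it avoids both assumptions.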

## Example

```bash
# The request has no body, so Content-Length is 0.
curl "https://api.anthropic.com/v1/organizations/telemetry_destinations/$DESTINATION_ID/test" \
    -X POST \
    -H 'Content-Length: 0' \
    -H 'anthropic-version: 2026-10-21' \
    -H "Authorization: Bearer $ANTHROPIC_API_KEY"
```

### Response (200)

```json
{
  "result": {
    "type": "success"
  },
  "type": "telemetry_destination_test"
}
```
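
A failed test also returns status 200. The following body is an illustrative sketch assembled from the schema on this page, assuming a destination that answered with status 403; it is not a captured response, and the field order is an assumption.

```json
{
  "result": {
    "error": "HTTP error (status 403)",
    "type": "failure"
  },
  "type": "telemetry_destination_test"
}
```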

## Example (Claude Platform on AWS)

```bash
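# curl signs the request with AWS Signature Version 4 (--aws-sigv4 requires curl 7.75.0 or later).
# The x-amz-security-token header carries the session token of temporary AWS credentials.
curl "https://aws-external-anthropic.$AWS_REGION.api.aws/v1/organizations/telemetry_destinations/$DESTINATION_ID/test" \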
    -X POST \
    -H 'anthropic-version: 2026-10-21' \
    --aws-sigv4 "aws:amz:$AWS_REGION:aws-external-anthropic" \
    --user "$AWS_ACCESS_KEY_ID:$AWS_SECRET_ACCESS_KEY" \
    -H "x-amz-security-token: $AWS_SESSION_TOKEN" \
    -H "anthropic-workspace-id: $ANTHROPIC_AWS_WORKSPACE_ID"
```

## Example (Google Cloud, Anthropic managed)

```bash
# The bearer token comes from your Application Default Credentials.
curl "https://claude.googleapis.com/v1/projects/$ANTHROPIC_GOOGLE_CLOUD_PROJECT/locations/global/claudeOrganization/invoke/v1/organizations/telemetry_destinations/$DESTINATION_ID/test" \
    -X POST \
    -H 'Content-Length: 0' \
    -H 'anthropic-version: 2026-10-21' \
    -H "Authorization: Bearer $(gcloud auth application-default print-access-token)"
```