---
title: Update a Telemetry Destination
url: https://platform.claude.com/docs/en/api/organization/telemetry_destinations/update
---

# Update a Telemetry Destination

**POST** `/v1/organizations/telemetry_destinations/{destination_id}`

Change a telemetry destination's settings, its state, or which workspaces it covers.

Send at least one field. Omitted fields keep their stored values, with one exception: changing the endpoint's hostname or port removes the registered headers. Only `display_name`, `traces`, `traces.endpoint_url`, `traces.content_mode`, `traces.max_content_bytes`, and individual `headers` values accept `null`.
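
The difference between omitting a field and sending `null` is easiest to see in a request body. This is a minimal sketch: the function names `partial_update_body` and `update_destination` are hypothetical, and the URL and headers follow this page's curl example for `api.anthropic.com`.

```bash
# Hypothetical helper: prints a body that changes two settings only.
# $1 is the new content mode, "metadata_only" or "content".
partial_update_body() {
  # display_name is null, which clears the stored name.
  # The other traces settings are omitted, so they keep their stored values.
  printf '{"display_name":null,"traces":{"content_mode":"%s"}}' "$1"
}

# Hypothetical helper: sends body $2 to the destination with ID $1.
# curl uses POST because -d is set.
update_destination() {
  curl -sS "https://api.anthropic.com/v1/organizations/telemetry_destinations/$1" \
    -H 'Content-Type: application/json' \
    -H 'anthropic-version: 2026-10-21' \
    -H "Authorization: Bearer $ANTHROPIC_API_KEY" \
    -d "$2"
}
```

For example, `update_destination "$DESTINATION_ID" "$(partial_update_body metadata_only)"` clears the name and sets the content mode, and leaves the endpoint, headers, state, and workspaces as they are.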

If another request changes the destination while the update runs, the API returns a 409 `conflict_error`. Read the destination again, then retry the update.
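
One way to handle the conflict is a read, build, and update loop. This sketch assumes that a `GET` on the same URL returns the destination, which this page doesn't document. The function names and the limit of three attempts are hypothetical.

```bash
# Hypothetical helper: calls the URL of destination $1, writes the response
# body to file $2, and prints the HTTP status. Extra arguments go to curl.
call_destination() {
  local id="$1" out="$2"
  shift 2
  curl -sS -o "$out" -w '%{http_code}' \
    "https://api.anthropic.com/v1/organizations/telemetry_destinations/$id" \
    -H 'anthropic-version: 2026-10-21' \
    -H "Authorization: Bearer $ANTHROPIC_API_KEY" \
    "$@"
}

# Hypothetical helper: $1 is the destination ID. $2 names a function that
# takes the path of the freshly read destination and prints the update body.
# Prints the last HTTP status it received.
update_with_retry() {
  local id="$1" build_body="$2" current status attempt
  current=$(mktemp)
  for attempt in 1 2 3; do  # assumption: three attempts are enough
    # Assumption: GET on the same URL reads the destination.
    status=$(call_destination "$id" "$current")
    [ "$status" = 200 ] || break
    status=$(call_destination "$id" /dev/null \
      -H 'Content-Type: application/json' -d "$("$build_body" "$current")")
    # Only a 409 leads to another read and another attempt.
    [ "$status" = 409 ] || break
  done
  rm -f "$current"
  echo "$status"
}
```

Building the body inside the loop means each attempt starts from the destination's latest state, not from the state before the conflict.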

See the [OpenTelemetry export guide](https://platform.claude.com/docs/en/manage-claude/opentelemetry/api?sdk=http#delivery-and-health) to learn more about changing a destination.

## Path parameters

- `destination_id: string`

  ID of the destination (`tdst_...`).

## Headers

- `"anthropic-version": optional string`

  The version of the Claude API you want to use.

  Read more about [versioning and our version history](https://platform.claude.com/docs/en/api/versioning?sdk=http).

## Body parameters

- `display_name: optional string or null`

  New human-readable name, 1 to 255 characters. `null` clears it.

- `endpoint_url: optional string`

  The new base URL of the destination's OTLP/HTTP endpoint. The same rules as on create apply.

  A change of hostname or port first removes every registered header, so send the headers for the new endpoint in the same request. When the destination has a `traces.endpoint_url`, such a change must also set `traces.endpoint_url` to a URL with the new hostname and port, or to `null`. A change of the path alone keeps the headers.

  maxLength: 2048

- `headers: optional map[string] or null`

  Headers to set or remove. The API merges them into the destination's headers by name.

  Names compare case-insensitively. A string value sets or replaces that header. A `null` value removes it. Headers that you omit don't change. The field itself can't be `null`.

  A request that sets a header value must also include `endpoint_url`. The current URL is accepted.

  The resulting set must stay within the same limits as on create. When the request sets a value, each stored value that it doesn't set counts as 4,096 bytes toward the 16,384-byte limit, because you can't read its real length. Four such values already use the whole limit (4 × 4,096 = 16,384). To change one header of a destination that has four or more other headers, send the values of the other headers again in the same request.

- `state: optional TelemetryDestinationStateParams`

  Whether the destination receives deliveries after the update. The field can't be `null`.

  - `TelemetryDestinationStateEnabledParams object`

    Start deliveries to the telemetry destination again.

    This doesn't reset `delivery_health`.

    - `type: "enabled"`

  - `TelemetryDestinationStateDisabledParams object`

    Stop deliveries to the telemetry destination.

    Spans produced while it is disabled aren't delivered later. A destination that is already disabled keeps its `reason`.

    - `type: "disabled"`

- `traces: optional TelemetryDestinationTracesParams or null`

  The traces settings to change. Omitted settings keep their stored values.

  `null` sets every traces setting to its create default.

  - `content_mode: optional TelemetryDestinationContentMode or null`

    What the exported spans contain. Defaults to `metadata_only` on create.

    On update, `null` sets `metadata_only`.

    - `"metadata_only"`

      The spans contain identifiers, timing, status, token counts, and similar metadata. They don't contain prompt text, completion text, or tool inputs and outputs.

    - `"content"`

      The spans contain the same metadata as `metadata_only`, plus message and tool content.

      An organization with a data-handling restriction, such as under HIPAA, can't choose this mode. The API exports only metadata for such an organization, even to a destination that already has `content`.

  - `enabled: optional boolean`

    Whether the destination receives traces. Defaults to `true` on create. The field can't be `null`.

  - `endpoint_url: optional string or null`

    The full URL of your collector's traces endpoint, for a collector that takes traces on a path other than `/v1/traces`. The API posts traces to it exactly as given and appends nothing.

    The same rules as for the destination's `endpoint_url` apply, except that any path is allowed. It must have the same scheme, host, and port as the destination's `endpoint_url`. At most 2,048 characters.

    On create, `null` is the same as leaving it out. On update, `null` removes it. The API then posts traces to the destination's `endpoint_url` with `/v1/traces` appended. A change of this URL alone keeps the registered headers.

    maxLength: 2048

  - `max_content_bytes: optional number or null`

    The maximum number of bytes of content that one exported span can contain, from 1 up to the API's maximum. `null` sets no bound of its own, so only the API's maximum applies.

    On create, leaving it out is the same as `null`. The error for a value above the maximum states the maximum.

    format: int32

- `workspaces: optional TelemetryDestinationWorkspacesParams`

  The new workspace scope, in the same form as on create. The field can't be `null`.

  While the destination's list has more than 750 workspaces, the API refuses an update that changes the type or sends `workspace_ids`.

  - `TelemetryDestinationWorkspacesAllParams object`

    Cover every workspace of the organization. Doesn't take `workspace_ids`.

    An update that sets `all` empties the destination's workspace list.

    - `type: "all"`

  - `TelemetryDestinationWorkspacesIncludeParams object`

    Cover only the workspaces on the list.

    - `type: "include"`

    - `workspace_ids: optional array of string`

      The IDs of the workspaces on the destination's list (`wrkspc_...`). At most 100 per request.

      On create, these workspaces become the destination's list. If you leave `workspace_ids` out, the list starts empty. If the API refuses one of the IDs, it doesn't create the destination.

      On update, `workspace_ids` replaces the whole list. A workspace that stays on the list keeps its entry and its `created_at`. An empty array empties the list.

      If you leave `workspace_ids` out and the type stays the same, the list doesn't change. If you leave it out and the type changes, the new list starts empty. After a change to `include` without `workspace_ids`, the destination doesn't cover any workspace until one is added. After a change to `exclude` without `workspace_ids`, it covers every workspace.

      An ID sent more than once is added once. An archived workspace can't be added to a list. An update can keep an archived workspace that is already on the list.

  - `TelemetryDestinationWorkspacesExcludeParams object`

    Cover every workspace of the organization except the workspaces on the list.

    - `type: "exclude"`

    - `workspace_ids: optional array of string`

      The IDs of the workspaces on the destination's list (`wrkspc_...`). At most 100 per request.

      On create, these workspaces become the destination's list. If you leave `workspace_ids` out, the list starts empty. If the API refuses one of the IDs, it doesn't create the destination.

      On update, `workspace_ids` replaces the whole list. A workspace that stays on the list keeps its entry and its `created_at`. An empty array empties the list.

      If you leave `workspace_ids` out and the type stays the same, the list doesn't change. If you leave it out and the type changes, the new list starts empty. After a change to `include` without `workspace_ids`, the destination doesn't cover any workspace until one is added. After a change to `exclude` without `workspace_ids`, it covers every workspace.

      An ID sent more than once is added once. An archived workspace can't be added to a list. An update can keep an archived workspace that is already on the list.
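
The size rule for `headers` can be estimated before you send a request. This is a rough sketch: `header_bytes` is a hypothetical name. Header names and values together count toward the 16,384-byte limit, and the limit applies to the resulting set of headers. The API's own check may differ.

```bash
# Hypothetical helper: prints the estimated bytes counted toward the limit.
# $1 is the number of stored headers the request neither sets nor removes.
# The remaining arguments are the names of all headers in the resulting set
# and the values the request sets.
header_bytes() {
  # Each stored value the request doesn't set counts as 4,096 bytes.
  local total=$(($1 * 4096)) value
  shift
  for value in "$@"; do
    # Each name and each value the request sets counts as its byte length.
    total=$((total + $(printf '%s' "$value" | wc -c)))
  done
  echo "$total"
}

header_bytes 3 x-a x-b x-c Authorization 'Bearer abc'      # prints 12320, within 16384
header_bytes 4 x-a x-b x-c x-d Authorization 'Bearer abc'  # prints 16419, above 16384
```

In the second case, sending the other four values again replaces their 4,096-byte estimates with their real lengths.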
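
Because `workspace_ids` replaces the whole list, a request must name every workspace that should stay on it. This sketch builds the `workspaces` field for the three types. The name `workspaces_body` and the sample IDs are hypothetical.

```bash
# Hypothetical helper: $1 is "all", "include", or "exclude".
# The remaining arguments are the complete new list of workspace IDs.
workspaces_body() {
  local scope="$1" ids="" id
  shift
  if [ "$scope" = all ]; then
    # The all type doesn't take workspace_ids.
    printf '{"workspaces":{"type":"all"}}'
    return 0
  fi
  if [ "$#" -gt 100 ]; then
    echo 'at most 100 workspace IDs per request' >&2
    return 1
  fi
  for id in "$@"; do
    # Quote each ID and put a comma before all but the first.
    ids="$ids${ids:+,}\"$id\""
  done
  printf '{"workspaces":{"type":"%s","workspace_ids":[%s]}}' "$scope" "$ids"
}

# Hypothetical IDs.
workspaces_body include wrkspc_a wrkspc_b
```

Called with `include` or `exclude` and no IDs, the helper sends an empty array, which empties the list.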

## Returns

- `TelemetryDestination object`

  An OpenTelemetry destination: an OTLP/HTTP endpoint, the request headers sent with every delivery to it, what the exported spans contain, and which workspaces it covers. A destination belongs to an organization. A workspace's spans go to every enabled destination that covers it.

  - `type: "telemetry_destination"`

  - `id: string`

    The unique ID of the destination (`tdst_...`).

  - `created_at: string`

    Time the destination was created.

    format: date-time

  - `delivery_health: TelemetryDestinationDeliveryHealth`

    The most recent delivery results for this destination.

    - `traces: TelemetryDestinationSignalDeliveryHealth`

      The most recent results of delivering spans to this destination.

      - `last_error: string or null`

        A message that describes the most recent failed delivery to the destination, or `null` if no delivery has failed yet.

        Examples are `temporary DNS failure`, `TLS failure`, `timeout`, `connection failure`, `invalid address`, `HTTP error (status 503)`, and `redirect (status 301)`. The message is `invalid address` both for a hostname that doesn't exist and for an address that isn't publicly routable. It never contains the endpoint's response body, a header value, a network address, or TLS details.

        `last_error` and `last_error_at` always change together. A later successful delivery doesn't clear them. If `last_success_at` is later than `last_error_at`, a delivery has succeeded since this failure.

        See the [OpenTelemetry export guide](https://platform.claude.com/docs/en/manage-claude/opentelemetry/api?sdk=http#delivery-errors) to learn the likely cause of each error.

      - `last_error_at: string or null`

        Time of the failure that `last_error` describes, or `null` if no delivery has failed yet. Changes together with `last_error`.

        format: date-time

      - `last_success_at: string or null`

        Time of the most recent successful delivery to the destination, or `null` if no delivery has succeeded yet.

        format: date-time

  - `display_name: string or null`

    Human-readable name for the destination, or `null` if none is set.

  - `endpoint_url: string`

    The base URL of the destination's OTLP/HTTP endpoint, exactly as registered.

    The API appends the per-signal path, such as `/v1/traces`, on delivery, unless `traces.endpoint_url` is set.

  - `header_names: array of string`

    Names of the registered request headers. Header values are write-only and are never returned.

  - `state: TelemetryDestinationState`

    Whether the destination receives deliveries.

    - `TelemetryDestinationStateEnabled object`

      The telemetry destination receives the spans of the workspaces that it covers.

      - `type: "enabled"`

    - `TelemetryDestinationStateDisabled object`

      The API doesn't deliver anything to the telemetry destination.

      Spans produced while it is disabled aren't delivered later.

      - `type: "disabled"`

      - `reason: TelemetryDestinationDisabledReason`

        Whether a caller or the API disabled the destination and, when the API did, why. Read-only.

        - `TelemetryDestinationDisabledReasonCaller object`

          A caller disabled the destination with an update that set `state` to `disabled`.

          - `type: "caller"`

        - `TelemetryDestinationDisabledReasonSustainedFailure object`

          The API disabled the destination because deliveries to it kept failing, with no successful delivery in between, for longer than a threshold. Anthropic configures this threshold, and it isn't part of this contract. When the most recent failure was an invalid address, the reason is `invalid_address` instead.

          - `type: "sustained_failure"`

        - `TelemetryDestinationDisabledReasonInvalidAddress object`

          The API disabled the destination because deliveries to it failed for longer than the same threshold as for `sustained_failure`, and the most recent failure was an invalid address.

          An address is invalid in two cases. Either the DNS answer says that the endpoint's hostname doesn't exist or doesn't have an address, or the address that the API would connect to isn't publicly routable or is reserved, for example a loopback, link-local, private-network, or cloud-metadata address. The API doesn't connect to such an address, and it retries the delivery a bounded number of times, as it does after a timeout.

          A DNS lookup that times out or ends in a server failure is a temporary DNS failure, not an invalid address.

          - `type: "invalid_address"`

        - `TelemetryDestinationDisabledReasonRedirect object`

          The API disabled the destination because the endpoint answered a delivery with a 3xx status. Redirects are never followed, and one such answer disables the destination at once.

          - `type: "redirect"`

  - `traces: TelemetryDestinationTraces`

    The destination's settings for the traces it receives.

    - `content_mode: TelemetryDestinationContentMode`

      What the exported spans contain.

      - `"metadata_only"`

        The spans contain identifiers, timing, status, token counts, and similar metadata. They don't contain prompt text, completion text, or tool inputs and outputs.

      - `"content"`

        The spans contain the same metadata as `metadata_only`, plus message and tool content.

        An organization with a data-handling restriction, such as under HIPAA, can't choose this mode. The API exports only metadata for such an organization, even to a destination that already has `content`.

    - `enabled: boolean`

      Whether the destination receives traces. A destination whose `enabled` is `false` keeps its other settings.

    - `endpoint_url: string or null`

      The full URL that the API posts traces to, exactly as registered, or `null` if the destination doesn't have one.

      When it is `null`, the API posts traces to the destination's `endpoint_url` with `/v1/traces` appended.

    - `max_content_bytes: number or null`

      The maximum number of bytes of content that one exported span can contain, or `null` if only the API's maximum applies.

      Content means model prompts and responses, and tool inputs and outputs. The API shortens longer content to this size before it delivers the span. A destination whose `content_mode` is `metadata_only` keeps this value. It applies once `content_mode` is `content`.

      format: int32

  - `updated_at: string`

    Time of the last change to the destination's configuration or state. Changes to `delivery_health` don't change it.

    An update that sets a header value always changes it, even when the value is the same as before. An update that changes the workspace list also changes it, but adding or removing a single workspace outside an update doesn't.

    format: date-time

  - `workspaces: TelemetryDestinationWorkspaces`

    Which of the organization's workspaces the destination covers.

    - `TelemetryDestinationWorkspacesAll object`

      The destination covers every workspace of the organization, including the default workspace, archived workspaces, and workspaces created later. It doesn't have a list.

      - `type: "all"`

    - `TelemetryDestinationWorkspacesInclude object`

      The destination covers the workspaces on its list, and no others.

      - `type: "include"`

    - `TelemetryDestinationWorkspacesExclude object`

      The destination covers every workspace of the organization except the workspaces on its list. A workspace created later is covered until it is added to the list.

      - `type: "exclude"`
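
A successful delivery doesn't clear `last_error`, so reading the current health means comparing the two timestamps in `delivery_health.traces`. This is a minimal sketch: the function name and the four labels are hypothetical, and it assumes both timestamps are in UTC with the same precision, so that string order matches time order.

```bash
# Hypothetical helper: $1 is last_success_at and $2 is last_error_at.
# Pass the word null for a null value. The printed labels aren't API values.
delivery_status() {
  if [ "$2" = null ]; then
    # No delivery has failed yet.
    if [ "$1" = null ]; then echo no_deliveries; else echo healthy; fi
  # Assumption: equal format and time zone, so strings compare as times.
  elif [ "$1" != null ] && [ "$1" \> "$2" ]; then
    # A delivery succeeded after the most recent failure.
    echo recovered
  else
    echo failing
  fi
}

delivery_status 2019-12-27T18:12:00.000Z 2019-12-27T18:11:19.117Z  # prints recovered
```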
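
The URL that receives traces follows from two returned fields, `endpoint_url` and `traces.endpoint_url`. This sketch shows the rule. The function name and the sample URLs are hypothetical, and it assumes `endpoint_url` has no trailing slash.

```bash
# Hypothetical helper: $1 is endpoint_url and $2 is traces.endpoint_url.
# Pass the word null for a null value.
traces_url() {
  if [ "$2" != null ]; then
    # A traces URL is used exactly as registered.
    printf '%s\n' "$2"
  else
    # Assumption: $1 has no trailing slash.
    printf '%s/v1/traces\n' "$1"
  fi
}

# Hypothetical collector URL.
traces_url https://otel.example.com null  # prints https://otel.example.com/v1/traces
```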

## Example

```bash
curl https://api.anthropic.com/v1/organizations/telemetry_destinations/$DESTINATION_ID \
    -H 'Content-Type: application/json' \
    -H 'anthropic-version: 2026-10-21' \
    -H "Authorization: Bearer $ANTHROPIC_API_KEY" \
    -d '{}'
```

### Response (200)

```json
{
  "id": "id",
  "created_at": "2019-12-27T18:11:19.117Z",
  "delivery_health": {
    "traces": {
      "last_error": "last_error",
      "last_error_at": "2019-12-27T18:11:19.117Z",
      "last_success_at": "2019-12-27T18:11:19.117Z"
    }
  },
  "display_name": "display_name",
  "endpoint_url": "endpoint_url",
  "header_names": [
    "string"
  ],
  "state": {
    "type": "enabled"
  },
  "traces": {
    "content_mode": "metadata_only",
    "enabled": true,
    "endpoint_url": "endpoint_url",
    "max_content_bytes": 0
  },
  "type": "telemetry_destination",
  "updated_at": "2019-12-27T18:11:19.117Z",
  "workspaces": {
    "type": "all"
  }
}
```
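
Some updates need several fields in one request. This sketch builds bodies for two such cases: moving to a new host, and replacing a header value. The function names, the header names `Authorization` and `X-Old-Key`, and the sample values are hypothetical, and the sketch assumes the arguments contain no characters that need JSON escaping.

```bash
# Hypothetical helper: moves the destination to base URL $1 on a new host.
# The host change removes all headers, so the token $2 is sent again.
# traces.endpoint_url is null, so traces go to $1 with /v1/traces appended.
move_endpoint_body() {
  # Assumption: the collector expects a bearer token in Authorization.
  printf '{"endpoint_url":"%s","headers":{"Authorization":"Bearer %s"},"traces":{"endpoint_url":null}}' "$1" "$2"
}

# Hypothetical helper: replaces one header value and removes another header.
# Setting a value requires endpoint_url, so $1 is the current URL.
rotate_header_body() {
  # X-Old-Key is a hypothetical header name; null removes it.
  printf '{"endpoint_url":"%s","headers":{"Authorization":"Bearer %s","X-Old-Key":null}}' "$1" "$2"
}

# Hypothetical URL and token.
move_endpoint_body https://otel.example.com new-token
```

Pass either result to curl as the request body, for example `-d "$(rotate_header_body "$CURRENT_URL" "$NEW_TOKEN")"`, where both variable names are hypothetical.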

## Example (Claude Platform on AWS)

```bash
curl https://aws-external-anthropic.$AWS_REGION.api.aws/v1/organizations/telemetry_destinations/$DESTINATION_ID \
    -H 'Content-Type: application/json' \
    -H 'anthropic-version: 2026-10-21' \
    --aws-sigv4 "aws:amz:$AWS_REGION:aws-external-anthropic" \
    --user "$AWS_ACCESS_KEY_ID:$AWS_SECRET_ACCESS_KEY" \
    -H "x-amz-security-token: $AWS_SESSION_TOKEN" \
    -H "anthropic-workspace-id: $ANTHROPIC_AWS_WORKSPACE_ID" \
    -d '{}'
```

## Example (Google Cloud, Anthropic managed)

```bash
curl https://claude.googleapis.com/v1/projects/$ANTHROPIC_GOOGLE_CLOUD_PROJECT/locations/global/claudeOrganization/invoke/v1/organizations/telemetry_destinations/$DESTINATION_ID \
    -H 'Content-Type: application/json' \
    -H 'anthropic-version: 2026-10-21' \
    -H "Authorization: Bearer $(gcloud auth application-default print-access-token)" \
    -d '{}'
```