---
title: Update API Key
url: https://platform.claude.com/docs/en/api/organization/api_keys/update
---

# Update API Key

**POST** `/v1/organizations/api_keys/{api_key_id}`

Updates the name or status of an existing API key and returns the updated `APIKey` object.

## Path parameters

- `api_key_id: string`

  ID of the API key to update.

## Headers

- `"anthropic-version": optional string`

  The version of the Claude API you want to use.

  Read more about [versioning and our version history](https://platform.claude.com/docs/en/api/versioning?sdk=http).

## Body parameters

- `name: optional string or null`

  New name for the API key.

  minLength: 1, maxLength: 500

- `status: optional "active" or "archived" or "inactive" or null`

  New status for the API key. The `"expired"` status can appear in responses but is not one of the values accepted here.

  - `"active"`

  - `"archived"`

  - `"inactive"`

## Returns

- `APIKey object`

  - `type: "api_key"`

    Object type.

    For API keys, this is always `"api_key"`.

    default: api_key

  - `id: string`

    ID of the API key.

  - `created_at: string`

    RFC 3339 datetime string indicating when the API key was created.

    format: date-time

  - `created_by: APIKeyCreatedBy or null`

    The ID and type of the actor that created the API key, or `null` when the
    creator is not recorded (legacy, workload-identity-federated, or
    system-created keys).

    - `type: "service_account" or "user"`

      Type of the actor that created the object.

      - `"service_account"`

      - `"user"`

    - `id: string`

      ID of the actor that created the object.

  - `expires_at: string or null`

    RFC 3339 datetime string indicating when the API key expires, or `null` if it never expires.

    format: date-time

  - `key_type: APIKeyType`

    Type of the API key.

    - `"user"` or `"service_account"`: acts as the user or service account in `principal`.
    - `"legacy_workspace"`: has a Workspace and no `principal`.
    - `"legacy_admin"`: an Admin API key, which has no Workspace and no `principal`.

    The type itself will never need to carry additional data, because `principal` and `scope` already hold the identity and Workspace details.

    - `"legacy_admin"`

    - `"legacy_workspace"`

    - `"service_account"`

    - `"user"`

  - `name: string`

    Name of the API key.

  - `partial_key_hint: string or null`

    Partially redacted hint for the API key.

  - `principal: APIKeyUserActor or APIKeyServiceAccountActor or null`

    The principal the API key acts as (a User or a Service Account), or `null` if the API key is not bound to a principal.

    - `APIKeyUserActor object`

      - `type: "user_actor"`

        Principal type. Always `"user_actor"` for a User.

        default: user_actor

      - `user_id: string`

        ID of the User the API key acts as.

    - `APIKeyServiceAccountActor object`

      - `type: "service_account_actor"`

        Principal type. Always `"service_account_actor"` for a Service Account.

        default: service_account_actor

      - `service_account_id: string`

        ID of the Service Account the API key acts as.

  - `scope: APIKeyOrganizationScope or APIKeyWorkspaceScope`

    Where the API key belongs.

    - Its Workspace: `{"type": "workspace", "workspace_id": "wrkspc_..."}`. The Workspace's real ID is returned even when it is the organization's default Workspace.
    - The organization: `{"type": "organization"}`. This applies to an Admin API key or to a principal-bound API key that has no Workspace.

    - `APIKeyOrganizationScope object`

      - `type: "organization"`

        Scope type. Always `"organization"`: the API key has no Workspace. Only a principal-bound API key or an Admin API key can have this scope.

        default: organization

    - `APIKeyWorkspaceScope object`

      - `type: "workspace"`

        Scope type. Always `"workspace"`: the API key belongs to one Workspace.

        default: workspace

      - `workspace_id: string`

        ID of the Workspace the API key belongs to, including when it is the organization's default Workspace.

  - `status: "active" or "archived" or "expired" or "inactive"`

    Status of the API key.

    - `"active"`

    - `"archived"`

    - `"expired"`

    - `"inactive"`

## Errors

Each code below is the value of `error.details.error_code` in the response body.

In addition to these, any method can return the general [HTTP errors](https://platform.claude.com/docs/en/api/errors?sdk=http).

- `org_api_key_limit_exceeded` (HTTP status 400)

  The organization has reached its limit of active API keys.

- `workspace_api_key_limit_exceeded` (HTTP status 400)

  The Workspace has reached its limit of active API keys.

- `api_key_requester_unconfirmed` (HTTP status 403)

  The API could not confirm that this request came from your organization, so it refused a change to an API key.

  - If you were updating an API key, the key did not change.
  - If you were archiving a service account, it is archived, but some of its API keys are not.
  - If you were removing a user, they are still a member, but they may be signed out and some of their API keys may be turned off.

  It is safe to send the same request again. If the error continues, contact Anthropic support and give them the `request_id` from this response.

- `sandbox_egress_restricted` (HTTP status 403)

  The request came from a Claude sandbox with restricted network access, and such sandboxes are not allowed to make this request. Send it from outside the sandbox, or from a sandbox with unrestricted network access.
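
Of these codes, only `api_key_requester_unconfirmed` is described as safe to resend unchanged. A minimal retry sketch follows. `error_code` and `update_with_retry` are hypothetical helpers, the limit of three attempts and the linear backoff are arbitrary choices, and the `sed` extraction assumes `error_code` appears at most once in the body.

```bash
# Hypothetical helper: reads a response body on stdin and prints the value of
# "error_code". Assumption: the key appears at most once.
error_code() {
  sed -n 's/.*"error_code"[[:space:]]*:[[:space:]]*"\([^"]*\)".*/\1/p' | head -n 1
}

# Hypothetical helper. Usage: update_with_retry API_KEY_ID JSON_BODY
update_with_retry() {
  local key_id="$1" body="$2" attempt=1 response http_status payload code

  while :; do
    # -w appends the HTTP status code on its own final line.
    response=$(curl -sS -w '\n%{http_code}' \
      "https://api.anthropic.com/v1/organizations/api_keys/$key_id" \
      -H 'Content-Type: application/json' \
      -H 'anthropic-version: 2026-10-21' \
      -H "Authorization: Bearer $ANTHROPIC_API_KEY" \
      -d "$body") || return 1

    http_status=$(printf '%s\n' "$response" | tail -n 1)
    payload=$(printf '%s\n' "$response" | sed '$d')
    code=$(printf '%s\n' "$payload" | error_code)

    # Stop on any other outcome, or after three attempts (arbitrary limit).
    if [ "$code" != api_key_requester_unconfirmed ] || [ "$attempt" -ge 3 ]; then
      break
    fi
    sleep "$attempt" # Linear backoff: 1 second, then 2 seconds.
    attempt=$((attempt + 1))
  done

  # Print the last body so the caller can see the error details.
  printf '%s\n' "$payload"
  [ "$http_status" = 200 ]
}
```

For example, `update_with_retry "$API_KEY_ID" '{"status": "inactive"}'` prints the final response body and returns a non-zero status unless the API answered 200. Checking the HTTP status as well as the error code covers general HTTP errors that may not include `error_code`.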

## Example

```bash
curl https://api.anthropic.com/v1/organizations/api_keys/$API_KEY_ID \
    -H 'Content-Type: application/json' \
    -H 'anthropic-version: 2026-10-21' \
    -H "Authorization: Bearer $ANTHROPIC_API_KEY" \
    -d '{}'
```
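
To send only the status, the same request can be wrapped in a small function. This is a sketch: `set_api_key_status` is a hypothetical name.

```bash
# Hypothetical helper. Usage: set_api_key_status API_KEY_ID STATUS
# STATUS should be one of: active, archived, inactive.
set_api_key_status() {
  curl "https://api.anthropic.com/v1/organizations/api_keys/$1" \
    -H 'Content-Type: application/json' \
    -H 'anthropic-version: 2026-10-21' \
    -H "Authorization: Bearer $ANTHROPIC_API_KEY" \
    -d "{\"status\": \"$2\"}"
}
```

For example, `set_api_key_status "$API_KEY_ID" inactive` sends `{"status": "inactive"}` as the request body.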

### Response (200)

```json
{
  "id": "apikey_01BcDeFgHjKmNpQrStUvWxYz",
  "created_at": "2024-10-30T23:58:27.427722Z",
  "created_by": {
    "id": "user_01WxYzAbCdEfGhJkMnPqRsTu",
    "type": "user"
  },
  "expires_at": "2024-10-30T23:58:27.427722Z",
  "key_type": "user",
  "name": "Developer Key",
  "partial_key_hint": "sk-ant-api03-R2D...igAA",
  "principal": {
    "type": "user_actor",
    "user_id": "user_01WxYzAbCdEfGhJkMnPqRsTu"
  },
  "scope": {
    "type": "workspace",
    "workspace_id": "wrkspc_01AbCdEfGhJkLmNpQrStUvWx"
  },
  "status": "active",
  "type": "api_key"
}
```
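
A script can read fields from the response to confirm the update took effect. The sketch below uses a hypothetical `read_string_field` helper on a shortened copy of the response above. It assumes the key appears only once and its value has no escaped quotes, which holds for `status` and `name` here but not for `id` or `type`.

```bash
# Hypothetical helper: reads JSON on stdin and prints the string value of the
# given key. Assumption: the key is unique and the value has no escaped quotes.
read_string_field() {
  sed -n "s/.*\"$1\"[[:space:]]*:[[:space:]]*\"\([^\"]*\)\".*/\1/p" | head -n 1
}

# Shortened copy of the sample response.
response='{
  "key_type": "user",
  "name": "Developer Key",
  "status": "active"
}'

printf '%s\n' "$response" | read_string_field status # prints active
printf '%s\n' "$response" | read_string_field name   # prints Developer Key
```

For nested or repeated keys, a JSON-aware tool is the safer choice, for example `jq -r '.scope.workspace_id'`.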