---
title: Update Compliance Settings
url: https://platform.claude.com/docs/en/api/organization/compliance_settings/update
---

# Update Compliance Settings

**POST** `/v1/organizations/compliance_settings`

Update your organization's Compliance Settings.

Setting `state` to `enabled` turns on the Compliance API and begins
capturing organization activity events. Setting it to `disabled` turns
both off. Access Transparency events are an exception: they are still
captured while the Compliance API is disabled, and the Compliance API
activity feed returns them once it is enabled again. In the response,
`state` reports whether the Compliance API is enabled.

A request that sets `state` to its current value succeeds and leaves the
resource unchanged. Automated provisioning never disables compliance
settings.
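
Because repeating a request with the same `state` changes nothing, a script can
reasonably retry it after a transient failure. A minimal sketch follows, assuming
`ANTHROPIC_API_KEY` is set. The helper name `set_compliance_state` and the retry
count of 3 are illustrative choices, not part of the API.

```bash
# Hypothetical helper: set the Compliance API state.
# $1 is "enabled" or "disabled".
set_compliance_state() {
  # --retry resends the request on transient errors such as timeouts.
  # This is safe here because setting the current value again is a no-op.
  # The count of 3 is an arbitrary assumption.
  curl -sS --retry 3 https://api.anthropic.com/v1/organizations/compliance_settings \
      -H 'Content-Type: application/json' \
      -H 'anthropic-version: 2026-10-21' \
      -H "Authorization: Bearer $ANTHROPIC_API_KEY" \
      -d "{\"state\": {\"type\": \"$1\"}}"
}
```

With this sketch, running `set_compliance_state enabled` twice should leave the
organization in the same state as running it once.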

A `disabled` request that would turn the Compliance API off can be refused
with a 400 error (`error_code` `compliance_api_in_use`) if the organization
has a feature that requires it. The error message says which feature.

## Headers

- `"anthropic-version": optional string`

  The version of the Claude API you want to use.

  Read more about [versioning and our version history](https://platform.claude.com/docs/en/api/versioning?sdk=http).

## Body parameters

- `state: ComplianceSettingsStateParam`

  Desired state. Accepts the string shorthand `"enabled"` or `"disabled"` in place of the object form; the response always returns the canonical object form.

  - `ComplianceSettingsStateEnabledParam object`

    - `type: "enabled"`

  - `ComplianceSettingsStateDisabledParam object`

    - `type: "disabled"`
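
The two accepted forms of `state` can be compared side by side with a small sketch that builds either request body. The helper name `state_payload` and its `shorthand` argument are hypothetical and exist only for illustration.

```bash
# Hypothetical helper: print a request body for the given state.
# $1 is "enabled" or "disabled"; pass "shorthand" as $2 for the string form.
state_payload() {
  case "$1" in
    enabled|disabled) ;;
    *) echo "state must be enabled or disabled" >&2; return 1 ;;
  esac

  if [ "${2:-object}" = "shorthand" ]; then
    printf '{"state": "%s"}\n' "$1"            # string shorthand
  else
    printf '{"state": {"type": "%s"}}\n' "$1"  # canonical object form
  fi
}

state_payload disabled shorthand  # {"state": "disabled"}
state_payload disabled            # {"state": {"type": "disabled"}}
```

Both bodies request the same change, so the choice between them is a matter of convenience.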

## Returns

- `OrganizationComplianceSettings object`

  - `type: "compliance_settings"`

    default: compliance_settings

  - `state: ComplianceSettingsState`

    Whether the Compliance API is enabled for this organization.

    - `ComplianceSettingsStateEnabled object`

      - `type: "enabled"`

        default: enabled

    - `ComplianceSettingsStateDisabled object`

      - `type: "disabled"`

        default: disabled
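
The response contains two `type` fields, and only the one nested under `state` says whether the Compliance API is enabled. One way to read it with standard shell tools is sketched here. The helper name `compliance_state` is hypothetical, and the pattern assumes `type` is the first key inside `state`.

```bash
# Hypothetical helper: read a response body on stdin and print state.type.
# Assumption: "type" is the first key inside the "state" object.
compliance_state() {
  # Remove whitespace so compact and pretty-printed JSON match the same pattern.
  tr -d '[:space:]' | sed -n 's/.*"state":{"type":"\([a-z]*\)".*/\1/p'
}

response='{"state": {"type": "enabled"}, "type": "compliance_settings"}'
printf '%s' "$response" | compliance_state  # enabled
```

Where `jq` is available, `jq -r '.state.type'` is a more robust alternative because it parses the JSON instead of matching text.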

## Errors

Each code below is the value of `error.details.error_code` in the response body. Like any method, this one can also return the general [HTTP errors](https://platform.claude.com/docs/en/api/errors?sdk=http).

- `compliance_api_in_use` (HTTP status 400)

  The Compliance API can't be disabled because the organization has a feature that requires it. The error message says which feature. For help, contact Anthropic support.

- `sandbox_egress_restricted` (HTTP status 403)

  The request came from a Claude sandbox with restricted network access, which is not allowed to make this request. Send it from outside the sandbox, or from a sandbox with unrestricted network access.
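
A script that disables the Compliance API might branch on these codes as in the following sketch. It assumes `ANTHROPIC_API_KEY` is set and that `error_code` appears once in an error body. The helper name `disable_compliance` and the printed messages are illustrative.

```bash
# Hypothetical helper: request "disabled" and report the documented error codes.
disable_compliance() {
  # -w appends the HTTP status code on its own line after the response body.
  reply=$(curl -sS -w '\n%{http_code}' \
      https://api.anthropic.com/v1/organizations/compliance_settings \
      -H 'Content-Type: application/json' \
      -H 'anthropic-version: 2026-10-21' \
      -H "Authorization: Bearer $ANTHROPIC_API_KEY" \
      -d '{"state": "disabled"}') || return 1

  http_status=$(printf '%s\n' "$reply" | tail -n 1)  # last line
  body=$(printf '%s\n' "$reply" | sed '$d')          # everything before it

  if [ "$http_status" = "200" ]; then
    echo "Compliance API disabled"
    return 0
  fi

  # Assumption: "error_code" occurs once, at error.details.error_code.
  error_code=$(printf '%s\n' "$body" |
    sed -n 's/.*"error_code"[[:space:]]*:[[:space:]]*"\([^"]*\)".*/\1/p')

  case "$error_code" in
    compliance_api_in_use)
      # Print the body, since its message names the feature involved.
      echo "Refused, a feature requires the Compliance API: $body" >&2 ;;
    sandbox_egress_restricted)
      echo "Refused, send the request from outside the restricted sandbox" >&2 ;;
    *)
      echo "Request failed with HTTP $http_status: $body" >&2 ;;
  esac
  return 1
}
```

Branching on `error_code` rather than on the status alone keeps these two cases separate from other 400 and 403 responses.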

## Example

```bash
curl https://api.anthropic.com/v1/organizations/compliance_settings \
    -H 'Content-Type: application/json' \
    -H 'anthropic-version: 2026-10-21' \
    -H "Authorization: Bearer $ANTHROPIC_API_KEY" \
    -d '{
          "state": {
            "type": "enabled"
          }
        }'
```

### Response (200)

```json
{
  "state": {
    "type": "enabled"
  },
  "type": "compliance_settings"
}
```

## Example (Claude Platform on AWS)

```bash
# The x-amz-security-token header is needed only with temporary AWS credentials.
curl "https://aws-external-anthropic.${AWS_REGION}.api.aws/v1/organizations/compliance_settings" \
    -H 'Content-Type: application/json' \
    -H 'anthropic-version: 2026-10-21' \
    --aws-sigv4 "aws:amz:$AWS_REGION:aws-external-anthropic" \
    --user "$AWS_ACCESS_KEY_ID:$AWS_SECRET_ACCESS_KEY" \
    -H "x-amz-security-token: $AWS_SESSION_TOKEN" \
    -H "anthropic-workspace-id: $ANTHROPIC_AWS_WORKSPACE_ID" \
    -d '{
          "state": {
            "type": "enabled"
          }
        }'
```