---
title: Update External Key
url: https://platform.claude.com/docs/en/api/organization/external_keys/update
---

# Update External Key

**POST** `/v1/organizations/external_keys/{external_key_id}`

Partially update an external key config. Omitted fields are left unchanged.

`display_name` is always editable. `geo` and `provider_config` cannot
be changed once any workspace references this config, and a Google Cloud
key's provider and `key_name` cannot be changed at all.
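
These mutability rules can be sketched as a client-side pre-check. `can_edit` and its dotted field names are hypothetical, and the sketch assumes that "a workspace references this config" corresponds to `attachment.type` being `attached`. It ignores other reasons an update can be refused, such as the Workspace Policy, so the API response remains authoritative.

```bash
# Hypothetical helper: succeeds if FIELD looks editable for this config.
# Assumption: "referenced by a workspace" means attachment.type is "attached".
# Usage: can_edit FIELD ATTACHMENT_TYPE PROVIDER_TYPE
can_edit() {
  local field="$1" attachment="$2" provider="$3"
  case "$field" in
    display_name)
      # Always editable.
      return 0 ;;
    provider_config.type|provider_config.key_name)
      # Never editable on a Google Cloud key; otherwise only while unattached.
      [ "$provider" != gcp ] && [ "$attachment" = unattached ] ;;
    geo|provider_config.*)
      # Locked as soon as any workspace references the config.
      [ "$attachment" = unattached ] ;;
    *)
      # Not a body parameter of this endpoint.
      return 1 ;;
  esac
}

can_edit display_name attached gcp && echo "display_name: editable"
can_edit geo attached aws || echo "geo: locked"
```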

## Path parameters

- `external_key_id: string`

  ID of the External Key: a tagged ID prefixed `ekey_`, or, on Claude Platform on AWS, an AWS KMS key's ARN.

  maxLength: 2048

## Headers

- `"anthropic-version": optional string`

  The version of the Claude API you want to use.

  See [versioning and version history](https://platform.claude.com/docs/en/api/versioning?sdk=http) for details.

## Body parameters

- `display_name: optional string or null`

  Human-friendly display name.

  minLength: 1, maxLength: 255

- `geo: optional "us" or null`

  Data residency geo. Only `us` is supported.

- `provider_config: optional AWSExternalKeyConfig or GCPExternalKeyConfig or AzureExternalKeyConfigParam or null`

  KMS provider type and the identifiers used to locate and authenticate to the key.

  - `AWSExternalKeyConfig object`

    - `type: "aws"`

    - `kms_arn: string`

      Full ARN of the AWS KMS key. On Claude Platform on AWS, alias ARNs are rejected, and your organization's own key must be a single-Region key.

      maxLength: 2048

    - `region: optional string or null`

      AWS region. Derived from `kms_arn` if omitted.

    - `role_arn: optional string or null`

      **Deprecated**: Leave this field out.

      IAM role ARN. This field is ignored.

  - `GCPExternalKeyConfig object`

    - `type: "gcp"`

    - `key_name: string`

      Full resource name of the Cloud KMS key.

  - `AzureExternalKeyConfigParam object`

    Azure Key Vault provider configuration.

    - `type: "azure"`

    - `key_name: string`

      Name of the key within the vault.

    - `tenant_id: string`

      Azure AD tenant ID.

    - `vault_uri: string`

      Key Vault data-plane URI: `https://{vault-name}.vault.azure.net` or `https://{hsm-name}.managedhsm.azure.net`.

    - `client_id: optional string or null`

      Azure AD application (client) ID. Omit it to use Anthropic's multitenant app. Provide it only when using a single-tenant app registration in the customer's directory.
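
As a sketch of how these fields fit together, the hypothetical helpers below print `provider_config` bodies for AWS and Azure. The AWS helper applies the Claude Platform on AWS restrictions locally, relying on the AWS convention that multi-Region key IDs start with `mrk-`. Both assume their arguments contain no quotes or backslashes, since nothing is JSON-escaped, and the Azure values are placeholders.

```bash
# Hypothetical helpers. Assumption: arguments need no JSON escaping.

# ARN layout: arn:partition:service:region:account:resource
arn_region() { printf '%s\n' "$1" | cut -d: -f4; }

aws_body() {
  local arn="$1"
  case "$(printf '%s\n' "$arn" | cut -d: -f6)" in
    alias/*)   echo "alias ARNs are rejected" >&2; return 1 ;;
    key/mrk-*) echo "key must be single-Region" >&2; return 1 ;;
  esac
  # region is optional (derived from kms_arn) and role_arn is deprecated,
  # so both are left out.
  printf '{"provider_config":{"type":"aws","kms_arn":"%s"}}\n' "$arn"
}

# Usage: azure_body VAULT_URI TENANT_ID KEY_NAME
azure_body() {
  # client_id is left out, which selects Anthropic's multitenant app.
  printf '{"provider_config":{"type":"azure","vault_uri":"%s","tenant_id":"%s","key_name":"%s"}}\n' \
    "$1" "$2" "$3"
}

arn="arn:aws:kms:us-east-1:111122223333:key/abcd1234-5678-90ab-cdef-000011112222"
arn_region "$arn"   # prints us-east-1
aws_body "$arn"
azure_body "https://example-vault.vault.azure.net" "example-tenant-id" "example-key"
```

There is no Google Cloud helper because that provider's only fields, `type` and `key_name`, cannot be changed.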

## Returns

- `ExternalKey object`

  CMEK external key config belonging to the caller's organization.

  Configs are organization-scoped, and workspaces attach to a config. Once any
  workspace references it, the provider fields become effectively immutable
  because existing encrypted data needs the config to be decrypted.

  - `type: "external_key"`

    default: external_key

  - `id: string`

    Identifier of the external key config: a tagged ID prefixed `ekey_`, or, on Claude Platform on AWS, an AWS KMS key's ARN.

  - `attachment: ExternalKeyAttachedAttachment or ExternalKeyUnattachedAttachment`

    Whether any workspace uses this config to encrypt its data. Live and archived workspaces count (an archived workspace's data remains encrypted under the config); deleted workspaces do not. Only an `attached` config is used by the encryption path; an `unattached` config is inert and can be deleted.

    - `ExternalKeyAttachedAttachment object`

      - `type: "attached"`

        default: attached

    - `ExternalKeyUnattachedAttachment object`

      - `type: "unattached"`

        default: unattached

  - `created_at: string`

    format: date-time

  - `display_name: string or null`

    Human-friendly display name. Null if none was set.

  - `geo: string`

    Data residency geo. Selects the region this key is used in.

  - `provider_config: AWSExternalKeyConfig or GCPExternalKeyConfig or AzureExternalKeyConfig`

    KMS provider type and the identifiers used to locate and authenticate to the key.

    - `AWSExternalKeyConfig object`

      - `type: "aws"`

      - `kms_arn: string`

        Full ARN of the AWS KMS key. On Claude Platform on AWS, alias ARNs are rejected, and your organization's own key must be a single-Region key.

        maxLength: 2048

      - `region: optional string or null`

        AWS region. Derived from `kms_arn` if omitted.

      - `role_arn: optional string or null`

        **Deprecated**: Leave this field out.

        IAM role ARN. This field is ignored.

    - `GCPExternalKeyConfig object`

      - `type: "gcp"`

      - `key_name: string`

        Full resource name of the Cloud KMS key.

    - `AzureExternalKeyConfig object`

      - `type: "azure"`

      - `key_name: string`

        Name of the key within the vault.

      - `tenant_id: string`

        Azure AD tenant ID.

      - `vault_uri: string`

        Key Vault data-plane URI: `https://{vault-name}.vault.azure.net` or `https://{hsm-name}.managedhsm.azure.net`.

      - `client_id: optional string or null`

        Azure AD application (client) ID. Omit it to use Anthropic's multitenant app. Provide it only when using a single-tenant app registration in the customer's directory.

  - `updated_at: string`

    format: date-time

  - `user_profile_id: string or null`

    ID of the user profile the key is bound to, or null if it is unbound. A bound key can be attached only to a Workspace that has the same user profile. An unbound key can be attached only to a Workspace that has no user profile.
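
The `attachment` and `user_profile_id` rules can be modeled in a few lines. This is an illustration only: `attachment_type`, `can_attach`, and the state labels `live`, `archived`, and `deleted` are hypothetical, and an empty string stands in for JSON `null`.

```bash
# Hypothetical model: takes the state of each workspace that uses the config.
attachment_type() {
  local state
  for state in "$@"; do
    case "$state" in
      # Archived workspaces count because their data stays encrypted.
      live|archived) echo attached; return 0 ;;
    esac
  done
  # Only deleted workspaces, or none at all.
  echo unattached
}

# Usage: can_attach KEY_PROFILE_ID WORKSPACE_PROFILE_ID ("" represents null)
# Both rules reduce to equality: the same profile, or neither has one.
can_attach() { [ "$1" = "$2" ]; }

attachment_type deleted archived   # prints attached
attachment_type deleted            # prints unattached
can_attach uprof_01SDCCSbTxrXDpWc1phhtcfK "" || echo "profile mismatch"
```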

## Errors

Any method can also return the general [HTTP errors](https://platform.claude.com/docs/en/api/errors?sdk=http).

Each code below is the value of `error.details.error_code` in the response body.

- `external_key_in_workspace_policy` (HTTP status 400)

  The External Key can't be deleted or reconfigured while the organization's Workspace Policy lists it as an allowed key.

- `sandbox_egress_restricted` (HTTP status 403)

  The request came from a Claude sandbox with restricted network access, and such sandboxes are not allowed to make this request. Send it from outside the sandbox, or from a sandbox with unrestricted network access.
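
A script can branch on these codes rather than on the HTTP status alone. In this minimal sketch, `error_code` and `next_step` are hypothetical, and the sample body is trimmed to the documented `error.details.error_code` path; real error bodies likely carry more fields.

```bash
# Hypothetical helper: prints the first "error_code" value found on stdin.
# Assumption: the key and its value appear on the same line.
error_code() {
  sed -n 's/.*"error_code"[[:space:]]*:[[:space:]]*"\([^"]*\)".*/\1/p' | head -n 1
}

# Hypothetical helper: maps an error body on stdin to a suggested action.
next_step() {
  case "$(error_code)" in
    external_key_in_workspace_policy)
      echo "remove the key from the Workspace Policy's allowed keys, then retry" ;;
    sandbox_egress_restricted)
      echo "retry from outside the sandbox or from an unrestricted sandbox" ;;
    *)
      echo "see the general HTTP errors" ;;
  esac
}

# Trimmed sample body, not a captured response.
echo '{"error":{"details":{"error_code":"sandbox_egress_restricted"}}}' | next_step
```

If `jq` is available, `jq -r '.error.details.error_code // empty'` is a more robust replacement for the `sed` pattern.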

## Example

```bash
curl https://api.anthropic.com/v1/organizations/external_keys/$EXTERNAL_KEY_ID \
    -H 'Content-Type: application/json' \
    -H 'anthropic-version: 2026-10-21' \
    -H "Authorization: Bearer $ANTHROPIC_API_KEY" \
    -d '{}'
```

### Response (200)

```json
{
  "id": "ekey_01SDCCSbTxrXDpWc1phhtcfK",
  "attachment": {
    "type": "attached"
  },
  "created_at": "2024-10-30T23:58:27.427722Z",
  "display_name": "prod-us-key",
  "geo": "us",
  "provider_config": {
    "kms_arn": "arn:aws:kms:us-east-1:111122223333:key/abcd1234-5678-90ab-cdef-000011112222",
    "type": "aws",
    "region": "us-east-1",
    "role_arn": "arn:aws:iam::111122223333:role/anthropic-cmek"
  },
  "type": "external_key",
  "updated_at": "2024-10-30T23:58:27.427722Z",
  "user_profile_id": "uprof_01SDCCSbTxrXDpWc1phhtcfK"
}
```
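
For use in a script, the request can be wrapped so that the exit status reflects the HTTP result. A minimal sketch: `rename_key` is hypothetical, it treats only status 200 as success, and it assumes the new name contains no quotes or backslashes because it is not JSON-escaped.

```bash
# Hypothetical wrapper: renames a key, prints the response body,
# and succeeds only on HTTP 200.
# Usage: rename_key "$EXTERNAL_KEY_ID" prod-us-key
rename_key() {
  local id="$1" name="$2" body code
  # display_name constraints: minLength 1, maxLength 255.
  if [ -z "$name" ] || [ "${#name}" -gt 255 ]; then
    echo "display_name must be 1 to 255 characters" >&2
    return 1
  fi
  body=$(mktemp)
  # -o saves the body to a file; -w prints only the status code to stdout.
  # Assumption: $name needs no JSON escaping.
  code=$(curl -sS -o "$body" -w '%{http_code}' \
    "https://api.anthropic.com/v1/organizations/external_keys/${id}" \
    -H 'Content-Type: application/json' \
    -H 'anthropic-version: 2026-10-21' \
    -H "Authorization: Bearer $ANTHROPIC_API_KEY" \
    -d "{\"display_name\": \"${name}\"}")
  cat "$body"
  rm -f "$body"
  [ "$code" = 200 ]
}
```

The body is printed on failure as well, so `error.details.error_code` stays available to the caller.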

## Example (Claude Platform on AWS)

```bash
curl https://aws-external-anthropic.$AWS_REGION.api.aws/v1/organizations/external_keys/$EXTERNAL_KEY_ID \
    -H 'Content-Type: application/json' \
    -H 'anthropic-version: 2026-10-21' \
    --aws-sigv4 "aws:amz:$AWS_REGION:aws-external-anthropic" \
    --user "$AWS_ACCESS_KEY_ID:$AWS_SECRET_ACCESS_KEY" \
    -H "x-amz-security-token: $AWS_SESSION_TOKEN" \
    -H "anthropic-workspace-id: $ANTHROPIC_AWS_WORKSPACE_ID" \
    -d '{}'
```

## Example (Google Cloud, Anthropic managed)

```bash
curl https://claude.googleapis.com/v1/projects/$ANTHROPIC_GOOGLE_CLOUD_PROJECT/locations/global/claudeOrganization/invoke/v1/organizations/external_keys/$EXTERNAL_KEY_ID \
    -H 'Content-Type: application/json' \
    -H 'anthropic-version: 2026-10-21' \
    -H "Authorization: Bearer $(gcloud auth application-default print-access-token)" \
    -d '{}'
```