---
title: Update Federation Issuer
url: https://platform.claude.com/docs/en/api/organization/federation/issuers/update
---

# Update Federation Issuer

**POST** `/v1/organizations/federation_issuers/{federation_issuer_id}`

**Requires an OAuth access token with the `org:admin` scope**, from `ant auth login --scope org:admin` or a workload identity federation rule; Admin API keys are not accepted. See [Manage WIF with the Admin API](https://platform.claude.com/docs/en/manage-claude/wif-admin-api?sdk=http).

Partially update a federation issuer.

Setting `jwks` replaces the entire JWKS configuration at once. Archived issuers
cannot be updated; an attempt to update one returns 400. Create a new issuer instead.

To update an issuer that backs a rule with a scope other than
`workspace:developer` or `workspace:inference`, you may need a Console
session. See [Permissions and
constraints](https://platform.claude.com/docs/en/manage-claude/wif-admin-api?sdk=http#permissions-and-constraints).
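
Because `jwks` is replaced as a whole, a request that changes one JWKS field likely needs to restate the others. The following is a minimal sketch that builds such a body for a discovery-mode issuer, assuming a JWKS field left out of the new object is not carried over from the old one. The helper name `discovery_jwks_body` and its arguments are hypothetical.

```bash
# Hypothetical helper: print an update body that restates the whole
# discovery JWKS object (assumption: omitted JWKS fields are not carried over).
# $1 = discovery base URL (assumed to need no JSON escaping)
# $2 = path to a PEM file holding the custom CA
discovery_jwks_body() {
  # JSON strings cannot contain raw newlines, so emit each line break as \n.
  pem=$(awk '{ printf "%s\\n", $0 }' "$2")
  printf '{"jwks":{"type":"discovery","discovery_base":"%s","ca_cert_pem":"%s"}}\n' \
    "$1" "$pem"
}
```

The output can be passed to `curl` as the request body, for example `-d "$(discovery_jwks_body https://idp.example.com ca.pem)"`, where the URL and file name are placeholders.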

## Path parameters

- `federation_issuer_id: string`

  ID of the federation issuer to update.

## Headers

- `"anthropic-version": optional string`

  The version of the Claude API you want to use.

  Read more about [versioning and our version history](https://platform.claude.com/docs/en/api/versioning?sdk=http).

## Body parameters

- `check_jti: optional boolean or null`

  Whether the jwt-bearer exchange enforces JTI single-use (replay protection) for tokens from this issuer. Applies only to assertions carrying a `jti` claim; tokens without one are accepted without single-use enforcement.

- `issuer_url: optional string or null`

  Replaces the `iss` claim value to match against. For discovery-mode issuers without a `discovery_base`, this is also the URL from which Anthropic fetches the OIDC discovery document and signing keys, so changing it repoints the JWKS source. A change that points the issuer URL at a well-known shared platform is rejected if any live rule under this issuer would not constrain tenant identity.

  minLength: 1

- `jwks: optional JWKSDiscovery or JWKSExplicitURL or JWKSInline or null`

  Replaces the entire JWKS configuration.

  - `JWKSDiscovery object`

    JWKS via the issuer's OIDC discovery document.

    - `type: "discovery"`

    - `ca_cert_pem: optional string or null`

      Optional custom CA (PEM) for TLS verification of the JWKS fetch.

      maxLength: 8192

    - `discovery_base: optional string or null`

      Set when the discovery URL differs from `issuer_url`.

  - `JWKSExplicitURL object`

    JWKS fetched from a fixed endpoint.

    - `type: "explicit_url"`

    - `url: string`

      JWKS endpoint.

      minLength: 1

    - `ca_cert_pem: optional string or null`

      Optional custom CA (PEM) for TLS verification of the JWKS fetch.

      maxLength: 8192

  - `JWKSInline object`

    JWKS supplied directly; no network fetch.

    - `type: "inline"`

    - `keys: array of map[unknown]`

      Inline JWK objects.

      minItems: 1

- `jwks_polling_disabled: optional boolean or null`

  Send `false` to re-enable polling after the system pauses it. Polling is paused automatically after repeated fetch failures; sending `true` is rejected.

- `max_jwt_lifetime_seconds: optional number or null`

  Maximum allowed iat→exp spread for assertions from this issuer (1-176400 seconds, i.e. up to 49h). Assertions must carry both `iat` and `exp`; a missing `iat` is rejected.

  minimum: 1, maximum: 176400

- `name: optional string or null`

  Replaces the slug identifier (lowercase letters, digits, and hyphens). Must be unique within the organization; a duplicate name returns 409.

  minLength: 1, maxLength: 255
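
The `name` and `max_jwt_lifetime_seconds` constraints above can be checked locally before sending a request. The following is a minimal sketch; the helpers `update_body` and `assertion_lifetime_ok` are hypothetical, and it assumes ASCII slugs, whole-second lifetimes, and an inclusive upper bound on `exp` minus `iat`. The server may apply further checks.

```bash
# Hypothetical helper: validate both values, then print the JSON body.
# $1 = new name, $2 = max_jwt_lifetime_seconds
update_body() {
  # Slug: non-empty, ASCII lowercase letters, digits, and hyphens only (assumed).
  case "$1" in
    '' | *[!abcdefghijklmnopqrstuvwxyz0123456789-]*) return 1 ;;
  esac
  [ "${#1}" -le 255 ] || return 1

  # Lifetime: a positive integer with no leading zero, at most 176400 (49 * 3600).
  case "$2" in
    '' | 0* | *[!0123456789]*) return 1 ;;
  esac
  [ "$2" -le 176400 ] || return 1

  printf '{"name":"%s","max_jwt_lifetime_seconds":%s}\n' "$1" "$2"
}

# Hypothetical helper: succeed if both claims are present and exp - iat
# fits the limit (assumption: the bound is inclusive).
# $1 = iat, $2 = exp, $3 = max_jwt_lifetime_seconds
assertion_lifetime_ok() {
  [ -n "$1" ] && [ -n "$2" ] && [ $(($2 - $1)) -le "$3" ]
}

update_body github-actions 3600
# prints {"name":"github-actions","max_jwt_lifetime_seconds":3600}
```

Name uniqueness cannot be checked locally, so a body that passes these checks can still return 409.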

## Returns

- `FederationIssuer object`

  Registered external OIDC identity provider.

  Records an external IdP the organization trusts for the RFC 7523
  jwt-bearer grant. The `issuer_url` must match the JWT `iss` claim exactly.

  - `type: "federation_issuer"`

    default: federation_issuer

  - `id: string`

    Tagged ID of the federation issuer.

  - `archived_at: string or null`

    If set, all rules referencing this issuer reject token exchange.

    format: date-time

  - `archived_by_actor_id: string or null`

    Tagged ID (`user_`/`svac_`) of the actor that archived this issuer.

  - `check_jti: boolean`

    Whether the jwt-bearer exchange enforces JTI single-use (replay protection) for tokens from this issuer. Applies only to assertions carrying a `jti` claim; tokens without one are accepted without single-use enforcement.

  - `created_at: string`

    When this issuer was created.

    format: date-time

  - `created_by_actor_id: string or null`

    Tagged ID (`user_`/`svac_`) of the actor that created this issuer.

  - `issuer_url: string`

    The `iss` claim value. Incoming JWTs must match exactly.

  - `jwks: JWKSDiscovery or JWKSExplicitURL or JWKSInline`

    How signing keys are obtained for signature verification.

    - `JWKSDiscovery object`

      JWKS via the issuer's OIDC discovery document.

      - `type: "discovery"`

      - `ca_cert_pem: optional string or null`

        Optional custom CA (PEM) for TLS verification of the JWKS fetch.

        maxLength: 8192

      - `discovery_base: optional string or null`

        Set when the discovery URL differs from `issuer_url`.

    - `JWKSExplicitURL object`

      JWKS fetched from a fixed endpoint.

      - `type: "explicit_url"`

      - `url: string`

        JWKS endpoint.

        minLength: 1

      - `ca_cert_pem: optional string or null`

        Optional custom CA (PEM) for TLS verification of the JWKS fetch.

        maxLength: 8192

    - `JWKSInline object`

      JWKS supplied directly; no network fetch.

      - `type: "inline"`

      - `keys: array of map[unknown]`

        Inline JWK objects.

        minItems: 1

  - `jwks_polling_disabled_at: string or null`

    If set, Anthropic's JWKS poller has paused polling for this issuer after repeated fetch failures. Re-enable by sending `jwks_polling_disabled: false` via the issuer update endpoint (POST) once the upstream JWKS endpoint is fixed. You may need a Console session for this if the issuer backs a rule with any scope other than `workspace:developer` or `workspace:inference`. See [Permissions and constraints](https://platform.claude.com/docs/en/manage-claude/wif-admin-api?sdk=http#permissions-and-constraints).

    format: date-time

  - `max_jwt_lifetime_seconds: number`

    Maximum allowed iat→exp spread for assertions from this issuer (1-176400 seconds, i.e. up to 49h). Assertions must carry both `iat` and `exp`; a missing `iat` is rejected.

  - `name: string`

    Admin-chosen slug identifier.

  - `poll_status: FederationIssuerPollStatus or null`

    Live state of Anthropic's JWKS polling for this issuer. Populated on both single-issuer retrieval and list responses, including archived issuers. Typically null for inline-key issuers (no polling), or when poll status is temporarily unavailable or polling has not started yet.

    - `consecutive_failures: number`

      Consecutive fetch failures since the last success.

    - `last_fetched_at: string or null`

      When the last successful fetch completed.

      format: date-time

    - `next_poll_at: string or null`

      When the next fetch is scheduled. Null if paused.

      format: date-time

  - `updated_at: string`

    When this issuer was last updated.

    format: date-time

  - `updated_by_actor_id: string or null`

    Tagged ID (`user_`/`svac_`) of the actor that last updated this issuer.
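
A non-null `jwks_polling_disabled_at` signals that polling is paused. The following is a minimal sketch of resuming it once the upstream JWKS endpoint is fixed. The helper `resume_polling_if_paused` and the variable `ANTHROPIC_OAUTH_TOKEN` are hypothetical names, and the sketch assumes the issuer object is saved in a local file with each key and its value on the same line.

```bash
# Hypothetical helper: re-enable JWKS polling only when it is paused.
# $1 = federation issuer ID, $2 = file holding a FederationIssuer object
# ANTHROPIC_OAUTH_TOKEN (hypothetical name) holds an org:admin OAuth access token.
resume_polling_if_paused() {
  # A paused issuer has a quoted timestamp here; an active one has null.
  # Assumption: the key and its value are on the same line.
  if grep -Eq '"jwks_polling_disabled_at"[[:space:]]*:[[:space:]]*"' "$2"; then
    curl -sS "https://api.anthropic.com/v1/organizations/federation_issuers/$1" \
      -H 'Content-Type: application/json' \
      -H 'anthropic-version: 2026-10-21' \
      -H "Authorization: Bearer $ANTHROPIC_OAUTH_TOKEN" \
      -d '{"jwks_polling_disabled":false}'
  else
    echo 'polling is not paused'
  fi
}
```

The `grep` match keeps the sketch free of extra dependencies; a JSON parser is more robust in production scripts.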

## Errors

In addition to the codes below, any method can return the general [HTTP errors](https://platform.claude.com/docs/en/api/errors?sdk=http).

Each code below is the value of `error.details.error_code` in the response body.

- `sandbox_egress_restricted` (HTTP status 403)

  The request came from a Claude sandbox with restricted network access, and such sandboxes are not allowed to make this request. Send it from outside the sandbox, or from a sandbox with unrestricted network access.
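
A script can combine the HTTP status with `error.details.error_code` to report a likely cause. The following is a minimal sketch covering the failures described on this page; the helper `explain_failure`, its messages, and the trimmed sample body are hypothetical, and it assumes `error_code` appears at most once in the body.

```bash
# Hypothetical helper: print a short hint for a failed update.
# $1 = HTTP status, $2 = response body
explain_failure() {
  # Extract the error_code string, if any (assumption: it appears at most once).
  code=$(printf '%s\n' "$2" |
    sed -n 's/.*"error_code"[[:space:]]*:[[:space:]]*"\([^"]*\)".*/\1/p')
  case "$1:$code" in
    403:sandbox_egress_restricted) echo 'send the request from outside the restricted sandbox' ;;
    409:*) echo 'name is likely already in use' ;;
    400:*) echo 'request rejected; check whether the issuer is archived' ;;
    *) echo "unhandled HTTP $1" ;;
  esac
}

# Hypothetical body, trimmed to the field the helper reads.
explain_failure 403 '{"error":{"details":{"error_code":"sandbox_egress_restricted"}}}'
# prints: send the request from outside the restricted sandbox
```

A 400 or 409 can have causes other than the ones hinted at here, so log the full response body as well.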

## Example

```bash
curl https://api.anthropic.com/v1/organizations/federation_issuers/$FEDERATION_ISSUER_ID \
    -H 'Content-Type: application/json' \
    -H 'anthropic-version: 2026-10-21' \
    -H "Authorization: Bearer $ANTHROPIC_API_KEY" \
    -d '{}'
```

### Response (200)

```json
{
  "id": "fdis_01SDCCSbTxrXDpWc1phhtcfK",
  "archived_at": "2019-12-27T18:11:19.117Z",
  "archived_by_actor_id": "archived_by_actor_id",
  "check_jti": true,
  "created_at": "2024-10-30T23:58:27.427722Z",
  "created_by_actor_id": "created_by_actor_id",
  "issuer_url": "https://token.actions.githubusercontent.com",
  "jwks": {
    "type": "discovery",
    "ca_cert_pem": "ca_cert_pem",
    "discovery_base": "discovery_base"
  },
  "jwks_polling_disabled_at": "2019-12-27T18:11:19.117Z",
  "max_jwt_lifetime_seconds": 0,
  "name": "github-actions",
  "poll_status": {
    "consecutive_failures": 0,
    "last_fetched_at": "2019-12-27T18:11:19.117Z",
    "next_poll_at": "2019-12-27T18:11:19.117Z"
  },
  "type": "federation_issuer",
  "updated_at": "2024-10-30T23:58:27.427722Z",
  "updated_by_actor_id": "updated_by_actor_id"
}
```
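
The example request sends an empty body. As a minimal sketch of an update that changes fields, the following switches an issuer to a fixed JWKS endpoint and turns on `jti` replay protection, assuming top-level fields left out of the body keep their current values. The helper `pin_jwks_url` and the variable `ANTHROPIC_OAUTH_TOKEN` are hypothetical names.

```bash
# Hypothetical helper: switch to explicit_url JWKS and enable check_jti.
# $1 = federation issuer ID
# $2 = JWKS endpoint URL (assumed to need no JSON escaping)
# ANTHROPIC_OAUTH_TOKEN (hypothetical name) holds an org:admin OAuth access token.
pin_jwks_url() {
  # Assumption: top-level fields omitted here keep their current values.
  body=$(printf '{"check_jti":true,"jwks":{"type":"explicit_url","url":"%s"}}' "$2")
  # -w appends the HTTP status code on its own line after the response body.
  curl -sS -w '\n%{http_code}\n' \
    "https://api.anthropic.com/v1/organizations/federation_issuers/$1" \
    -H 'Content-Type: application/json' \
    -H 'anthropic-version: 2026-10-21' \
    -H "Authorization: Bearer $ANTHROPIC_OAUTH_TOKEN" \
    -d "$body"
}
```

Call it as `pin_jwks_url "$FEDERATION_ISSUER_ID" https://idp.example.com/jwks.json`, where the URL is a placeholder. If the endpoint needs a custom CA, include `ca_cert_pem` in the same `jwks` object.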