---
title: Update Federation Rule
url: https://platform.claude.com/docs/en/api/organization/federation/rules/update
---

# Update Federation Rule

**POST** `/v1/organizations/federation_rules/{federation_rule_id}`

**Requires an OAuth access token with the `org:admin` scope**, from `ant auth login --scope org:admin` or a workload identity federation rule; Admin API keys are not accepted. See [Manage WIF with the Admin API](https://platform.claude.com/docs/en/manage-claude/wif-admin-api?sdk=http).

Partially update a federation rule.

`issuer_id` is immutable. When set, `match` and `target` are replaced as
whole objects. Referenced service accounts and workspaces must exist in
your organization; invalid references are rejected with a 400 error.
Archived rules cannot be updated (the request returns 400); create a new
rule instead.

Rules on well-known shared issuers (GitHub Actions, GitLab, Buildkite,
Terraform Cloud, Google) must constrain tenant identity via an
identity-bearing claim, a tenant-pinning subject prefix (such as
`repo:YOUR_ORG/...`), or a CEL condition referencing one of those
identity claims (e.g. `claims.repository_owner`). On these issuers, the
requirement is re-checked on every update: if an existing rule's stored
`match` does not yet constrain tenant identity, any update (even a rename
or description change) must also supply a conforming `match` in the same
request.

With an OAuth token, you can manage rules whose `oauth_scope` is
`workspace:developer` or `workspace:inference`. For other scopes, you may
need a Console session. See [Permissions and
constraints](https://platform.claude.com/docs/en/manage-claude/wif-admin-api?sdk=http#permissions-and-constraints).
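
As a minimal sketch of the tenant-identity requirement, the helpers below build a rename request body that also carries a tenant-constraining `match` for a GitHub Actions issuer, once with a subject prefix and once with a CEL condition. The function names and the `my-org` value are hypothetical, and the sketch assumes the arguments contain no characters that need JSON escaping.

```bash
# Hypothetical helper: rename plus a tenant-pinning subject prefix.
# Assumption: arguments contain no characters that need JSON escaping.
rename_body_with_prefix() {
  local new_name="$1" org="$2"
  # The trailing `*` makes subject_prefix a prefix match on the JWT `sub` claim.
  printf '{"name":"%s","match":{"subject_prefix":"repo:%s/*"}}\n' "$new_name" "$org"
}

# Hypothetical helper: rename plus a CEL condition on an identity claim.
rename_body_with_condition() {
  local new_name="$1" org="$2"
  # The inner quotes of the CEL string literal are escaped for JSON.
  printf '{"name":"%s","match":{"condition":"claims.repository_owner == \\"%s\\""}}\n' \
    "$new_name" "$org"
}

rename_body_with_prefix "prod-deploy-pipeline" "my-org"
rename_body_with_condition "prod-deploy-pipeline" "my-org"
```

Because `match` is replaced as a whole object, include any existing `audience`, `claims`, or `condition` values you want to keep. Both sketches accept every repository under `my-org`, so a narrower prefix may suit a production rule better.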

## Path parameters

- `federation_rule_id: string`

  ID of the federation rule to update.

## Headers

- `"anthropic-version": optional string`

  The version of the Claude API you want to use.

  Read more about [versioning and our version history](https://platform.claude.com/docs/en/api/versioning?sdk=http).

## Body parameters

- `applies_to_all_workspaces: optional boolean or null`

  When true, enables this rule for every workspace in the organization (including workspaces created later). Setting it to `false` is rejected with 400 if no workspace would remain enabled; a rule with only a legacy `workspace_id` binding continues to mint tokens.

- `attributes: optional map[string] or null`

  Replaces the `{name: expr}` map of CEL expressions that extract named values from claims. Send `null` to clear them. Not yet supported; any non-empty value is rejected with 400.

- `description: optional string or null`

  Replaces the description. Omit to leave unchanged; send `null` to clear (the field is stored as an empty string).

  maxLength: 2000

- `match: optional FederationRuleMatch or null`

  Replaces the entire match object. All populated matcher fields must pass.

  - `audience: optional string or null`

    Exact match against the `aud` claim (or against any of its elements, if `aud` is an array). When omitted, the JWT's `aud` must still equal Anthropic's expected audience for the issuer; setting this field overrides that default.

    maxLength: 1024

  - `claims: optional map[string] or null`

    Exact-match `{claim: value}` pairs against top-level claims. Only string-valued claims can be matched; use `condition` for non-string claims.

  - `condition: optional string or null`

    CEL expression over claims for logic the structural fields can't express. Must evaluate to a boolean and may reference only the `claims` variable; a constant-true expression (such as `true`) is rejected with 400.

    maxLength: 4096

  - `subject_prefix: optional string or null`

    Matched against the verified JWT's `sub` claim. The match is exact unless the value ends with `*`, in which case it is a prefix match. Example: `repo:my-org/my-repo:ref:refs/heads/main`.

    maxLength: 1024

- `name: optional string or null`

  Replaces the slug identifier (lowercase, digits, hyphens). Unique within the organization; a duplicate name returns 409.

  minLength: 1, maxLength: 255

- `oauth_scope: optional string or null`

  Replaces the space-separated OAuth scopes granted on minted tokens. With an OAuth token, you can set `workspace:developer` or `workspace:inference`. To set other scopes, such as `org:admin`, you may need a Console session. See [Permissions and constraints](https://platform.claude.com/docs/en/manage-claude/wif-admin-api?sdk=http#permissions-and-constraints).

  minLength: 1

- `target: optional ServiceAccountTarget or null`

  Replaces the entire target object. Currently always a `service_account` target.

  - `type: "service_account"`

  - `service_account_id: string`

    Tagged ID of the service account to mint tokens for.

  - `service_account_name: optional string or null`

    Service account's display name at read time. Ignored on writes.

- `token_lifetime_seconds: optional number or null`

  Replaces the lifetime in seconds for access tokens minted via this rule (60-86400). Minted tokens are capped at `max(60, min(this value, 2 × remaining assertion validity))` seconds.

  minimum: 60, maximum: 86400

- `workspace_id: optional string or null`

  Replaces the single workspace the rule is currently enabled for (the previous enablement is removed). Rejected with 400 if the rule is enabled for more than one workspace; use the `/federation_rules/{federation_rule_id}/workspaces` sub-resource instead.
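
The exact-versus-prefix behavior of `subject_prefix` can be approximated locally, which may help when choosing a value. This is a sketch of the documented rule, not the server's implementation; `subject_matches` is a hypothetical helper, and it assumes only a trailing `*` has special meaning.

```bash
# Hypothetical helper: returns 0 if `sub` satisfies `subject_prefix`.
# Assumption: only a trailing `*` is special; everything else is literal.
subject_matches() {
  local pattern="$1" sub="$2"
  case "$pattern" in
    *\*)
      # Drop the trailing `*` and compare the remainder as a literal prefix.
      local prefix="${pattern%?}"
      case "$sub" in
        "$prefix"*) return 0 ;;
        *) return 1 ;;
      esac
      ;;
    *)
      # No trailing `*`: the subject must equal the pattern exactly.
      [ "$sub" = "$pattern" ]
      ;;
  esac
}

sub='repo:my-org/my-repo:ref:refs/heads/main'
subject_matches 'repo:my-org/*' "$sub" && echo "match"           # prints "match"
subject_matches 'repo:my-org/my-repo' "$sub" || echo "no match"  # prints "no match"
```

Despite the field's name, a value without a trailing `*` does not match longer subjects that merely start with it.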
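
The cap on `token_lifetime_seconds` can be worked through with a short sketch of the documented formula `max(60, min(this value, 2 × remaining assertion validity))`. The `token_lifetime_cap` helper and the sample values are hypothetical, and the sketch assumes both inputs are whole seconds.

```bash
# Hypothetical helper: max(60, min(configured, 2 * remaining)).
# Assumption: both arguments are integers, in seconds.
token_lifetime_cap() {
  local configured="$1" remaining="$2"
  local doubled=$(( 2 * remaining ))
  # Take the smaller of the configured lifetime and twice the remaining validity.
  local lower=$(( configured < doubled ? configured : doubled ))
  # Never go below the 60-second floor.
  echo $(( lower > 60 ? lower : 60 ))
}

token_lifetime_cap 3600 7200  # prints 3600 (configured value applies)
token_lifetime_cap 3600 300   # prints 600 (twice the remaining validity)
token_lifetime_cap 3600 10    # prints 60 (floor applies)
```

Under this formula, raising `token_lifetime_seconds` has no effect once it exceeds twice the remaining validity of the assertion.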

## Returns

- `FederationRule object`

  Authorization rule binding an external OIDC identity to Anthropic.

  At token exchange, the rule's match conditions are evaluated and an OAuth
  access token is minted for the resolved target. The token is scoped to a
  single workspace where the rule is enabled; when the rule is enabled for
  more than one workspace, the caller chooses it at exchange time. For rules
  enabled via `workspace_ids` or `applies_to_all_workspaces`, the target
  service account must be a member of that workspace (it is implicitly a
  member of the default workspace). Rules carrying only the legacy
  `workspace_id` binding do not enforce this membership requirement.

  - `type: "federation_rule"`

    default: federation_rule

  - `id: string`

    Tagged ID of the federation rule.

  - `applies_to_all_workspaces: boolean`

    When true, this rule is enabled for every workspace in the organization (including ones created after the rule), and `workspace_ids` is ignored at exchange time.

  - `archived_at: string or null`

    If set, this rule is archived and rejects token exchange.

    format: date-time

  - `archived_by_actor_id: string or null`

    Tagged ID (`user_`/`svac_`) of the actor that archived this rule.

  - `attributes: map[string] or null`

    CEL expressions extracting named values from claims. Not yet supported; always null.

  - `created_at: string`

    When this rule was created.

    format: date-time

  - `created_by_actor_id: string or null`

    Tagged ID (`user_`/`svac_`) of the actor that created this rule.

  - `description: string or null`

    Optional free-text description.

  - `issuer_id: string`

    Tagged ID of the issuer whose tokens this rule accepts.

  - `issuer_name: string or null`

    Issuer's display name at read time.

  - `match: FederationRuleMatch`

    Conditions the verified JWT must satisfy for this rule to apply. All populated matcher fields must pass.

    - `audience: optional string or null`

      Exact match against the `aud` claim (or against any of its elements, if `aud` is an array). When omitted, the JWT's `aud` must still equal Anthropic's expected audience for the issuer; setting this field overrides that default.

      maxLength: 1024

    - `claims: optional map[string] or null`

      Exact-match `{claim: value}` pairs against top-level claims. Only string-valued claims can be matched; use `condition` for non-string claims.

    - `condition: optional string or null`

      CEL expression over claims for logic the structural fields can't express. Must evaluate to a boolean and may reference only the `claims` variable; a constant-true expression (such as `true`) is rejected with 400.

      maxLength: 4096

    - `subject_prefix: optional string or null`

      Matched against the verified JWT's `sub` claim. The match is exact unless the value ends with `*`, in which case it is a prefix match. Example: `repo:my-org/my-repo:ref:refs/heads/main`.

      maxLength: 1024

  - `name: string`

    Admin-chosen slug identifier.

  - `oauth_scope: string`

    Space-separated OAuth scopes granted on the minted token.

  - `target: ServiceAccountTarget`

    What this rule targets. Check `type` before reading the other fields. Tokens minted via a rule whose target `type` is `service_account` act as that service account.

    - `type: "service_account"`

    - `service_account_id: string`

      Tagged ID of the service account to mint tokens for.

    - `service_account_name: optional string or null`

      Service account's display name at read time. Ignored on writes.

  - `token_lifetime_seconds: number`

    Lifetime in seconds of access tokens minted via this rule. Minted tokens are capped at `max(60, min(this value, 2 × remaining assertion validity))` seconds.

  - `updated_at: string`

    When this rule was last updated.

    format: date-time

  - `updated_by_actor_id: string or null`

    Tagged ID (`user_`/`svac_`) of the actor that last updated this rule.

  - `workspace_id: string or null`

    Legacy single-workspace binding. Prefer `workspace_ids` and the `/federation_rules/{federation_rule_id}/workspaces` sub-resource for managing workspace enablement.

  - `workspace_ids: array of string`

    Tagged IDs of the workspaces this rule is enabled for. May be empty for older rules that only carry the legacy `workspace_id` binding. Ignored at exchange time when `applies_to_all_workspaces` is true (the list may still be non-empty).
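
Three response fields describe workspace enablement. The sketch below shows one way to read them together, using the legacy `workspace_id` for older rules that only carry that binding and have an empty `workspace_ids`. The `rule_enabled_for` helper and the `ws-a`/`ws-b` IDs are hypothetical, and service account membership is not checked.

```bash
# Hypothetical helper: returns 0 if the rule appears enabled for a workspace.
# Usage: rule_enabled_for REQUESTED APPLIES_TO_ALL LEGACY_ID [WORKSPACE_IDS...]
rule_enabled_for() {
  local requested="$1" applies_to_all="$2" legacy_id="$3"
  shift 3

  # applies_to_all_workspaces overrides workspace_ids, even if the list is non-empty.
  if [ "$applies_to_all" = "true" ]; then
    return 0
  fi

  # workspace_ids may be empty for older rules that only carry the legacy binding.
  if [ "$#" -eq 0 ]; then
    [ -n "$legacy_id" ] && [ "$requested" = "$legacy_id" ]
    return
  fi

  # Otherwise, look for the requested workspace in workspace_ids.
  local id
  for id in "$@"; do
    if [ "$id" = "$requested" ]; then
      return 0
    fi
  done
  return 1
}

rule_enabled_for ws-b true "" ws-a && echo "enabled"       # prints "enabled"
rule_enabled_for ws-b false "" ws-a || echo "not enabled"  # prints "not enabled"
```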

## Errors

In addition to the codes listed here, this method can return the general [HTTP errors](https://platform.claude.com/docs/en/api/errors?sdk=http).

Each code below appears as the value of `error.details.error_code` in the response body.

- `sandbox_egress_restricted` (HTTP status 403)

  The request came from a Claude sandbox with restricted network access, which is not allowed to make this request. Send it from outside the sandbox, or from a sandbox with unrestricted network access.
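
A script can branch on `error.details.error_code` to tell this case apart from other 403 responses. The following is a minimal sketch: the helper names are hypothetical, the sample body is trimmed to the one documented path rather than a real response, and the `sed` extraction assumes `error_code` appears only once with a plain string value.

```bash
# Hypothetical helper: prints the error_code string value, if any.
# Assumption: "error_code" appears once and its value has no escaped quotes.
error_code_of() {
  printf '%s\n' "$1" |
    sed -n 's/.*"error_code"[[:space:]]*:[[:space:]]*"\([^"]*\)".*/\1/p' |
    head -n 1
}

# Hypothetical helper: maps an HTTP status and body to a short hint.
explain_failure() {
  local status="$1" body="$2"
  case "$status:$(error_code_of "$body")" in
    403:sandbox_egress_restricted) echo "retry from outside the restricted sandbox" ;;
    *) echo "see the general HTTP errors" ;;
  esac
}

# Hypothetical, trimmed error body.
sample='{"error":{"details":{"error_code":"sandbox_egress_restricted"}}}'
explain_failure 403 "$sample"  # prints "retry from outside the restricted sandbox"
```

Where `jq` is available, `jq -r '.error.details.error_code // empty'` is a more robust way to read the field.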

## Example

```bash
curl https://api.anthropic.com/v1/organizations/federation_rules/$FEDERATION_RULE_ID \
    -H 'Content-Type: application/json' \
    -H 'anthropic-version: 2026-10-21' \
    -H "Authorization: Bearer $ANTHROPIC_API_KEY" \
    -d '{}'
```
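
The request above sends an empty body. As a sketch of a partial update, the version below clears the description with `null` and sets a new token lifetime, omitting every other field. The `update_rule` helper and the value `900` are hypothetical.

```bash
# Hypothetical helper: POSTs a JSON body to the update endpoint.
# The bearer token must be an OAuth access token with the org:admin scope.
update_rule() {
  local rule_id="$1" payload="$2"
  # curl sends a POST when -d is given.
  curl -sS "https://api.anthropic.com/v1/organizations/federation_rules/$rule_id" \
      -H 'Content-Type: application/json' \
      -H 'anthropic-version: 2026-10-21' \
      -H "Authorization: Bearer $ANTHROPIC_API_KEY" \
      -d "$payload"
}

# null clears the description; 900 is an example within the 60-86400 range.
body='{"description": null, "token_lifetime_seconds": 900}'
```

Send it with `update_rule "$FEDERATION_RULE_ID" "$body"`. On a well-known shared issuer, the body must also supply a conforming `match` if the stored one does not yet constrain tenant identity.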

### Response (200)

```json
{
  "id": "fdrl_01SDCCSbTxrXDpWc1phhtcfK",
  "applies_to_all_workspaces": true,
  "archived_at": "2019-12-27T18:11:19.117Z",
  "archived_by_actor_id": "archived_by_actor_id",
  "attributes": {
    "foo": "string"
  },
  "created_at": "2024-10-30T23:58:27.427722Z",
  "created_by_actor_id": "created_by_actor_id",
  "description": "description",
  "issuer_id": "issuer_id",
  "issuer_name": "issuer_name",
  "match": {
    "audience": "audience",
    "claims": {
      "foo": "string"
    },
    "condition": "condition",
    "subject_prefix": "subject_prefix"
  },
  "name": "prod-deploy-pipeline",
  "oauth_scope": "oauth_scope",
  "target": {
    "service_account_id": "svac_01SDCCSbTxrXDpWc1phhtcfK",
    "type": "service_account",
    "service_account_name": "service_account_name"
  },
  "token_lifetime_seconds": 0,
  "type": "federation_rule",
  "updated_at": "2024-10-30T23:58:27.427722Z",
  "updated_by_actor_id": "updated_by_actor_id",
  "workspace_id": "workspace_id",
  "workspace_ids": [
    "string"
  ]
}
```