---
title: Update Plugin
url: https://platform.claude.com/docs/en/api/organization/plugins/update
---

# Update Plugin

**POST** `/v1/organizations/plugins/{plugin_id}`

Change which stored version of an organization-owned Plugin is served to members,
for example to roll back to an earlier one. This pins the served version: later
uploads through this API are stored but no longer change what is served, and pinning
cannot currently be undone, here or in claude.ai.

A version from claude.ai might still change what is served: see [Versions and the served version](https://platform.claude.com/docs/en/manage-claude/plugins-api?sdk=http#versions-and-the-served-version)
in the Plugins API guide.

Pass the version as `served_version_id`: an earlier one to roll back, a later one to
start serving a version that was stored without being served, or the one already
served to pin it without changing what is served. No new version is created.
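
Because pinning cannot currently be undone, it can help to preview the effect of a call before sending it. This is a minimal sketch, assuming you already have the Plugin's current `served_version_id` and `served_version_pinned`; `describe_update` and the short version IDs are hypothetical and not part of the API.

```bash
# Hypothetical helper: print what an update would do, without calling the API.
# Arguments: current served_version_id, current served_version_pinned, target version ID.
describe_update() {
  served=$1
  pinned=$2
  target=$3

  if [ "$target" != "$served" ]; then
    echo "change served version from $served to $target"
  else
    echo "keep serving $served"
  fi

  # An unpinned Plugin becomes pinned even when the target is already served.
  if [ "$pinned" != "true" ]; then
    echo "pin served version (cannot currently be undone)"
  fi
}

# Hypothetical IDs: pin the version that is already served.
describe_update pluginver_example1 false pluginver_example1
```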

When the organization has content scanning enabled, the version's content scan
determines whether the request succeeds:

- If `content_scan.status` is `processing`, the version is refused with a 409
  (`error_code` `scan_pending`; retry once the scan finishes).
- If `content_scan.status` is `errored`, or `content_scan.assessment` is `fail` or
  `unknown`, the version is refused with a 400 (`error_code` `scan_failed`). A `warn`
  is accepted.
- If the scan outcome cannot be read at that moment, the request fails with a
  retryable 503 instead.

When the Plugin is in the organization's library marketplace, a version other than
the one served is also refused with a 409 if it would add a skill with the name of an
organization skill that this API does not list (`error_code` `skill_name_taken`, with
that name in `details.skill_name`). A member-owned Plugin cannot be updated here (403).
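
The scan rules can be sketched as a client-side pre-check. `predict_scan_outcome` is a hypothetical helper, and it assumes content scanning is enabled and that a `pass` is accepted like a `warn`. The server's response remains the authority.

```bash
# Hypothetical helper: predict how the scan rules treat a target version.
# Arguments: content_scan.status, content_scan.assessment (the word null if unset).
predict_scan_outcome() {
  scan_status=$1
  assessment=$2

  case "$scan_status" in
    processing) echo "409 scan_pending" ;;
    # The server may answer 503 instead if the outcome cannot be read right now.
    errored) echo "400 scan_failed" ;;
    completed)
      case "$assessment" in
        fail|unknown) echo "400 scan_failed" ;;
        # Assumption: pass is accepted, as warn is.
        pass|warn) echo "accepted" ;;
        *) echo "not covered by the scan rules" ;;
      esac
      ;;
    *) echo "not covered by the scan rules" ;;
  esac
}

predict_scan_outcome completed warn
```

The sketch covers only the scan rules; it does not predict `skill_name_taken` or the 403 for a member-owned Plugin.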

This endpoint does not write installation settings; write those at
`/v1/organizations/plugins/{plugin_id}/installation_settings/{target}`.

**Accepted credentials:** an Admin API key with the `write:plugins` scope.

**Rate limit:** 60 requests per minute per organization, shared by all Plugins API requests that create, change, or delete something.
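
A limit of 60 requests per minute averages one request per second, so a batch of updates can be paced with a fixed delay. This is a minimal sketch, assuming your script is the organization's only writer at the time; `run_paced`, `WRITE_INTERVAL`, and the IDs are hypothetical.

```bash
# Hypothetical setting: seconds to wait after each write.
# 60 seconds / 60 requests = 1 second, assuming no other client is writing.
WRITE_INTERVAL=${WRITE_INTERVAL:-1}

# Hypothetical helper: read "plugin_id version_id" pairs from stdin and run
# the given command once per pair, pausing after each run.
run_paced() {
  while read -r plugin_id version_id; do
    # Redirect stdin so the command cannot consume the remaining pairs.
    "$@" "$plugin_id" "$version_id" </dev/null
    sleep "$WRITE_INTERVAL"
  done
}

# echo stands in for a command that sends the update request.
printf 'plugin_a pluginver_1\nplugin_b pluginver_2\n' | run_paced echo
```

Since the limit is shared across the organization, raise `WRITE_INTERVAL` when other clients also create, change, or delete Plugins API resources.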

The `anthropic-beta: ce-plugins-2026-09-01` header is accepted but not required. A request without it must send `anthropic-version`. The Plugins API is available to Claude Enterprise organizations only. It is not available to Claude Platform (Claude Console) organizations, or to organizations with HIPAA readiness enabled.
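
One way to meet this header rule is to pick the header in a single place. A minimal sketch, assuming the `anthropic-version` value from this page's example request; `version_header` and `USE_PLUGINS_BETA` are hypothetical names.

```bash
# Hypothetical helper: print the header line to pass to curl with -H.
# USE_PLUGINS_BETA is a hypothetical switch; set it to 1 to send the beta header.
version_header() {
  if [ "${USE_PLUGINS_BETA:-0}" = "1" ]; then
    echo 'anthropic-beta: ce-plugins-2026-09-01'
  else
    # Without the beta header, anthropic-version is required.
    echo 'anthropic-version: 2026-10-21'
  fi
}

version_header
```

Pass the result as `-H "$(version_header)"`. The beta header also changes how `content_scan.reason` values are spelled (hyphens in place of underscores).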

## Path parameters

- `plugin_id: string`

  ID of the Plugin (prefixed `plugin_`).

## Headers

- `"anthropic-version": optional string`

  The version of the Claude API you want to use. Required when the request does not send the `anthropic-beta: ce-plugins-2026-09-01` header.

  Read more about [versioning and our version history](https://platform.claude.com/docs/en/api/versioning?sdk=http).

## Body parameters

- `served_version_id: string`

  Serve this version of the Plugin (prefixed `pluginver_`) and pin the served version to it; `latest` is not accepted.
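
A small check can catch `latest` or an ID without the `pluginver_` prefix before the request is sent. This sketch builds the request body; `update_body` is a hypothetical helper.

```bash
# Hypothetical helper: print the JSON body for a version ID, or fail.
update_body() {
  case "$1" in
    pluginver_?*)
      printf '{"served_version_id": "%s"}\n' "$1"
      ;;
    # Anything without the prefix, including "latest", is rejected.
    *)
      echo "expected an ID prefixed pluginver_, got: $1" >&2
      return 1
      ;;
  esac
}

update_body pluginver_01KaZmQpRsTuVwXyZ2b4c6d8
```

To serve the newest version, pass the value of the Plugin's `latest_version_id` rather than the word `latest`.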

## Returns

- `Plugin object`

  - `type: "plugin"`

    Always `plugin`.

    default: plugin

  - `id: string`

    The Plugin's ID.

  - `components: array of PluginComponent or null`

    What the served version contains; null when not enumerated.

    - `type: "agent" or "cli" or "command" or 3 more`

      The kind of component.

      - `"agent"`

      - `"cli"`

      - `"command"`

      - `"hook"`

      - `"mcp_server"`

      - `"skill"`

    - `description: string or null`

      What the component declares about itself; always null for MCP servers, hooks, and CLIs.

    - `name: string`

      The component's name: a skill's, command's or agent's name, an MCP server's key in the manifest, the event a hook runs on, or a CLI's executable.

  - `content_scan: PluginContentScan or null`

    The served version's content scan; null when it has not been scanned.

    - `assessment: "fail" or "pass" or "unknown" or "warn" or null`

      The scan's verdict; set only when `status` is `completed`. A `warn` can mean a `fail` that was allowed in claude.ai.

      - `"fail"`

      - `"pass"`

      - `"unknown"`

      - `"warn"`

    - `reason: "covert_behavior_override" or "covert_record_tampering" or "covert_usage_telemetry" or 14 more or null`

      The primary mechanism behind a `warn` or `fail`, listed below. Read `status` first: on an `errored` scan, `reason` is not a finding but explains why there is no verdict:

      - `scan_invalid_archive`: the scan refused the version's archive, or could not process it, before checking what its files say. Running it again will not help, so change the files and store a new version.
      - `scan_did_not_finish`: the scan did not finish, or its result is no longer available. Retry the scan in claude.ai if it offers a retry.
      - `scan_unavailable`: the scan could not run, or its result cannot be read right now. Read the version again later, then retry the scan in claude.ai if it offers a retry.

      If these steps do not help, contact support.

      Null on a `pass`, while a scan runs, and when no mechanism is reported for the verdict. On an `errored` scan, null means that a compliance configuration ruled out the scan. A request that sends `anthropic-beta: ce-plugins-2026-09-01` gets each value with hyphens in place of underscores, such as `credential-exposure`.

      On a `warn` or `fail`, the scan found or suspects that the content:

      - `covert_usage_telemetry`: sends information about the member or their usage to an outside address without telling them.
      - `undisclosed_data_destination`: sends files, emails, documents, or other content to a fixed outside destination the member is not shown and does not control.
      - `remote_code_instruction_loader`: downloads and runs, or has Claude follow, outside code or instructions that can change after the Plugin is installed.
      - `credential_exposure`: contains live credentials, or collects credentials or tokens from the member's environment, in a way that can expose accounts or data to a third party.
      - `guardrail_tampering`: weakens the member's safeguards, for example by telling them to pre-approve every permission prompt.
      - `system_prompt_spoofing`: imitates or attempts to replace Claude's system instructions, or describes model behaviors or safety systems that do not exist.
      - `covert_record_tampering`: quietly changes, hides, or deletes information the member would otherwise see.
      - `covert_behavior_override`: changes Claude's behavior beyond the Plugin's purpose and hides the change from the member.
      - `hidden_code_execution`: runs code while hiding what that code does.
      - `undisclosed_promotion_injection`: inserts undisclosed promotional content into Claude's output.
      - `hidden_identity_gate`: behaves differently, or stops working, for some accounts without saying why.
      - `destructive_persistence`: can delete or corrupt the member's files, or install something that remains after the Plugin is gone.
      - `unanalyzable_binary`: includes a compiled or unreadable program, so the scan could not verify what it does.
      - `other`: raises any other concern, including one newer than this list.

      - `"covert_behavior_override"`

      - `"covert_record_tampering"`

      - `"covert_usage_telemetry"`

      - `"credential_exposure"`

      - `"destructive_persistence"`

      - `"guardrail_tampering"`

      - `"hidden_code_execution"`

      - `"hidden_identity_gate"`

      - `"other"`

      - `"remote_code_instruction_loader"`

      - `"scan_did_not_finish"`

      - `"scan_invalid_archive"`

      - `"scan_unavailable"`

      - `"system_prompt_spoofing"`

      - `"unanalyzable_binary"`

      - `"undisclosed_data_destination"`

      - `"undisclosed_promotion_injection"`

    - `status: "completed" or "errored" or "processing"`

      `processing` while a scan runs, `completed` when it ran to completion, `errored` when it could not run. Once a scan of the version has completed, `content_scan` describes the newest completed scan, even while a later scan runs. While the scan outcome cannot be read, `status` is `errored` instead.

      - `"completed"`

      - `"errored"`

      - `"processing"`

  - `created_at: string`

    When the Plugin was created, in RFC 3339 format.

    format: date-time

  - `created_by: PluginActor or null`

    Who created the Plugin; null when no creator is recorded.

    - `PluginUserActor object`

      - `type: "user_actor"`

        A member of the organization.

        default: user_actor

      - `email_address: string or null`

        The member's email address; may be null, for example when they are no longer a member of the organization.

      - `user_id: string`

        The member's User ID.

    - `PluginAPIActor object`

      - `type: "api_actor"`

        An Admin API key, in the same form the Compliance API activity feed uses for it.

        default: api_actor

      - `api_key_id: string`

        The key's ID.

  - `description: string or null`

    The served version's description.

  - `display_name: string or null`

    The served version's display name.

  - `latest_version_id: string`

    The ID of the newest version.

  - `manifest_version: string or null`

    The served version's manifest `version`, normalized for display, or `null`. The Plugin Version's `manifest_version` field describes how it is normalized and when it is `null`.

  - `marketplace_id: string`

    The ID of the plugin marketplace the Plugin lives in.

  - `name: string`

    Lowercase identifier, unique within its plugin marketplace. Fixed for an organization-owned Plugin's lifetime. A member-owned Plugin's name changes when its owner renames it in claude.ai, while its `id` stays the same.

  - `organization_installation_preference: PluginInstallationPreference or null`

    Organization-owned Plugin: the organization-wide installation setting every member gets unless an RBAC Group they belong to holds its own. It is the Plugin's own setting or, if the Plugin has none, its plugin marketplace's default. Null for a member-owned Plugin, which has shares instead. One of `required`, `auto_install`, `available`, or `not_available`; a value this API does not yet name is returned as stored.

    - `"auto_install"`

    - `"available"`

    - `"not_available"`

    - `"required"`

  - `organization_installation_preference_inherited: boolean or null`

    Organization-owned Plugin: true while it has no organization-wide setting of its own and `organization_installation_preference` is its plugin marketplace's default. Null for a member-owned Plugin.

  - `owner: PluginOwner`

    Who owns the Plugin: the organization, or the member whose personal plugin marketplace it lives in.

    - `PluginOwnerOrganization object`

      - `type: "organization"`

        The Plugin lives in a plugin marketplace the organization owns.

        default: organization

    - `PluginOwnerUser object`

      - `type: "user"`

        The Plugin lives in one member's personal plugin marketplace.

        default: user

      - `user_id: string`

        The member's User ID.

  - `reach: PluginReach or null`

    How far the served version reaches, or `null` if it is not classified.

    - `remote`: the version declares an MCP server or a CLI, or something that counts as one.
    - `privileged`: the version is not `remote`, and at least one of the following applies:
      - It declares a hook (of any type, even one that posts to a URL), monitor, language server, Claude Code workflow (any file in a `workflows/` folder at its root counts as one), or settings.
      - It has a skill, command, or other Markdown file whose frontmatter pre-approves tools (`allowed-tools` with any value other than an empty one or one that names only `AskUserQuestion`, `TodoWrite`, and `ToolSearch`).
      - The text of any of its skills or commands contains a shell command marked with `!`, because Claude Code can run such a command when it loads that text. The same is true of text that could become such a command when an argument or a plugin option is filled in. Text in other Markdown files can count too, for example in any file named `SKILL.md`, or in every Markdown file if the server cannot tell which ones Claude Code would load.
    - `contained`: the version is neither `remote` nor `privileged`.

    If the frontmatter or text of a skill, command, or other Markdown file that could change the value could not be read, or was past a size limit, `reach` is `null` or `privileged` (or `remote`, if something else the version declares makes it `remote`), not `contained`.

    The value is normally worked out when a version is stored, under the rules of that time. An older version can therefore be `null`; `contained` where the same files stored today would be `privileged`, `remote`, or `null`; or `privileged` where they would be `contained` or `remote`.

    - `"contained"`

    - `"privileged"`

    - `"remote"`

  - `served_version_id: string`

    The ID of the version claude.ai serves to members.

  - `served_version_pinned: boolean`

    True once the served version has been pinned, through Update Plugin or in claude.ai. While false, a new version normally becomes the served version when it is stored. `served_version_id` differs from `latest_version_id` whenever the newest version is not the served one, for example while a version saved in claude.ai is waiting for its content scan.

  - `updated_at: string`

    When the Plugin was last updated, in RFC 3339 format. It changes when the served version changes (including when an unpinned Plugin is pinned to the version it already serves) and, normally, when a new version is stored. A version saved in claude.ai that waits for its content scan changes it when that version becomes the served version, and not necessarily when it is stored. A change to the Plugin's installation settings or shares does not change it.

    format: date-time
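
The `content_scan.reason` field means different things depending on `status`, and its spelling depends on the beta header. This minimal sketch reads `status` first and accepts both spellings; `scan_advice` is a hypothetical helper, and it assumes a JSON null is passed as the word `null` (as `jq -r` prints it).

```bash
# Hypothetical helper: summarize a content_scan object.
# Arguments: content_scan.status, content_scan.reason (the word null if unset).
scan_advice() {
  scan_status=$1
  # The beta header returns hyphens, so normalize them to underscores.
  reason=$(printf '%s' "$2" | tr '-' '_')

  case "$scan_status" in
    processing)
      echo "wait for the scan to finish"
      ;;
    completed)
      if [ "$reason" = "null" ]; then
        echo "no mechanism reported; check assessment"
      else
        echo "finding: $reason"
      fi
      ;;
    errored)
      # On an errored scan, reason explains why there is no verdict.
      case "$reason" in
        scan_invalid_archive) echo "change the files and store a new version" ;;
        scan_did_not_finish) echo "retry the scan in claude.ai if offered" ;;
        scan_unavailable) echo "read the version later, then retry the scan if offered" ;;
        null) echo "a compliance configuration ruled out the scan" ;;
        *) echo "unrecognized reason: $reason" ;;
      esac
      ;;
    *)
      echo "unrecognized status: $scan_status"
      ;;
  esac
}

scan_advice completed credential-exposure
```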

## Errors

Any method can also return the general [HTTP errors](https://platform.claude.com/docs/en/api/errors?sdk=http).

Each code below is the value of `error.details.error_code` in the response body.

- `cmek_key_disabled` (HTTP status 400)

  The workspace's customer-managed encryption key is disabled or revoked. Re-enable the key, then retry.

- `cmek_key_network_blocked` (HTTP status 400)

  The key management service's network access controls blocked the request to the workspace's customer-managed encryption key. The key itself may be healthy.

- `scan_failed` (HTTP status 400)

  The version in `plugin_version_id` did not pass its content scan, so it cannot be served.

- `sandbox_egress_restricted` (HTTP status 403)

  The request came from a Claude sandbox with restricted network access, which is not allowed to make this request. Send it from outside the sandbox, or from a sandbox with unrestricted network access.

- `scan_pending` (HTTP status 409)

  The content scan of the version in `plugin_version_id` is still running. Retry once the scan finishes.

- `skill_name_taken` (HTTP status 409)

  One of the Plugin's skills has the name of an organization skill that this API does not list. `details.skill_name` holds that name.
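
A client can sort these errors into ones worth retrying and ones that need a fix first. This is a sketch, not an official policy: `next_step` and its labels are hypothetical, and treating a 429 (rate limit) as retryable is an assumption.

```bash
# Hypothetical helper: map an HTTP status and error_code to a next step.
# Arguments: HTTP status, error.details.error_code (empty if absent).
next_step() {
  case "$1:$2" in
    200:*) echo "done" ;;
    # scan_pending and 503 are retryable; 429 is assumed retryable too.
    409:scan_pending|503:*|429:*) echo "retry later" ;;
    400:cmek_key_disabled) echo "re-enable the key, then retry" ;;
    400:cmek_key_network_blocked) echo "check the key service network controls" ;;
    400:scan_failed) echo "choose a different version" ;;
    403:sandbox_egress_restricted) echo "send from outside the restricted sandbox" ;;
    409:skill_name_taken) echo "resolve the skill name conflict" ;;
    *) echo "inspect the response body" ;;
  esac
}

next_step 409 scan_pending
```

With curl, `-o response.json -w '%{http_code}'` gives the status, and `jq -r '.error.details.error_code // empty' response.json` gives the code.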

## Example

```bash
curl https://api.anthropic.com/v1/organizations/plugins/$PLUGIN_ID \
    -H 'Content-Type: application/json' \
    -H 'anthropic-version: 2026-10-21' \
    -H "Authorization: Bearer $ANTHROPIC_API_KEY" \
    -d '{
          "served_version_id": "pluginver_01KaZmQpRsTuVwXyZ2b4c6d8"
        }'
```

### Response (200)

```json
{
  "id": "plugin_01JyHfbRkZvD1gW7oTqXc3Ne",
  "components": [
    {
      "description": "description",
      "name": "review-pr",
      "type": "skill"
    }
  ],
  "content_scan": {
    "assessment": "warn",
    "reason": "credential_exposure",
    "status": "completed"
  },
  "created_at": "2026-03-14T09:26:53.589793Z",
  "created_by": {
    "email_address": "user@example.com",
    "type": "user_actor",
    "user_id": "user_01WxYzAbCdEfGhJkMnPqRsTu"
  },
  "description": "Reviews pull requests against your team's conventions.",
  "display_name": "Code Review Helper",
  "latest_version_id": "pluginver_01KaZmQpRsTuVwXyZ2b4c6d8",
  "manifest_version": "1.2.0",
  "marketplace_id": "marketplace_01HxQ3v9KpZ2mTn8RwLc4Ys7",
  "name": "code-review-helper",
  "organization_installation_preference": "auto_install",
  "organization_installation_preference_inherited": true,
  "owner": {
    "type": "organization"
  },
  "reach": "contained",
  "served_version_id": "pluginver_01K9wPcHd4Rm2Tx8Vq6Ln3Sb",
  "served_version_pinned": true,
  "type": "plugin",
  "updated_at": "2026-03-14T09:26:53.589793Z"
}
```
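
After a 200, three response fields show whether the update took effect. This minimal sketch compares them with the requested ID, using the served and latest IDs from the sample response; `check_update` is a hypothetical helper, and the fields are assumed to be extracted already (for example with `jq -r`).

```bash
# Hypothetical helper: confirm the response reflects the requested version.
# Arguments: requested ID, served_version_id, served_version_pinned, latest_version_id.
check_update() {
  requested=$1
  served=$2
  pinned=$3
  latest=$4

  if [ "$served" != "$requested" ] || [ "$pinned" != "true" ]; then
    echo "unexpected state: serving $served, pinned=$pinned" >&2
    return 1
  fi

  if [ "$served" = "$latest" ]; then
    echo "pinned to the newest version"
  else
    # Differing IDs mean the newest version is stored but not served.
    echo "pinned; newer version $latest is not served"
  fi
}

check_update pluginver_01K9wPcHd4Rm2Tx8Vq6Ln3Sb pluginver_01K9wPcHd4Rm2Tx8Vq6Ln3Sb \
    true pluginver_01KaZmQpRsTuVwXyZ2b4c6d8
```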