---
title: Update Plugin Marketplace
url: https://platform.claude.com/docs/en/api/organization/plugin_marketplaces/update
---

# Update Plugin Marketplace

**POST** `/v1/organizations/plugin_marketplaces/{marketplace_id}`

Set the default installation setting of one of the organization's own plugin
marketplaces. Every Plugin in the marketplace that has no setting of its own,
including Plugins added later, gets this default as its organization-wide setting.

Pass the new default as `default_installation_preference`. A member's personal
marketplace cannot be updated here (403).
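
The fallback rule can be modeled in a few lines of shell. This is only a sketch of the behavior described above, not an API call; `effective_preference` is a hypothetical helper, and representing "no setting of its own" as an empty string is an assumption made for illustration.

```bash
# Hypothetical helper: models which organization-wide setting a Plugin gets.
# $1: the Plugin's own setting (assumption: empty string means it has none)
# $2: the marketplace's default_installation_preference
effective_preference() {
  # ${1:-$2} expands to $1 when it is non-empty, otherwise to $2.
  echo "${1:-$2}"
}

effective_preference "" available        # no setting of its own: prints "available"
effective_preference required available  # own setting applies: prints "required"
```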

**Accepted credentials:** an Admin API key with the `write:plugins` scope.

**Rate limit:** 60 requests per minute per organization, shared by all Plugins API requests that create, change, or delete something.
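
A limit of 60 requests per minute averages to one request per second, so a script that updates many marketplaces can pace itself with a short pause. A minimal sketch, assuming nothing else in the organization is making Plugins API write requests at the same time; `update_defaults` is a hypothetical helper, and the URL and headers are taken from the Example section.

```bash
# Hypothetical helper: set the same default on several marketplaces.
# $1: the preference to set; remaining arguments: marketplace IDs.
# Assumption: this script is the only consumer of the shared write budget.
update_defaults() {
  preference="$1"
  shift
  for id in "$@"; do
    curl -sS "https://api.anthropic.com/v1/organizations/plugin_marketplaces/$id" \
        -H 'Content-Type: application/json' \
        -H 'anthropic-version: 2026-10-21' \
        -H "Authorization: Bearer $ANTHROPIC_API_KEY" \
        -d "{\"default_installation_preference\": \"$preference\"}"
    echo     # end each response with a newline
    sleep 1  # at most 60 requests per minute from this loop
  done
}
```

Call it as `update_defaults available "$ID_1" "$ID_2"`, where the two variables are placeholders for marketplace IDs. Because the budget is shared, lengthen the pause if other jobs also create, change, or delete Plugins API resources.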

The `anthropic-beta: ce-plugins-2026-09-01` header is accepted but not required. A request without it must send `anthropic-version`. The Plugins API is available to Claude Enterprise organizations only. It is not available to Claude Platform (Claude Console) organizations, or to organizations with HIPAA readiness enabled.
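
In other words, a request needs at least one of the two headers. The sketch below expresses that rule as a client-side check; `has_required_header` is a hypothetical helper, and it assumes headers are written in lowercase as `name: value`, the form used on this page.

```bash
# Hypothetical pre-flight check: succeeds if either accepted header is present.
# Assumption: each argument is one header in lowercase "name: value" form.
has_required_header() {
  for header in "$@"; do
    case "$header" in
      # ?* requires a non-empty version value.
      'anthropic-beta: ce-plugins-2026-09-01' | 'anthropic-version: '?*) return 0 ;;
    esac
  done
  return 1
}

has_required_header 'anthropic-version: 2026-10-21' && echo "ok"  # prints "ok"
```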

## Path parameters

- `marketplace_id: string`

  ID of the plugin marketplace (prefixed `marketplace_`).

## Headers

- `"anthropic-version": optional string`

  The version of the Claude API you want to use.

  Read more about versioning and our version history [here](https://platform.claude.com/docs/en/api/versioning?sdk=http).

## Body parameters

- `default_installation_preference: PluginInstallationPreference`

  The organization-wide installation setting applied to every Plugin in the marketplace that has no setting of its own: one of `required`, `auto_install`, `available`, `not_available`. Once set, it can be changed but not removed.

  - `"auto_install"`

  - `"available"`

  - `"not_available"`

  - `"required"`

## Returns

- `PluginMarketplace object`

  - `type: "plugin_marketplace"`

    Always `plugin_marketplace`.

    default: plugin_marketplace

  - `id: string`

    The plugin marketplace's ID, prefixed `marketplace_`.

  - `created_at: string`

    RFC 3339. When the plugin marketplace was created.

    format: date-time

  - `default_installation_preference: PluginInstallationPreference or null`

    For an organization plugin marketplace, the organization-wide setting applied to every Plugin in it that has no setting of its own. Null for a member's personal plugin marketplace. One of `required`, `auto_install`, `available`, `not_available`; a value this API does not yet name is returned as stored.

    - `"auto_install"`

    - `"available"`

    - `"not_available"`

    - `"required"`

  - `last_sync_ended_at: string or null`

    RFC 3339. When the most recently finished synchronization attempt ended, whatever its outcome. For a repository plugin marketplace on which no synchronization has run yet, this is its creation time. Null for a plugin marketplace that is not synchronized from a repository.

    format: date-time

  - `last_sync_read_sha: string or null`

    The commit read by the last synchronization attempt that reached the repository, whether or not its content was then accepted (see `sync_status`). An attempt that ends in `failed_auth` or `failed_transient` leaves this value unchanged. Null until an attempt has first read the repository, and always null for a plugin marketplace that is not synchronized from a repository.

  - `name: string`

    The plugin marketplace's name, fixed for its lifetime.

  - `owner: PluginOwner`

    The organization, or the member whose personal plugin marketplace it is.

    - `PluginOwnerOrganization object`

      - `type: "organization"`

        The Plugin lives in a plugin marketplace the organization owns.

        default: organization

    - `PluginOwnerUser object`

      - `type: "user"`

        The Plugin lives in one member's personal plugin marketplace.

        default: user

      - `user_id: string`

        The member's User ID.

  - `source: PluginMarketplaceSource`

    Where the plugin marketplace's Plugins come from: `manual` when they are uploaded; `github`, `gitlab` or `public_git` when they are synchronized from the Git repository the owner connected (nothing can be uploaded to such a marketplace); `directory` for Anthropic's own catalog, which this API does not list. A value this API does not yet name is returned as stored.

    - `"directory"`

    - `"github"`

    - `"gitlab"`

    - `"manual"`

    - `"public_git"`

  - `sync_status: "failed_auth" or "failed_content" or "failed_limits" or 3 more or null`

    Outcome of the plugin marketplace's most recent synchronization: one of `success`, `in_progress`, `failed_content`, `failed_transient`, `failed_auth`, `failed_limits`; a value this API does not yet name is returned as stored. Null until a synchronization is first attempted, and therefore always null for a `manual` plugin marketplace.

    - `"failed_auth"`

    - `"failed_content"`

    - `"failed_limits"`

    - `"failed_transient"`

    - `"in_progress"`

    - `"success"`

## Errors

Any method can also return the general [HTTP errors](https://platform.claude.com/docs/en/api/errors?sdk=http).

Each code below is the value of `error.details.error_code` in the response body.

- `sandbox_egress_restricted` (HTTP status 403)

  The request came from a Claude sandbox with restricted network access, which is not allowed to make this request. Send it from outside the sandbox, or from a sandbox with unrestricted network access.
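
This endpoint can return 403 for more than one reason (for example, when the target is a member's personal marketplace), so the status alone does not identify this error. A minimal sketch that branches on `error.details.error_code`; `explain_403` is a hypothetical helper, and the sample body is an assumed, abbreviated shape containing only that field.

```bash
# Hypothetical helper: explain a 403 from its response body ($1).
explain_403() {
  # Naive text match on "error_code"; assumes the key appears once in the body.
  code="$(printf '%s\n' "$1" |
    sed -n 's/.*"error_code"[[:space:]]*:[[:space:]]*"\([^"]*\)".*/\1/p')"
  case "$code" in
    sandbox_egress_restricted)
      echo "resend from outside the sandbox or from an unrestricted one" ;;
    *)
      echo "other 403; inspect the response body" ;;
  esac
}

# Assumed, abbreviated error body for illustration only.
explain_403 '{"error": {"details": {"error_code": "sandbox_egress_restricted"}}}'
```

The `sed` match keeps the sketch free of dependencies; a real JSON parser, such as `jq -r '.error.details.error_code'`, is the more robust choice.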

## Example

```bash
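# ANTHROPIC_API_KEY must be an Admin API key with the write:plugins scope.
# -d makes curl send the request as a POST.
curl "https://api.anthropic.com/v1/organizations/plugin_marketplaces/$MARKETPLACE_ID" \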
    -H 'Content-Type: application/json' \
    -H 'anthropic-version: 2026-10-21' \
    -H "Authorization: Bearer $ANTHROPIC_API_KEY" \
    -d '{
          "default_installation_preference": "available"
        }'
```

### Response (200)

```json
{
  "id": "marketplace_01HxQ3v9KpZ2mTn8RwLc4Ys7",
  "created_at": "2026-03-14T09:26:53.589793Z",
  "default_installation_preference": "auto_install",
  "last_sync_ended_at": "2026-03-14T09:26:53.589793Z",
  "last_sync_read_sha": "9fceb02d0ae598e95dc970b74767f19372d61af8",
  "name": "engineering-tools",
  "owner": {
    "type": "organization"
  },
  "source": "directory",
  "sync_status": "success",
  "type": "plugin_marketplace"
}
```