---
title: Update RBAC Group
url: https://platform.claude.com/docs/en/api/organization/rbac_groups/update
---

# Update RBAC Group

**POST** `/v1/organizations/rbac_groups/{rbac_group_id}`

Update an RBAC Group's name. Groups provisioned by an identity provider (source type `"scim"`) cannot be modified via the API.

The RBAC Groups API is available to Claude Enterprise organizations only.
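
Because SCIM-provisioned groups cannot be modified, a script can check `source_type` before sending an update. The following is a minimal sketch, assuming you already have an `RBACGroup` object as JSON. The helper name `group_is_editable` is hypothetical, and treating any value other than `"direct"` as not editable is a conservative choice of this sketch.

```bash
# Hypothetical helper: reads an RBACGroup JSON object on stdin.
# Succeeds only when source_type is "direct".
group_is_editable() {
  # Strip whitespace so compact and pretty-printed JSON match the same pattern.
  case "$(tr -d '[:space:]')" in
    *'"source_type":"direct"'*) return 0 ;;
    *) return 1 ;;  # "scim", or (assumption) a missing or unknown value
  esac
}

# Usage with an abbreviated sample object.
if printf '%s' '{"source_type": "scim"}' | group_is_editable; then
  echo "ok to update"
else
  echo "skip: not editable via the API"
fi
```

String matching keeps the sketch free of dependencies; a real JSON parser is the sturdier option for production scripts.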

## Path parameters

- `rbac_group_id: string`

  ID of the RBAC Group.

## Headers

- `"anthropic-version": optional string`

  The version of the Claude API you want to use.

  Read more about [versioning and our version history](https://platform.claude.com/docs/en/api/versioning?sdk=http).

## Body parameters

- `name: optional string or null`

  Name of the RBAC Group. Names are not required to be unique.

  minLength: 1, maxLength: 255
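
The length limits on `name` can be checked before the request is sent. This is a minimal sketch that validates a name and builds the JSON body. The helper name `build_update_body` is hypothetical. It assumes the limits count characters (which `${#name}` measures in bash under a UTF-8 locale), and it rejects control characters only to keep the escaping simple, not because the API is known to reject them.

```bash
# Hypothetical helper: prints the JSON request body for the given name,
# or prints an error to stderr and fails.
build_update_body() {
  name=$1

  # Enforce minLength 1 and maxLength 255 (assumption: counted in characters).
  if [ "${#name}" -lt 1 ] || [ "${#name}" -gt 255 ]; then
    echo "name must be 1 to 255 characters long" >&2
    return 1
  fi

  # Simplification: control characters would need extra JSON escaping.
  case "$name" in
    *[[:cntrl:]]*)
      echo "control characters are not handled by this sketch" >&2
      return 1
      ;;
  esac

  # Escape backslashes first, then double quotes.
  escaped=$(printf '%s\n' "$name" | sed 's/\\/\\\\/g; s/"/\\"/g')
  printf '{"name": "%s"}\n' "$escaped"
}

build_update_body "Engineering"  # prints {"name": "Engineering"}
```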

## Returns

- `RBACGroup object`

  - `type: "rbac_group"`

    Object type.

    For RBAC Groups, this is always `"rbac_group"`.

    default: rbac_group

  - `id: string`

    ID of the RBAC Group.

  - `created_at: string`

    RFC 3339 timestamp of when the RBAC Group was created.

    format: date-time

  - `name: string`

    Name of the RBAC Group. Names are not required to be unique.

  - `role_ids: array of string or null`

    RBAC Role IDs attached to this RBAC Group. Role attachment is managed in the admin settings and is read-only on this API. `null` means role data was temporarily unavailable, not that the group has no roles (that case is an empty list). Retry to get the actual list.

  - `source_type: "direct" or "scim"`

    How the RBAC Group was created: `"direct"` for groups created directly (for example, in the organization's admin settings), `"scim"` for groups provisioned by the identity provider.

    - `"direct"`

    - `"scim"`

  - `updated_at: string`

    RFC 3339 timestamp of when the RBAC Group was last updated.

    format: date-time
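
The `role_ids` field has three distinct states (`null`, empty, populated), and only `null` calls for a retry. The following is a minimal sketch of that logic. The helper names `role_state` and `retry_until_roles_known` are hypothetical, as are the fixed one-second delay and the exit codes. It assumes you pass in a command that prints an `RBACGroup` object and is safe to run more than once.

```bash
# Hypothetical helper: reads an RBACGroup JSON object on stdin and prints
# "unavailable" (null), "empty" ([]), or "populated" (anything else).
role_state() {
  case "$(tr -d '[:space:]')" in
    *'"role_ids":null'*) echo unavailable ;;
    *'"role_ids":[]'*) echo empty ;;
    *) echo populated ;;  # assumption: role_ids is always present
  esac
}

# Hypothetical helper: runs a command up to N times until role_ids is not null.
# Returns 1 if the command fails, 2 if role data never became available.
retry_until_roles_known() {
  max_attempts=$1
  shift
  attempt=1
  while [ "$attempt" -le "$max_attempts" ]; do
    body=$("$@") || return 1
    if [ "$(printf '%s' "$body" | role_state)" != unavailable ]; then
      printf '%s\n' "$body"
      return 0
    fi
    # Wait between attempts, but not after the last one (delay is an assumption).
    if [ "$attempt" -lt "$max_attempts" ]; then sleep 1; fi
    attempt=$((attempt + 1))
  done
  return 2
}

printf '%s' '{"role_ids": null}' | role_state  # prints unavailable
```

Capping the number of attempts keeps a prolonged outage from blocking the script, and the separate exit code lets the caller avoid mistaking "unknown" for "no roles".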

## Errors

Any method can also return the general [HTTP errors](https://platform.claude.com/docs/en/api/errors?sdk=http).

Each code below is the value of `error.details.error_code` in the response body.

- `sandbox_egress_restricted` (HTTP status 403)

  The request came from a Claude sandbox with restricted network access, and such sandboxes are not allowed to make this request. Send it from outside the sandbox, or from a sandbox with unrestricted network access.
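
A client can separate this error from other 403 responses by checking both the HTTP status and the error code. This is a minimal sketch: the helper name `is_sandbox_restricted` is hypothetical, the sample body shows only the `error.details.error_code` path, and the match assumes no other `error_code` key appears in the response.

```bash
# Hypothetical helper: $1 is the HTTP status, the response body is on stdin.
# Succeeds only for a 403 carrying the sandbox_egress_restricted code.
is_sandbox_restricted() {
  compact=$(tr -d '[:space:]')  # normalize whitespace before matching
  [ "$1" = 403 ] || return 1
  # Assumption: the only "error_code" key is error.details.error_code.
  case "$compact" in
    *'"error_code":"sandbox_egress_restricted"'*) return 0 ;;
    *) return 1 ;;
  esac
}

# Usage with an abbreviated sample body (other fields omitted).
sample='{"error": {"details": {"error_code": "sandbox_egress_restricted"}}}'
if printf '%s' "$sample" | is_sandbox_restricted 403; then
  echo "resend from outside the sandbox or from an unrestricted sandbox"
fi
```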

## Example

```bash
# Requires RBAC_GROUP_ID and ANTHROPIC_API_KEY to be set.
# Passing -d makes curl send a POST request.
curl "https://api.anthropic.com/v1/organizations/rbac_groups/$RBAC_GROUP_ID" \
    -H 'Content-Type: application/json' \
    -H 'anthropic-version: 2026-10-21' \
    -H "Authorization: Bearer $ANTHROPIC_API_KEY" \
    -d '{
          "name": "Engineering"
        }'
```

### Response (200)

```json
{
  "id": "rbac_group_012rppKaSVsmTo6NqRDXQXNF",
  "created_at": "2024-10-30T23:58:27.427722Z",
  "name": "Engineering",
  "role_ids": [
    "rbac_role_016J8xVtKpDq3Wy9ZmN2hR4s"
  ],
  "source_type": "direct",
  "type": "rbac_group",
  "updated_at": "2024-10-30T23:58:27.427722Z"
}
```
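
In a script, it helps to capture the HTTP status along with the body, since by default curl exits successfully even on error statuses such as 403. The following is a minimal sketch that wraps the example request. The helper name `update_rbac_group` is hypothetical, and treating only status 200 as success is an assumption based on the documented response.

```bash
# Hypothetical helper: $1 is the RBAC Group ID, $2 is the JSON request body.
# Prints the response body and succeeds only on HTTP 200.
update_rbac_group() {
  # -w appends the status code on its own final line.
  response=$(curl -sS -w '\n%{http_code}' \
      "https://api.anthropic.com/v1/organizations/rbac_groups/$1" \
      -H 'Content-Type: application/json' \
      -H 'anthropic-version: 2026-10-21' \
      -H "Authorization: Bearer $ANTHROPIC_API_KEY" \
      -d "$2") || return 1

  http_status=$(printf '%s\n' "$response" | tail -n 1)
  printf '%s\n' "$response" | sed '$d'  # everything except the status line

  # Assumption: any status other than 200 is a failure.
  if [ "$http_status" != 200 ]; then
    echo "update failed with HTTP $http_status" >&2
    return 1
  fi
}
```

Call it as `update_rbac_group "$RBAC_GROUP_ID" '{"name": "Engineering"}'`. The body is printed on failure too, so the caller can still inspect `error.details.error_code`.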