---
title: Update Service Account
url: https://platform.claude.com/docs/en/api/organization/service_accounts/update
---

# Update Service Account

**POST** `/v1/organizations/service_accounts/{service_account_id}`

**Requires an OAuth access token with the `org:admin` scope**, from `ant auth login --scope org:admin` or a workload identity federation rule; Admin API keys are not accepted. See [Manage WIF with the Admin API](https://platform.claude.com/docs/en/manage-claude/wif-admin-api?sdk=http).

Update a service account.

Only `description` and `organization_role` are mutable; `name` cannot be
changed. Archived service accounts cannot be updated; such requests return
HTTP 400. Setting `organization_role` to `admin` may require an interactive
credential (a user OAuth token or a Console session), even when the account
already has that role. See [Permissions and
constraints](https://platform.claude.com/docs/en/manage-claude/wif-admin-api?sdk=http#permissions-and-constraints).

## Path parameters

- `service_account_id: string`

  ID of the service account to update.

## Headers

- `"anthropic-version": optional string`

  The version of the Claude API you want to use.

  Read more about [versioning and our version history](https://platform.claude.com/docs/en/api/versioning?sdk=http).

## Body parameters

- `description: optional string or null`

  Replaces the description. Omit to leave unchanged; send `null` to clear (the field is stored as an empty string).

  maxLength: 2000

- `organization_role: optional "admin" or "developer" or null`

  Replaces the org-level role. Omit or send `null` to leave unchanged.

  - `"admin"`

  - `"developer"`

## Returns

- `ServiceAccount object`

  Named non-human identity within the caller's organization.

  A service account is a pure identity: a name within an organization.
  Authorization is defined by whatever references it (federation rules).

  - `type: "service_account"`

    default: service_account

  - `id: string`

    Tagged ID of the service account.

  - `archived_at: string or null`

    If set, this service account is archived.

    format: date-time

  - `archived_by_actor_id: string or null`

    Tagged ID (`user_`/`svac_`) of the actor that archived this service account.

  - `created_at: string`

    When this service account was created.

    format: date-time

  - `created_by_actor_id: string or null`

    Tagged ID (`user_`/`svac_`) of the actor that created this service account.

  - `description: string or null`

    Optional free-text description.

  - `name: string`

    Admin-chosen slug identifier.

  - `organization_role: "admin" or "developer"`

    Org-level role. A token with `org:admin` scope can do only what the service account's roles allow. Rules granting `org:admin` are managed in the Console.

    - `"admin"`

    - `"developer"`

  - `updated_at: string`

    When this service account was last updated.

    format: date-time

  - `updated_by_actor_id: string or null`

    Tagged ID (`user_`/`svac_`) of the actor that last updated this service account.
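
Several of these fields are nullable, and a cleared `description` is stored as an empty string, so a client may want to handle both `null` and `""`. One way to summarize the returned object is sketched here, assuming `jq` is installed; the `summarize_service_account` function and its `active`, `archived`, and `(none)` labels are hypothetical.

```bash
# Hypothetical helper: read a ServiceAccount JSON object on stdin and print
# id, role, archive state, and description as one tab-separated line.
# Assumes jq is installed.
summarize_service_account() {
  jq -r '
    [ .id,
      .organization_role,
      # A non-null archived_at means the account is archived.
      (if .archived_at == null then "active" else "archived" end),
      # Treat null and the empty string alike as "no description".
      (if (.description // "") == "" then "(none)" else .description end)
    ] | @tsv'
}
```

Pipe the response body into the function to confirm that the update took effect, for example `summarize_service_account < response.json` (the file name is illustrative).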

## Errors

In addition to the codes listed in this section, any method can return the general [HTTP errors](https://platform.claude.com/docs/en/api/errors?sdk=http).

Each code below is the value of `error.details.error_code` in the response body.

- `sandbox_egress_restricted` (HTTP status 403)

  The request came from a Claude sandbox with restricted network access, and such sandboxes are not allowed to call this endpoint. Send the request from outside the sandbox, or from a sandbox with unrestricted network access.
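
A script can branch on the HTTP status together with `error.details.error_code`. The following is a minimal sketch, assuming `jq` is installed; the `update_or_explain` function and the printed messages are hypothetical.

```bash
# Hypothetical helper: print the response body on success, or a short
# explanation on stderr and return 1 on failure. Assumes jq is installed.
# ANTHROPIC_API_KEY holds an OAuth token with the org:admin scope.
update_or_explain() {
  local id="$1" body="$2" response http_status payload code
  # -w appends the status code on its own final line.
  response="$(curl --silent --show-error -w '\n%{http_code}' \
    "https://api.anthropic.com/v1/organizations/service_accounts/${id}" \
    -H 'Content-Type: application/json' \
    -H 'anthropic-version: 2026-10-21' \
    -H "Authorization: Bearer ${ANTHROPIC_API_KEY}" \
    -d "$body")" || return 1
  http_status="$(printf '%s\n' "$response" | tail -n 1)"
  payload="$(printf '%s\n' "$response" | sed '$d')"

  if [ "$http_status" = "200" ]; then
    printf '%s\n' "$payload"
    return 0
  fi

  # Empty when the body has no error code or is not valid JSON.
  code="$(printf '%s\n' "$payload" | jq -r '.error.details.error_code // empty' 2>/dev/null)" || code=""
  case "${http_status}:${code}" in
    403:sandbox_egress_restricted)
      echo "Blocked by sandbox network restrictions; retry from outside the sandbox." >&2 ;;
    400:*)
      echo "HTTP 400: check the body and whether the account is archived." >&2 ;;
    *)
      echo "Update failed with HTTP ${http_status}." >&2 ;;
  esac
  return 1
}
```

Matching on the error code rather than the status alone matters because a 403 can have causes other than the sandbox restriction.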

## Example

```bash
curl https://api.anthropic.com/v1/organizations/service_accounts/$SERVICE_ACCOUNT_ID \
    -H 'Content-Type: application/json' \
    -H 'anthropic-version: 2026-10-21' \
    -H "Authorization: Bearer $ANTHROPIC_API_KEY" \
    -d '{}'
```

### Response (200)

```json
{
  "id": "svac_01SDCCSbTxrXDpWc1phhtcfK",
  "archived_at": "2019-12-27T18:11:19.117Z",
  "archived_by_actor_id": "archived_by_actor_id",
  "created_at": "2024-10-30T23:58:27.427722Z",
  "created_by_actor_id": "created_by_actor_id",
  "description": "description",
  "name": "ci-deploy-bot",
  "organization_role": "admin",
  "type": "service_account",
  "updated_at": "2024-10-30T23:58:27.427722Z",
  "updated_by_actor_id": "updated_by_actor_id"
}
```