---
title: Update Service Account Workspace Member
url: https://platform.claude.com/docs/en/api/organization/workspaces/service_accounts/update
---

# Update Service Account Workspace Member

**POST** `/v1/organizations/workspaces/{workspace_id}/service_accounts/{service_account_id}`

**Requires an OAuth access token with the `org:admin` scope**, from `ant auth login --scope org:admin` or a workload identity federation rule; Admin API keys are not accepted. See [Manage WIF with the Admin API](https://platform.claude.com/docs/en/manage-claude/wif-admin-api?sdk=http).

Change a service account's role in a workspace.

The new `workspace_role` replaces the current one. Only explicit
memberships can be updated; to set a role on the implicit
default-workspace membership, add the service account explicitly with
`POST /workspaces/{workspace_id}/service_accounts`. Requests that target
an archived workspace return HTTP 400. Archived service accounts cannot
be updated, so requests that target one are rejected.
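
The choice between updating an explicit membership and adding over an implicit one can be sketched as a small helper. This is a minimal sketch: `role_request_path` and the example IDs are hypothetical.

```bash
# Hypothetical helper: print the path to POST to when setting a role.
# Arguments: workspace ID, service account ID, the membership's `implicit` value.
role_request_path() {
  local workspace_id="$1" service_account_id="$2" implicit="$3"
  local base="/v1/organizations/workspaces/${workspace_id}/service_accounts"

  if [ "$implicit" = "true" ]; then
    # Implicit membership: it cannot be updated, so use the add endpoint.
    echo "$base"
  elif [ "$implicit" = "false" ]; then
    # Explicit membership: update it.
    echo "${base}/${service_account_id}"
  fi
}

# Hypothetical IDs, for illustration only.
role_request_path wrkspc_example svac_example true
# /v1/organizations/workspaces/wrkspc_example/service_accounts
role_request_path wrkspc_example svac_example false
# /v1/organizations/workspaces/wrkspc_example/service_accounts/svac_example
```

The helper selects only the path. The add endpoint takes its own request body, which this page does not describe.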

## Path parameters

- `workspace_id: string`

  ID of the workspace.

- `service_account_id: string`

  ID of the service account.

## Headers

- `"anthropic-version": optional string`

  The version of the Claude API you want to use.

  Read more about [versioning and our version history](https://platform.claude.com/docs/en/api/versioning?sdk=http).

## Body parameters

- `workspace_role: NoBillingWorkspaceRole`

  New role for the service account in this workspace.

  - `"workspace_admin"`

  - `"workspace_developer"`

  - `"workspace_restricted_developer"`

  - `"workspace_user"`

## Returns

- `ServiceAccountWorkspaceMember object`

  - `type: "service_account_workspace_member"`

    default: service_account_workspace_member

  - `created_by_actor_id: string or null`

    Tagged ID (`user_...`/`svac_...`) of the actor who created this membership.

  - `implicit: boolean or null`

    True when this is the implicit default-workspace membership every service account has when no explicit membership exists. Implicit memberships have role `workspace_user` and cannot be removed.

  - `service_account_id: string`

    Tagged service account ID (`svac_...`).

  - `workspace_id: string`

    Tagged workspace ID (`wrkspc_...`).

  - `workspace_role: WorkspaceRole`

    Role of the service account in this workspace. Service accounts cannot hold the `workspace_billing` role.

    - `"workspace_admin"`

    - `"workspace_billing"`

    - `"workspace_developer"`

    - `"workspace_restricted_developer"`

    - `"workspace_user"`

## Errors

Like any method, this one can return the general [HTTP errors](https://platform.claude.com/docs/en/api/errors?sdk=http) in addition to the codes listed in this section.

Each code below is the value of `error.details.error_code` in the response body.

- `sandbox_egress_restricted` (HTTP status 403)

  The request came from a Claude sandbox with restricted network access, which is not allowed to call this endpoint. Send the request from outside the sandbox, or from a sandbox with unrestricted network access.
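
One way to act on these failures is to branch on the HTTP status and the `error_code` value. In this minimal sketch, `explain_error`, its messages, and the trimmed sample body are hypothetical, and `error_code` and its value are assumed to be on the same line.

```bash
# Hypothetical helper: print a short hint for a failed request.
# Arguments: HTTP status code, response body.
explain_error() {
  local http_status="$1" body="$2"

  # Assumption: error_code and its value are on the same line.
  if [ "$http_status" = "403" ] && printf '%s\n' "$body" |
    grep -Eq '"error_code"[[:space:]]*:[[:space:]]*"sandbox_egress_restricted"'; then
    echo "restricted sandbox: resend from outside it"
  elif [ "$http_status" = "400" ]; then
    # An archived workspace is one documented cause of a 400, not the only one.
    echo "bad request: check whether the workspace is archived"
  else
    echo "HTTP ${http_status}: see the general HTTP errors"
  fi
}

# Hypothetical sample, trimmed to error.details.error_code.
explain_error 403 '{"error": {"details": {"error_code": "sandbox_egress_restricted"}}}'
# restricted sandbox: resend from outside it
```

Checking `error_code` as well as the status keeps other 403 responses from being mistaken for the sandbox restriction.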

## Example

```bash
curl https://api.anthropic.com/v1/organizations/workspaces/$WORKSPACE_ID/service_accounts/$SERVICE_ACCOUNT_ID \
    -H 'Content-Type: application/json' \
    -H 'anthropic-version: 2026-10-21' \
    -H "Authorization: Bearer $ANTHROPIC_API_KEY" \
    -d '{
          "workspace_role": "workspace_admin"
        }'
```

### Response (200)

```json
{
  "created_by_actor_id": "created_by_actor_id",
  "implicit": true,
  "service_account_id": "service_account_id",
  "type": "service_account_workspace_member",
  "workspace_id": "workspace_id",
  "workspace_role": "workspace_admin"
}
```
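
For use in a script, the request can be wrapped so that the caller gets the membership object on a 200 and a nonzero exit status otherwise. This is a minimal sketch: `update_workspace_role` is a hypothetical function, and `OAUTH_ACCESS_TOKEN` is a placeholder variable assumed to hold an OAuth access token with the `org:admin` scope.

```bash
# Hypothetical wrapper: print the response body on HTTP 200,
# otherwise print the status and body to stderr and return 1.
# Assumption: OAUTH_ACCESS_TOKEN holds a token with the org:admin scope.
update_workspace_role() {
  local workspace_id="$1" service_account_id="$2" role="$3"
  local out http_status body

  # -d makes this a POST; -w appends the status code on its own final line.
  out=$(curl -sS -w '\n%{http_code}' \
    "https://api.anthropic.com/v1/organizations/workspaces/${workspace_id}/service_accounts/${service_account_id}" \
    -H 'Content-Type: application/json' \
    -H 'anthropic-version: 2026-10-21' \
    -H "Authorization: Bearer ${OAUTH_ACCESS_TOKEN}" \
    -d "{\"workspace_role\": \"${role}\"}") || return 1

  # Split the last line (status) from the rest (body).
  http_status=$(printf '%s\n' "$out" | tail -n 1)
  body=$(printf '%s\n' "$out" | sed '$d')

  if [ "$http_status" = "200" ]; then
    printf '%s\n' "$body"
  else
    printf 'HTTP %s: %s\n' "$http_status" "$body" >&2
    return 1
  fi
}
```

Call it as `update_workspace_role "$WORKSPACE_ID" "$SERVICE_ACCOUNT_ID" workspace_admin`. The explicit status check matters because `curl` exits with status 0 on HTTP error responses by default.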