---
title: Update User
url: https://platform.claude.com/docs/en/api/organization/users/update
---

# Update User

**POST** `/v1/organizations/users/{user_id}`

Update a member's organization role.

## Path parameters

- `user_id: string`

  ID of the User.

## Headers

- `"anthropic-version": optional string`

  The version of the Claude API you want to use.

  For details and the version history, see [Versioning](https://platform.claude.com/docs/en/api/versioning?sdk=http).

## Body parameters

- `role: "billing" or "claude_code_user" or "developer" or 2 more`

  New role for the User.

  The accepted values depend on the organization type.

  Console and API organizations accept `user`, `developer`, `billing`, and `claude_code_user`; `admin` cannot be assigned through the API.

  Claude Enterprise organizations accept `user` and `managed`; changing a User's role to `managed` requires the `write:rbac_groups` scope in addition to `write:members`.

  - `"billing"`

  - `"claude_code_user"`

  - `"developer"`

  - `"managed"`

  - `"user"`
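
Because the accepted roles differ by organization type, a client can check a role locally before sending the request. This is a minimal sketch of those rules. The function names and the labels `console` (Console and API organizations) and `enterprise` (Claude Enterprise organizations) are hypothetical and are not API values. It also assumes that `write:members` alone is enough for Enterprise roles other than `managed`.

```bash
# Hypothetical helper: succeed if the role is assignable for the organization type.
# "console" and "enterprise" are labels local to this script, not API values.
is_assignable_role() {
  local org_type="$1" role="$2"
  case "$org_type:$role" in
    console:user | console:developer | console:billing | console:claude_code_user) return 0 ;;
    enterprise:user | enterprise:managed) return 0 ;;
    *) return 1 ;; # Covers "admin" and roles that belong to the other organization type.
  esac
}

# Hypothetical helper: print the scopes needed to assign a role in an Enterprise organization.
# Assumption: write:members alone is enough for roles other than "managed".
enterprise_scopes() {
  if [ "$1" = "managed" ]; then
    echo "write:members write:rbac_groups"
  else
    echo "write:members"
  fi
}

is_assignable_role console admin || echo "admin is not assignable"
enterprise_scopes managed
```

A local check only catches obvious mistakes early; the API still decides whether the update is accepted.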

## Returns

- `OrganizationUser object`

  - `type: "user"`

    Object type.

    For Users, this is always `"user"`.

    default: user

  - `id: string`

    ID of the User.

  - `added_at: string`

    RFC 3339 datetime string indicating when the User joined the Organization.

    format: date-time

  - `email: string`

    Email of the User.

  - `name: string`

    Name of the User.

  - `role: OrganizationRole`

    Organization role of the User.

    - `"admin"`

    - `"billing"`

    - `"claude_code_user"`

    - `"developer"`

    - `"managed"`

    - `"membership_admin"`

    - `"owner"`

    - `"primary_owner"`

    - `"user"`
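
The returned object includes `role`, so a caller can confirm that the update took effect by comparing it with the requested value. This is a minimal sketch, assuming the response is a flat object with a single `role` key. The helper names and the trimmed sample response are hypothetical.

```bash
# Hypothetical helper: read a JSON object on stdin and print its "role" value.
# Assumption: the object is flat and contains a single "role" key.
extract_role() {
  sed -n 's/.*"role"[[:space:]]*:[[:space:]]*"\([^"]*\)".*/\1/p'
}

# Hypothetical helper: succeed if the response body ($1) carries the requested role ($2).
role_was_applied() {
  [ "$(printf '%s\n' "$1" | extract_role)" = "$2" ]
}

# Illustrative response, trimmed to a few fields.
response='{"type": "user", "id": "user_example", "role": "developer"}'
if role_was_applied "$response" developer; then
  echo "role updated"
fi
```

The `sed` pattern avoids extra dependencies; a JSON parser such as `jq -r .role` is more robust where it is available.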

## Errors

In addition to the codes listed here, this method, like any other, can return the general [HTTP errors](https://platform.claude.com/docs/en/api/errors?sdk=http).

Each code below is the value of `error.details.error_code` in the response body.

- `sandbox_egress_restricted` (HTTP status 403)

  The request came from a Claude sandbox with restricted network access, and such sandboxes cannot call this endpoint. Send the request from outside the sandbox, or from a sandbox with unrestricted network access.
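
Checking `error.details.error_code` as well as the status lets a client tell the sandbox restriction apart from other 403 responses. This is a minimal sketch, assuming the body contains at most one `error_code` key. The function name, the messages, and the sample body (trimmed to the documented path) are hypothetical.

```bash
# Hypothetical helper: print a hint for a failed request.
# $1 is the HTTP status code and $2 is the response body.
describe_failure() {
  local http_status="$1" body="$2" code
  # Assumption: "error_code" appears at most once, under error.details.
  code=$(printf '%s\n' "$body" |
    sed -n 's/.*"error_code"[[:space:]]*:[[:space:]]*"\([^"]*\)".*/\1/p')
  if [ "$http_status" = "403" ] && [ "$code" = "sandbox_egress_restricted" ]; then
    echo "Resend from outside the sandbox or from an unrestricted sandbox."
  else
    echo "HTTP $http_status: see the general HTTP errors."
  fi
}

# Illustrative body that keeps only the error.details.error_code path.
sample='{"error": {"details": {"error_code": "sandbox_egress_restricted"}}}'
describe_failure 403 "$sample"
```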

## Example

```bash
# Requires USER_ID and ANTHROPIC_API_KEY; -d makes curl send a POST request.
curl "https://api.anthropic.com/v1/organizations/users/$USER_ID" \
    -H 'Content-Type: application/json' \
    -H 'anthropic-version: 2026-10-21' \
    -H "Authorization: Bearer $ANTHROPIC_API_KEY" \
    -d '{
          "role": "user"
        }'
```

### Response (200)

```json
{
  "id": "user_01WxYzAbCdEfGhJkMnPqRsTu",
  "added_at": "2024-10-30T23:58:27.427722Z",
  "email": "user@example.com",
  "name": "Jane Doe",
  "role": "admin",
  "type": "user"
}
```
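
By default, `curl` exits successfully even when the server returns an HTTP error, so a script needs to inspect the status itself. This is a minimal sketch that wraps the example request in a function that succeeds only on a 200 response. The name `update_user_role` is hypothetical, and the sketch assumes the role value needs no JSON escaping, which holds for the accepted values.

```bash
# Hypothetical helper: update a User's role, print the response body,
# and succeed only when the HTTP status is 200.
update_user_role() {
  local user_id="$1" role="$2" reply http_status
  # -w appends the status code on its own final line.
  # Assumption: $role is an accepted value, so it needs no JSON escaping.
  reply=$(curl -sS -w '\n%{http_code}' \
    "https://api.anthropic.com/v1/organizations/users/$user_id" \
    -H 'Content-Type: application/json' \
    -H 'anthropic-version: 2026-10-21' \
    -H "Authorization: Bearer $ANTHROPIC_API_KEY" \
    -d "{\"role\": \"$role\"}") || return 1
  http_status=$(printf '%s\n' "$reply" | tail -n 1)
  printf '%s\n' "$reply" | sed '$d' # Everything except the status line.
  [ "$http_status" = "200" ]
}
```

For example, `update_user_role "$USER_ID" user || echo "update failed" >&2` prints the response body and reports a failure on any other status.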