---
title: Update Workspace
url: https://platform.claude.com/docs/en/api/organization/workspaces/update
---

# Update Workspace

**POST** `/v1/organizations/workspaces/{workspace_id}`

Update a Workspace's settings, such as its name, display color, tags, and data residency configuration.

## Path parameters

- `workspace_id: string`

  ID of the Workspace to update.

## Headers

- `"anthropic-version": optional string`

  The version of the Claude API you want to use.

  Read more about [versioning and our version history](https://platform.claude.com/docs/en/api/versioning?sdk=http).

## Body parameters

- `data_residency: optional DataResidencyUpdateConfig or null`

  Data residency configuration for the Workspace.

  - `allowed_inference_geos: optional array of AllowedInferenceGeo or "unrestricted" or null`

    Permitted inference geo values. Use `"unrestricted"` to allow all geos, or pass a list of specific geos.

    - `Geos = array of AllowedInferenceGeo`

      - `"global"`

      - `"us"`

    - `"unrestricted"`

  - `default_inference_geo: optional "global" or "us" or null`

    Default inference geo applied when requests omit the parameter. Must be a member of `allowed_inference_geos` unless `allowed_inference_geos` is `"unrestricted"`.

    - `"global"`

    - `"us"`

- `display_color: optional string`

  Hex color code representing the Workspace in the Anthropic Console.

  maxLength: 7, pattern: `^#[0-9A-Fa-f]{6}$`

- `external_key_id: optional string`

  ID of the customer-managed encryption key (CMEK) configuration to use for this
  Workspace. Setting this field requires CMEK to be enabled for your
  organization. When set, data stored for this Workspace is encrypted with the
  referenced key. Create key configurations with the External Keys API.

  On Claude Platform on AWS, the value for an AWS KMS key is the key's ARN, and
  your organization's own key must be a single-Region key in the same Region as
  the Workspace. If that key is outside the Workspace's AWS account, it can be
  attached only by updating an active Workspace. On that platform, the key is
  validated against this Workspace when it is attached, so a key-policy problem
  is reported as an error on this request.

  This field is write-once: once a key is attached to a Workspace, it cannot be
  detached or replaced. To rotate key material, rotate the underlying key on
  your cloud KMS; the `external_key_id` stays the same.

- `name: optional string`

  Name of the Workspace.

  minLength: 1, maxLength: 255

- `tags: optional map[string] or null`

  User-defined tags as string key-value pairs. Keys may not begin with `anthropic`.

- `user_profile_id: optional string`

  ID of a user profile to attach to the Workspace. Every inference request through the Workspace must then name this user profile; the API rejects a request that names no user profile or names a different one.

  Once set, this field can't be replaced or removed (sending the same ID again changes nothing), and the user profile can't be deleted until every Workspace that has it is archived.

  This field can't be set on a Workspace whose External Key isn't bound to this user profile. The default Workspace can't have a user profile.
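
The format constraints above can be checked locally before a request is sent. This is a minimal sketch: the function names are hypothetical, and the API's own validation remains authoritative.

```bash
#!/usr/bin/env bash
# Hypothetical pre-flight helpers; they are not part of the API or any SDK.

# display_color: "#" followed by exactly six hex digits.
valid_display_color() {
  local re='^#[0-9A-Fa-f]{6}$'
  [[ $1 =~ $re ]]
}

# name: between 1 and 255 characters.
valid_name() {
  (( ${#1} >= 1 && ${#1} <= 255 ))
}

# Tag keys may not begin with "anthropic".
valid_tag_key() {
  [[ $1 != anthropic* ]]
}

# Usage: valid_default_geo DEFAULT ALLOWED...
# ALLOWED is either the single word "unrestricted" or a list of geos.
valid_default_geo() {
  local default=$1 geo
  shift
  [[ $default == global || $default == us ]] || return 1
  if [[ $# -eq 1 && $1 == unrestricted ]]; then
    return 0
  fi
  for geo in "$@"; do
    if [[ $geo == "$default" ]]; then
      return 0
    fi
  done
  return 1
}

# "global" is not in the allowed list ("us"), so the message is printed.
valid_default_geo global us || echo "default_inference_geo is not in allowed_inference_geos"
```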

## Returns

- `Workspace object`

  - `type: "workspace"`

    Object type.

    For Workspaces, this is always `"workspace"`.

    default: workspace

  - `id: string`

    ID of the Workspace.

  - `archived_at: string or null`

    RFC 3339 datetime string indicating when the Workspace was archived, or `null` if the Workspace is not archived.

    format: date-time

  - `compartment_id: string`

    Identifier for this Workspace's encryption compartment. When you configure an
    AWS KMS customer-managed encryption key (CMEK) that isn't bound to a user
    profile, reference this value in your KMS key-policy condition so the key is
    scoped to this compartment. On GCP and Azure, Anthropic enforces the compartment
    binding automatically; you do not need to reference this value in your key
    configuration.

    See the CMEK integration guide for the required key configuration. Outside
    Claude Platform on AWS, that configuration includes a separate value used
    during key validation. On Claude Platform on AWS, there is no separate
    validation value: your organization's own key is validated against this
    Workspace's `compartment_id` when it is attached. If the key policy uses the
    compartment condition, add this value to the policy before attaching the key.

  - `created_at: string`

    RFC 3339 datetime string indicating when the Workspace was created.

    format: date-time

  - `data_residency: DataResidency`

    Data residency configuration.

    - `allowed_inference_geos: array of AllowedInferenceGeo or "unrestricted"`

      Permitted inference geo values. `"unrestricted"` means all geos are allowed.

      - `Geos = array of AllowedInferenceGeo`

        - `"global"`

        - `"us"`

      - `"unrestricted"`

    - `default_inference_geo: "global" or "us"`

      Default inference geo applied when requests omit the parameter.

      - `"global"`

      - `"us"`

    - `workspace_geo: "us"`

      Geographic region where the Workspace's data is stored. Immutable after creation.

  - `display_color: string`

    Hex color code representing the Workspace in the Anthropic Console.

  - `external_key_id: string or null`

    ID of the customer-managed encryption key (CMEK) configuration to use for this
    Workspace. Setting this field requires CMEK to be enabled for your
    organization. When set, data stored for this Workspace is encrypted with the
    referenced key. Create key configurations with the External Keys API.

    On Claude Platform on AWS, the value for an AWS KMS key is the key's ARN, and
    your organization's own key must be a single-Region key in the same Region as
    the Workspace. If that key is outside the Workspace's AWS account, it can be
    attached only by updating an active Workspace. On that platform, the key is
    validated against this Workspace when it is attached, so a key-policy problem
    is reported as an error on this request.

    This field is write-once: once a key is attached to a Workspace, it cannot be
    detached or replaced. To rotate key material, rotate the underlying key on
    your cloud KMS; the `external_key_id` stays the same.

  - `name: string`

    Name of the Workspace.

  - `tags: map[string]`

    User-defined tags as string key-value pairs. Keys may not begin with `anthropic`.

  - `user_profile_id: string or null`

    ID of the user profile attached to the Workspace, or `null` if it has none. Every inference request through a Workspace that has a user profile must name that profile.
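
The nullable fields show whether a Workspace is active and whether its write-once settings are already in place. A minimal sketch of reading them, with hypothetical helper names and a trimmed sample object; it relies on tag values being strings, so an unquoted `null` can only belong to a top-level field.

```bash
#!/usr/bin/env bash
# Hypothetical helpers for inspecting a Workspace object.

# Usage: field_is_null JSON FIELD
# Succeeds when FIELD appears with an unquoted null value.
field_is_null() {
  local re="\"$2\"[[:space:]]*:[[:space:]]*null"
  [[ $1 =~ $re ]]
}

# Prints "<field>: unset" or "<field>: set" for each nullable field.
describe_workspace() {
  local field
  for field in archived_at external_key_id user_profile_id; do
    if field_is_null "$1" "$field"; then
      echo "$field: unset"
    else
      echo "$field: set"
    fi
  done
}

# Trimmed, illustrative Workspace object.
workspace='{
  "archived_at": null,
  "external_key_id": "ekey_01SDCCSbTxrXDpWc1phhtcfK",
  "user_profile_id": null
}'

describe_workspace "$workspace"
```

A JSON parser is the safer choice for anything beyond a null check.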

## Errors

Any method can also return the general [HTTP errors](https://platform.claude.com/docs/en/api/errors?sdk=http).

Each code below is the value of `error.details.error_code` in the response body.

- `access_transparency_required` (HTTP status 400)

  The request needs Access Transparency, which is off, and the request can't turn it on. The error's `message` says what to do next.

- `baa_confirmation_required` (HTTP status 400)

  The organization has a Business Associate Agreement (BAA), which does not cover Enterprise Frontier Safeguards, so the request changed nothing. Make the change in the Claude Console and confirm that no protected health information (PHI) will be sent to the Workspace.

- `external_key_validation_failed` (HTTP status 400)

  The External Key failed Anthropic's validation, so the request was refused. The error's `message` gives the reason, if there is one.

- `external_key_validation_timed_out` (HTTP status 400)

  Anthropic's validation of the External Key did not finish in time, so the request was refused. Wait a moment, then send the request again.

- `key_profile_mismatch` (HTTP status 400)

  The request would leave the External Key and the Workspace with different user profiles. A key and its Workspace must have the same user profile, or both must have none.

- `storage_profile_mismatch` (HTTP status 400)

  The Workspace's storage and its user profile don't match. The Workspace and its storage must have the same user profile, or both must have none.

- `user_profile_cleared` (HTTP status 400)

  A user profile was removed from the Workspace when that profile was deleted, and a user profile can't be attached to that Workspace again. Create a new Workspace for the user profile.

- `user_profile_not_found` (HTTP status 400)

  The request depends on a user profile that does not exist in the organization or is no longer active. The request either names this user profile by ID, or names a resource, such as an External Key, that is bound to it.

- `workspace_policy_violation` (HTTP status 400)

  The request breaks the organization's Workspace Policy. The error's `message` says which rule it broke; an organization admin can view and change the policy in the Console.

- `sandbox_egress_restricted` (HTTP status 403)

  The request came from a Claude sandbox with restricted network access, which is not allowed to make this request. Send it from outside the sandbox, or from a sandbox with unrestricted network access.

- `external_key_changed` (HTTP status 409)

  The External Key changed while the request was validating it. Send the request again.

- `change_outcome_unknown` (HTTP status 503)

  Some of the request's changes may have been saved and others not. Send the same request again to finish it; changes already saved aren't repeated.
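
Three of these codes call for resending the request as is: `external_key_validation_timed_out`, `external_key_changed`, and `change_outcome_unknown`. A minimal retry sketch, where the function names, the three-attempt limit, and the linear `RETRY_DELAY` backoff are assumptions:

```bash
#!/usr/bin/env bash
# Hypothetical retry wrapper; attempt limit and delay are illustrative.
RETRY_DELAY=${RETRY_DELAY:-2}

# Prints the first "error_code" string value found in the body, if any.
extract_error_code() {
  local re='"error_code"[[:space:]]*:[[:space:]]*"([a-z_]+)"'
  if [[ $1 =~ $re ]]; then
    printf '%s\n' "${BASH_REMATCH[1]}"
  fi
}

# Succeeds for the codes whose remedy is to resend the request.
is_retryable() {
  case $1 in
    external_key_validation_timed_out | external_key_changed | change_outcome_unknown) return 0 ;;
    *) return 1 ;;
  esac
}

# Prints the response body, then the HTTP status on the last line.
send_update() {
  curl -sS -w '\n%{http_code}' \
    "https://api.anthropic.com/v1/organizations/workspaces/$WORKSPACE_ID" \
    -H 'Content-Type: application/json' \
    -H 'anthropic-version: 2026-10-21' \
    -H "Authorization: Bearer $ANTHROPIC_API_KEY" \
    -d "$1"
}

# Sends the same payload up to three times; stops early on other errors.
update_with_retry() {
  local payload=$1 attempt response status body
  for attempt in 1 2 3; do
    response=$(send_update "$payload") || return 1
    status=${response##*$'\n'}
    body=${response%$'\n'*}
    if [[ $status == 200 ]]; then
      printf '%s\n' "$body"
      return 0
    fi
    is_retryable "$(extract_error_code "$body")" || break
    if (( attempt < 3 )); then
      sleep $(( RETRY_DELAY * attempt ))
    fi
  done
  printf '%s\n' "$body" >&2
  return 1
}

# Usage: update_with_retry '{"name": "Workspace Name"}'
```

The payload is resent unchanged because `change_outcome_unknown` asks for the same request, and changes already saved aren't repeated.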

## Example

```bash
# external_key_id and user_profile_id can't be replaced or removed once set.
curl "https://api.anthropic.com/v1/organizations/workspaces/$WORKSPACE_ID" \
    -H 'Content-Type: application/json' \
    -H 'anthropic-version: 2026-10-21' \
    -H "Authorization: Bearer $ANTHROPIC_API_KEY" \
    -d '{
          "display_color": "#6C5BB9",
          "external_key_id": "ekey_01SDCCSbTxrXDpWc1phhtcfK",
          "name": "Workspace Name",
          "tags": {
            "env": "prod",
            "team": "platform"
          },
          "user_profile_id": "uprof_01SDCCSbTxrXDpWc1phhtcfK"
        }'
```

### Response (200)

```json
{
  "id": "wrkspc_01AbCdEfGhJkLmNpQrStUvWx",
  "archived_at": "2024-11-01T23:59:27.427722Z",
  "compartment_id": "f8a7b6c5-4d3e-4f1a-8b9c-0d1e2f3a4b5c",
  "created_at": "2024-10-30T23:58:27.427722Z",
  "data_residency": {
    "allowed_inference_geos": "unrestricted",
    "default_inference_geo": "global",
    "workspace_geo": "us"
  },
  "display_color": "#6C5BB9",
  "external_key_id": "ekey_01SDCCSbTxrXDpWc1phhtcfK",
  "name": "Workspace Name",
  "tags": {
    "env": "prod",
    "team": "platform"
  },
  "type": "workspace",
  "user_profile_id": "uprof_01SDCCSbTxrXDpWc1phhtcfK"
}
```
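
Every body parameter is optional, so a request can carry a single setting. A minimal sketch that restricts inference to the `"us"` geo; the function names are hypothetical.

```bash
#!/usr/bin/env bash
# Hypothetical helpers.

# default_inference_geo must be a member of allowed_inference_geos,
# so both are set to "us" in the same request.
us_only_payload() {
  printf '%s' '{"data_residency": {"allowed_inference_geos": ["us"], "default_inference_geo": "us"}}'
}

# Usage: restrict_to_us WORKSPACE_ID (needs ANTHROPIC_API_KEY in the environment)
restrict_to_us() {
  curl "https://api.anthropic.com/v1/organizations/workspaces/$1" \
    -H 'Content-Type: application/json' \
    -H 'anthropic-version: 2026-10-21' \
    -H "Authorization: Bearer $ANTHROPIC_API_KEY" \
    -d "$(us_only_payload)"
}
```

Sending both fields together keeps `default_inference_geo` inside the new allowed list.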

## Example (Claude Platform on AWS)

```bash
curl "https://aws-external-anthropic.$AWS_REGION.api.aws/v1/organizations/workspaces/$WORKSPACE_ID" \
    -H 'Content-Type: application/json' \
    -H 'anthropic-version: 2026-10-21' \
    --aws-sigv4 "aws:amz:$AWS_REGION:aws-external-anthropic" \
    --user "$AWS_ACCESS_KEY_ID:$AWS_SECRET_ACCESS_KEY" \
    -H "x-amz-security-token: $AWS_SESSION_TOKEN" \
    -H "anthropic-workspace-id: $ANTHROPIC_AWS_WORKSPACE_ID" \
    -d '{
          "display_color": "#6C5BB9",
          "external_key_id": "ekey_01SDCCSbTxrXDpWc1phhtcfK",
          "name": "Workspace Name",
          "tags": {
            "env": "prod",
            "team": "platform"
          },
          "user_profile_id": "uprof_01SDCCSbTxrXDpWc1phhtcfK"
        }'
```
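
On this platform, `external_key_id` for an AWS KMS key is the key's ARN, and your organization's own key must be single-Region and in the Workspace's Region. A minimal sketch that checks both conditions before the write-once attach, assuming `AWS_REGION` is the Workspace's Region; the function names are hypothetical, and the check relies on AWS multi-Region key IDs starting with `mrk-`.

```bash
#!/usr/bin/env bash
# Hypothetical helpers; assumes AWS_REGION is the Workspace's Region.

# Usage: check_key_arn ARN REGION
# Expected shape: arn:<partition>:kms:<region>:<account>:key/<key-id>
check_key_arn() {
  local prefix partition service key_region account resource
  IFS=: read -r prefix partition service key_region account resource <<< "$1"
  [[ $prefix == arn && $service == kms && $resource == key/* ]] || return 1
  [[ $key_region == "$2" ]] || return 1  # Same Region as the Workspace.
  [[ $resource != key/mrk-* ]]           # Reject multi-Region keys.
}

# Usage: attach_kms_key ARN
attach_kms_key() {
  if ! check_key_arn "$1" "$AWS_REGION"; then
    echo "expected a single-Region KMS key ARN in $AWS_REGION" >&2
    return 1
  fi
  curl "https://aws-external-anthropic.$AWS_REGION.api.aws/v1/organizations/workspaces/$WORKSPACE_ID" \
    -H 'Content-Type: application/json' \
    -H 'anthropic-version: 2026-10-21' \
    --aws-sigv4 "aws:amz:$AWS_REGION:aws-external-anthropic" \
    --user "$AWS_ACCESS_KEY_ID:$AWS_SECRET_ACCESS_KEY" \
    -H "x-amz-security-token: $AWS_SESSION_TOKEN" \
    -H "anthropic-workspace-id: $ANTHROPIC_AWS_WORKSPACE_ID" \
    -d "$(printf '{"external_key_id": "%s"}' "$1")"
}
```

The local check covers only the ARN's shape and Region; key-policy problems are still reported as an error on the request.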

## Example (Google Cloud, Anthropic managed)

```bash
curl "https://claude.googleapis.com/v1/projects/$ANTHROPIC_GOOGLE_CLOUD_PROJECT/locations/global/claudeOrganization/invoke/v1/organizations/workspaces/$WORKSPACE_ID" \
    -H 'Content-Type: application/json' \
    -H 'anthropic-version: 2026-10-21' \
    -H "Authorization: Bearer $(gcloud auth application-default print-access-token)" \
    -d '{
          "display_color": "#6C5BB9",
          "external_key_id": "ekey_01SDCCSbTxrXDpWc1phhtcfK",
          "name": "Workspace Name",
          "tags": {
            "env": "prod",
            "team": "platform"
          },
          "user_profile_id": "uprof_01SDCCSbTxrXDpWc1phhtcfK"
        }'
```