---
title: Update Workspace Member
url: https://platform.claude.com/docs/en/api/organization/workspaces/members/update
---

# Update Workspace Member

**POST** `/v1/organizations/workspaces/{workspace_id}/members/{user_id}`

Updates the role that a User holds in a Workspace and returns the updated Workspace Member.

## Path parameters

- `workspace_id: string`

  ID of the Workspace.

- `user_id: string`

  ID of the User.
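
The sketch below shows one way to substitute both path parameters into the endpoint. The function name `member_url` and its empty-value check are hypothetical and not part of the API. It assumes the IDs contain no characters that need URL encoding.

```bash
# Hypothetical helper: prints the endpoint URL for one Workspace Member.
# Assumption: both IDs are URL-safe, so no percent-encoding is applied.
member_url() {
  local workspace_id="${1:-}"
  local user_id="${2:-}"

  # An empty ID would produce a malformed path, so fail early instead.
  if [ -z "$workspace_id" ] || [ -z "$user_id" ]; then
    echo "member_url: workspace_id and user_id are required" >&2
    return 1
  fi

  printf 'https://api.anthropic.com/v1/organizations/workspaces/%s/members/%s\n' \
    "$workspace_id" "$user_id"
}

member_url "wrkspc_01AbCdEfGhJkLmNpQrStUvWx" "user_01WxYzAbCdEfGhJkMnPqRsTu"
```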

## Headers

- `"anthropic-version": optional string`

  The version of the Claude API you want to use.

  For details, see [versioning and version history](https://platform.claude.com/docs/en/api/versioning?sdk=http).

## Body parameters

- `workspace_role: WorkspaceRole`

  New workspace role for the User.

  - `"workspace_admin"`

  - `"workspace_billing"`

  - `"workspace_developer"`

  - `"workspace_restricted_developer"`

  - `"workspace_user"`
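
Because `workspace_role` accepts only the five values above, a script can catch a typo before sending a request. This is a minimal sketch; `role_body` is a hypothetical helper, and it assumes the list of roles stays as documented on this page.

```bash
# Hypothetical helper: prints the JSON request body for a documented role.
# Assumption: the five roles below are the complete set of accepted values.
role_body() {
  case "${1:-}" in
    workspace_admin | workspace_billing | workspace_developer | \
      workspace_restricted_developer | workspace_user)
      # The value matched a fixed list, so it needs no JSON escaping.
      printf '{"workspace_role": "%s"}\n' "$1"
      ;;
    *)
      echo "role_body: unknown role '${1:-}'" >&2
      return 1
      ;;
  esac
}

role_body workspace_developer
# prints {"workspace_role": "workspace_developer"}
```

The output can be passed to `curl` with `-d "$(role_body workspace_developer)"`. The check only catches spelling mistakes; the API still decides whether the change is allowed.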

## Returns

- `WorkspaceMember object`

  - `type: "workspace_member"`

    Object type.

    For Workspace Members, this is always `"workspace_member"`.

    default: `"workspace_member"`

  - `user_id: string`

    ID of the User.

  - `workspace_id: string`

    ID of the Workspace.

  - `workspace_role: WorkspaceRole`

    Role of the Workspace Member.

    - `"workspace_admin"`

    - `"workspace_billing"`

    - `"workspace_developer"`

    - `"workspace_restricted_developer"`

    - `"workspace_user"`

## Errors

In addition to the errors listed below, any method can return the general [HTTP errors](https://platform.claude.com/docs/en/api/errors?sdk=http).

Each code below is the value of `error.details.error_code` in the response body.

- `workspace_member_limit_exceeded` (HTTP status 400)

  The workspace has reached the member limit that Anthropic set for it.

- `sandbox_egress_restricted` (HTTP status 403)

  The request came from a Claude sandbox with restricted network access, and such sandboxes are not allowed to make this request. Send it from outside the sandbox or from a sandbox with unrestricted network access.
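
A caller might branch on `error.details.error_code` to tell these two cases apart from general HTTP errors. In this sketch, `explain_error` and its messages are hypothetical, and the sample body is an assumed, trimmed-down shape that keeps only the documented field path.

```bash
# Hypothetical helper: maps an error response body to a short hint.
# Assumption: "error_code" appears once, on the same line as its value.
explain_error() {
  local code
  # Capture the quoted string that follows the "error_code" key.
  code=$(printf '%s\n' "${1:-}" |
    sed -n 's/.*"error_code"[[:space:]]*:[[:space:]]*"\([^"]*\)".*/\1/p')

  case "$code" in
    workspace_member_limit_exceeded)
      echo "member limit reached"
      ;;
    sandbox_egress_restricted)
      echo "resend from outside the restricted sandbox"
      ;;
    *)
      # No recognized code: treat it as a general HTTP error.
      echo "see general HTTP errors"
      ;;
  esac
}

# Assumed sample body, reduced to the documented field path.
explain_error '{"error": {"details": {"error_code": "sandbox_egress_restricted"}}}'
# prints resend from outside the restricted sandbox
```

The `sed` match avoids extra dependencies but is not a JSON parser. Where `jq` is available, `jq -r '.error.details.error_code'` reads the same field more robustly.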

## Example

```bash
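# Requires WORKSPACE_ID, USER_ID, and ANTHROPIC_API_KEY to be set.
# curl sends a POST request because -d supplies a body.
curl "https://api.anthropic.com/v1/organizations/workspaces/$WORKSPACE_ID/members/$USER_ID" \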
    -H 'Content-Type: application/json' \
    -H 'anthropic-version: 2026-10-21' \
    -H "Authorization: Bearer $ANTHROPIC_API_KEY" \
    -d '{
          "workspace_role": "workspace_admin"
        }'
```

### Response (200)

```json
{
  "type": "workspace_member",
  "user_id": "user_01WxYzAbCdEfGhJkMnPqRsTu",
  "workspace_id": "wrkspc_01AbCdEfGhJkLmNpQrStUvWx",
  "workspace_role": "workspace_admin"
}
```
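
To use the request in a script, it can help to check the HTTP status and read back the role from the response. The function below is one possible wrapper: `update_member_role` is a hypothetical name, it reuses the URL and headers from the example request, and it assumes `ANTHROPIC_API_KEY` is set and the role argument is one of the documented values.

```bash
# Hypothetical wrapper: updates the role and prints the role the API returns.
# Assumption: ANTHROPIC_API_KEY is set and "$3" is a documented role value.
update_member_role() {
  local workspace_id="$1"
  local user_id="$2"
  local role="$3"
  local response http_status body

  # -w appends a newline and the HTTP status code after the response body.
  response=$(curl -sS -w '\n%{http_code}' \
    "https://api.anthropic.com/v1/organizations/workspaces/$workspace_id/members/$user_id" \
    -H 'Content-Type: application/json' \
    -H 'anthropic-version: 2026-10-21' \
    -H "Authorization: Bearer $ANTHROPIC_API_KEY" \
    -d "{\"workspace_role\": \"$role\"}") || return 1

  # The last line is the status code; everything before it is the body.
  http_status=$(printf '%s\n' "$response" | tail -n 1)
  body=$(printf '%s\n' "$response" | sed '$d')

  if [ "$http_status" != "200" ]; then
    printf 'HTTP %s: %s\n' "$http_status" "$body" >&2
    return 1
  fi

  # Print the value of the workspace_role field from the response body.
  printf '%s\n' "$body" |
    sed -n 's/.*"workspace_role"[[:space:]]*:[[:space:]]*"\([^"]*\)".*/\1/p'
}
```

Calling `update_member_role "$WORKSPACE_ID" "$USER_ID" workspace_admin` prints the returned role on success. On any other status it writes the status and body to standard error and returns a nonzero exit code.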