---
title: Users
url: https://platform.claude.com/docs/en/api/organization/users
---

# Users

## List Users

**GET** `/v1/organizations/users`

List the organization's members.

### Query parameters

- `after_id: optional string`

  ID of the object to use as a cursor for pagination. When provided, returns the page of results immediately after this object.

- `before_id: optional string`

  ID of the object to use as a cursor for pagination. When provided, returns the page of results immediately before this object.

- `email: optional string`

  Filter by user email.

  format: email

- `limit: optional number`

  Number of items to return per page.

  Defaults to `20`. Ranges from `1` to `1000`.

  default: 20, minimum: 1, maximum: 1000

- `"roles[]": optional array of string`

  Return only Users whose `role` equals one of the supplied values. Repeat the parameter to supply multiple roles; a User matches if their role equals any of them.

  Accepted values depend on the organization type: Console and API organizations accept `user`, `developer`, `billing`, `admin`, and `claude_code_user`; Claude Enterprise organizations accept `user`, `owner`, `primary_owner`, `membership_admin`, and `managed`.
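
A minimal sketch of a role filter that repeats `roles[]` once per value. The helper name `list_users_by_role` and the page size of `100` are assumptions for illustration; the endpoint and headers match the other examples on this page.

```bash
# Hypothetical helper: list_users_by_role ROLE [ROLE...]
list_users_by_role() {
  # Replace each positional role with a --data-urlencode argument pair.
  # curl does not encode the name part, so roles[] is pre-encoded as roles%5B%5D.
  for role in "$@"; do
    shift
    set -- "$@" --data-urlencode "roles%5B%5D=$role"
  done

  # -G appends the data arguments to the URL as a query string and sends a GET.
  # limit=100 is an assumed page size, not the API default.
  curl -sS -G https://api.anthropic.com/v1/organizations/users \
      -H 'anthropic-version: 2026-10-21' \
      -H "Authorization: Bearer $ANTHROPIC_API_KEY" \
      --data-urlencode 'limit=100' \
      "$@"
}
```

For a Console or API organization, `list_users_by_role admin billing` requests Users whose role is either `admin` or `billing`.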

### Headers

- `"anthropic-version": optional string`

  The version of the Claude API you want to use.

  For details, see [versioning and version history](https://platform.claude.com/docs/en/api/versioning?sdk=http).

### Returns

- `data: array of OrganizationUser`

  - `type: "user"`

    Object type.

    For Users, this is always `"user"`.

    default: user

  - `id: string`

    ID of the User.

  - `added_at: string`

    RFC 3339 datetime string indicating when the User joined the Organization.

    format: date-time

  - `email: string`

    Email of the User.

  - `name: string`

    Name of the User.

  - `role: OrganizationRole`

    Organization role of the User.

    - `"admin"`

    - `"billing"`

    - `"claude_code_user"`

    - `"developer"`

    - `"managed"`

    - `"membership_admin"`

    - `"owner"`

    - `"primary_owner"`

    - `"user"`

- `first_id: string or null`

  First ID in the `data` list. Can be used as the `before_id` for the previous page.

- `has_more: boolean`

  Indicates whether there are more results in the requested page direction.

- `last_id: string or null`

  Last ID in the `data` list. Can be used as the `after_id` for the next page.
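
One way to walk the full member list is to pass each page's `last_id` as the next request's `after_id` until `has_more` is `false`. This is a sketch: the helper name `list_all_user_pages` is hypothetical, and it reads the two cursor fields with `sed` only to avoid extra dependencies (a JSON parser is the sturdier choice).

```bash
# Hypothetical helper: prints each page of the member list as raw JSON.
list_all_user_pages() {
  # The first request has no cursor; 1000 is the maximum page size.
  set -- --data-urlencode 'limit=1000'

  while :; do
    # --fail makes curl exit non-zero on an HTTP error status.
    page=$(curl -sS --fail -G https://api.anthropic.com/v1/organizations/users \
        -H 'anthropic-version: 2026-10-21' \
        -H "Authorization: Bearer $ANTHROPIC_API_KEY" \
        "$@") || return 1
    printf '%s\n' "$page"

    has_more=$(printf '%s\n' "$page" |
        sed -n 's/.*"has_more"[[:space:]]*:[[:space:]]*\([a-z]*\).*/\1/p')
    [ "$has_more" = true ] || break

    # last_id can be null, in which case the pattern matches nothing.
    last_id=$(printf '%s\n' "$page" |
        sed -n 's/.*"last_id"[[:space:]]*:[[:space:]]*"\([^"]*\)".*/\1/p')
    [ -n "$last_id" ] || break

    set -- --data-urlencode 'limit=1000' --data-urlencode "after_id=$last_id"
  done
}
```

Paging backward follows the same pattern with `first_id` passed as `before_id`.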

### Example

```bash
curl https://api.anthropic.com/v1/organizations/users \
    -H 'anthropic-version: 2026-10-21' \
    -H "Authorization: Bearer $ANTHROPIC_API_KEY"
```

#### Response (200)

```json
{
  "data": [
    {
      "id": "user_01WxYzAbCdEfGhJkMnPqRsTu",
      "added_at": "2024-10-30T23:58:27.427722Z",
      "email": "user@example.com",
      "name": "Jane Doe",
      "role": "admin",
      "type": "user"
    }
  ],
  "first_id": "first_id",
  "has_more": true,
  "last_id": "last_id"
}
```

## Get User

**GET** `/v1/organizations/users/{user_id}`

Retrieve a member of the organization by user ID.

### Path parameters

- `user_id: string`

  ID of the User.

### Headers

- `"anthropic-version": optional string`

  The version of the Claude API you want to use.

  For details, see [versioning and version history](https://platform.claude.com/docs/en/api/versioning?sdk=http).

### Returns

- `OrganizationUser object`

  - `type: "user"`

    Object type.

    For Users, this is always `"user"`.

    default: user

  - `id: string`

    ID of the User.

  - `added_at: string`

    RFC 3339 datetime string indicating when the User joined the Organization.

    format: date-time

  - `email: string`

    Email of the User.

  - `name: string`

    Name of the User.

  - `role: OrganizationRole`

    Organization role of the User.

    - `"admin"`

    - `"billing"`

    - `"claude_code_user"`

    - `"developer"`

    - `"managed"`

    - `"membership_admin"`

    - `"owner"`

    - `"primary_owner"`

    - `"user"`

### Example

```bash
curl "https://api.anthropic.com/v1/organizations/users/$USER_ID" \
    -H 'anthropic-version: 2026-10-21' \
    -H "Authorization: Bearer $ANTHROPIC_API_KEY"
```

#### Response (200)

```json
{
  "id": "user_01WxYzAbCdEfGhJkMnPqRsTu",
  "added_at": "2024-10-30T23:58:27.427722Z",
  "email": "user@example.com",
  "name": "Jane Doe",
  "role": "admin",
  "type": "user"
}
```
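
To check a member's current role, for example before changing it, a script can extract the `role` field from this response. A minimal sketch, assuming a hypothetical helper named `get_user_role` and simple `sed` matching in place of a JSON parser:

```bash
# Hypothetical helper: get_user_role USER_ID
get_user_role() {
  # --fail makes curl exit non-zero on an HTTP error status.
  body=$(curl -sS --fail "https://api.anthropic.com/v1/organizations/users/$1" \
      -H 'anthropic-version: 2026-10-21' \
      -H "Authorization: Bearer $ANTHROPIC_API_KEY") || return 1

  # Print the string value of the "role" field.
  printf '%s\n' "$body" |
      sed -n 's/.*"role"[[:space:]]*:[[:space:]]*"\([^"]*\)".*/\1/p'
}
```

Given the sample response for this endpoint, `get_user_role "$USER_ID"` prints `admin`.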

## Update User

**POST** `/v1/organizations/users/{user_id}`

Update a member's organization role.

### Path parameters

- `user_id: string`

  ID of the User.

### Headers

- `"anthropic-version": optional string`

  The version of the Claude API you want to use.

  For details, see [versioning and version history](https://platform.claude.com/docs/en/api/versioning?sdk=http).

### Body parameters

- `role: "billing" or "claude_code_user" or "developer" or 2 more`

  New role for the User.

  The accepted values depend on the organization type. Console and API organizations accept `user`, `developer`, `billing`, and `claude_code_user`; `admin` cannot be assigned through the API. Claude Enterprise organizations accept `user` and `managed`; changing a User's role to `managed` requires the `write:rbac_groups` scope in addition to `write:members`.

  - `"billing"`

  - `"claude_code_user"`

  - `"developer"`

  - `"managed"`

  - `"user"`
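
The per-organization rules for `role` can be sketched as a client-side check to run before sending the request. The helper name `can_assign_role` and the labels `console` (Console and API organizations) and `enterprise` (Claude Enterprise organizations) are assumptions for illustration, not API values.

```bash
# Hypothetical helper: can_assign_role ORG_KIND ROLE
# ORG_KIND is an illustrative label ("console" or "enterprise"), not an API value.
can_assign_role() {
  case "$1:$2" in
    console:user|console:developer|console:billing|console:claude_code_user)
      return 0 ;;
    enterprise:user)
      return 0 ;;
    enterprise:managed)
      # Accepted, but only with the additional scope.
      echo 'note: managed requires write:rbac_groups in addition to write:members' >&2
      return 0 ;;
    *)
      # Everything else, including admin, is not assignable through this endpoint.
      return 1 ;;
  esac
}
```

The check only mirrors the rules listed for `role`; it does not verify which scopes the caller actually holds.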

### Returns

- `OrganizationUser object`

  - `type: "user"`

    Object type.

    For Users, this is always `"user"`.

    default: user

  - `id: string`

    ID of the User.

  - `added_at: string`

    RFC 3339 datetime string indicating when the User joined the Organization.

    format: date-time

  - `email: string`

    Email of the User.

  - `name: string`

    Name of the User.

  - `role: OrganizationRole`

    Organization role of the User.

    - `"admin"`

    - `"billing"`

    - `"claude_code_user"`

    - `"developer"`

    - `"managed"`

    - `"membership_admin"`

    - `"owner"`

    - `"primary_owner"`

    - `"user"`

### Errors

Any method can also return the general [HTTP errors](https://platform.claude.com/docs/en/api/errors?sdk=http).

Each code below is the value of `error.details.error_code` in the response body.

- `sandbox_egress_restricted` (HTTP status 403)

  The request came from a Claude sandbox with restricted network access; such sandboxes are not allowed to make this request. Send it from outside the sandbox, or from a sandbox with unrestricted network access.
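
A sketch of an update call that reports `error.details.error_code` when the request fails. The helper name `update_user_role` is hypothetical, and it assumes that some general HTTP errors carry no `error_code`, so it falls back to a placeholder.

```bash
# Hypothetical helper: update_user_role USER_ID ROLE
update_user_role() {
  # -w appends the HTTP status on its own line after the response body.
  response=$(curl -sS -w '\n%{http_code}' \
      "https://api.anthropic.com/v1/organizations/users/$1" \
      -H 'Content-Type: application/json' \
      -H 'anthropic-version: 2026-10-21' \
      -H "Authorization: Bearer $ANTHROPIC_API_KEY" \
      -d "{\"role\": \"$2\"}") || return 1

  http_status=$(printf '%s\n' "$response" | tail -n 1)
  body=$(printf '%s\n' "$response" | sed '$d')

  if [ "$http_status" = 200 ]; then
    printf '%s\n' "$body"
    return 0
  fi

  # Assumption: error_code may be absent, so "none" is printed instead.
  code=$(printf '%s\n' "$body" |
      sed -n 's/.*"error_code"[[:space:]]*:[[:space:]]*"\([^"]*\)".*/\1/p')
  echo "update failed: HTTP $http_status, error_code ${code:-none}" >&2
  return 1
}
```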

### Example

```bash
curl "https://api.anthropic.com/v1/organizations/users/$USER_ID" \
    -H 'Content-Type: application/json' \
    -H 'anthropic-version: 2026-10-21' \
    -H "Authorization: Bearer $ANTHROPIC_API_KEY" \
    -d '{
          "role": "user"
        }'
```

#### Response (200)

```json
{
  "id": "user_01WxYzAbCdEfGhJkMnPqRsTu",
  "added_at": "2024-10-30T23:58:27.427722Z",
  "email": "user@example.com",
  "name": "Jane Doe",
  "role": "admin",
  "type": "user"
}
```

## Remove User

**DELETE** `/v1/organizations/users/{user_id}`

Remove a member from the organization.

### Path parameters

- `user_id: string`

  ID of the User.

### Headers

- `"anthropic-version": optional string`

  The version of the Claude API you want to use.

  For details, see [versioning and version history](https://platform.claude.com/docs/en/api/versioning?sdk=http).

### Returns

- `type: "user_deleted"`

  Deleted object type.

  For Users, this is always `"user_deleted"`.

  default: user_deleted

- `user_id: string`

  ID of the User.

- `id: string`

  **Deprecated**: Use `user_id` instead; `id` always has the same value.

  ID of the User.

### Errors

Any method can also return the general [HTTP errors](https://platform.claude.com/docs/en/api/errors?sdk=http).

Each code below is the value of `error.details.error_code` in the response body.

- `cannot_remove_last_member` (HTTP status 400)

  The user is the organization's only member. Add another member before removing this one.

- `api_key_requester_unconfirmed` (HTTP status 403)

  The API could not confirm that this request came from your organization, so it refused a change to an API key.

  If you were updating an API key, the key did not change. If you were archiving a service account, it is archived, but some of its API keys are not. If you were removing a user, they are still a member, but they may be signed out and some of their API keys may be turned off.

  It is safe to send the same request again. If the error continues, contact Anthropic support and give them the `request_id` from this response.

- `sandbox_egress_restricted` (HTTP status 403)

  The request came from a Claude sandbox with restricted network access; such sandboxes are not allowed to make this request. Send it from outside the sandbox, or from a sandbox with unrestricted network access.

- `concurrent_membership_change` (HTTP status 409)

  Another change to the organization's members is in progress. Retry the request once it completes.
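
Of these codes, `api_key_requester_unconfirmed` and `concurrent_membership_change` can be retried as-is, while the other two need a change on the caller's side first. A minimal sketch of that split follows; the helper name `remove_user`, the limit of three attempts, and the delays are assumptions, not API guidance.

```bash
# Hypothetical helper: remove_user USER_ID
remove_user() {
  attempt=1
  while :; do
    # -w appends the HTTP status on its own line after the response body.
    response=$(curl -sS -w '\n%{http_code}' -X DELETE \
        "https://api.anthropic.com/v1/organizations/users/$1" \
        -H 'anthropic-version: 2026-10-21' \
        -H "Authorization: Bearer $ANTHROPIC_API_KEY") || return 1
    http_status=$(printf '%s\n' "$response" | tail -n 1)
    body=$(printf '%s\n' "$response" | sed '$d')

    if [ "$http_status" = 200 ]; then
      # Read user_id rather than the deprecated id field.
      printf '%s\n' "$body" |
          sed -n 's/.*"user_id"[[:space:]]*:[[:space:]]*"\([^"]*\)".*/\1/p'
      return 0
    fi

    code=$(printf '%s\n' "$body" |
        sed -n 's/.*"error_code"[[:space:]]*:[[:space:]]*"\([^"]*\)".*/\1/p')
    case "$code" in
      api_key_requester_unconfirmed|concurrent_membership_change)
        # Assumed policy: up to 3 attempts, waiting 2s and then 4s between them.
        if [ "$attempt" -lt 3 ]; then
          sleep $((attempt * 2))
          attempt=$((attempt + 1))
          continue
        fi ;;
    esac

    # Not retryable, or out of attempts: surface the full error body.
    printf 'remove failed: HTTP %s\n%s\n' "$http_status" "$body" >&2
    return 1
  done
}
```

Printing the full error body on failure keeps details such as the `request_id` available if you need to contact support.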

### Example

```bash
curl "https://api.anthropic.com/v1/organizations/users/$USER_ID" \
    -X DELETE \
    -H 'anthropic-version: 2026-10-21' \
    -H "Authorization: Bearer $ANTHROPIC_API_KEY"
```

#### Response (200)

```json
{
  "id": "user_01WxYzAbCdEfGhJkMnPqRsTu",
  "type": "user_deleted",
  "user_id": "user_01WxYzAbCdEfGhJkMnPqRsTu"
}
```

## Domain types

### Cannot Remove Last Member Error Details

- `CannotRemoveLastMemberErrorDetails object`

  - `error_code: "cannot_remove_last_member"`

### Organization User

- `OrganizationUser object`

  - `type: "user"`

    Object type.

    For Users, this is always `"user"`.

    default: user

  - `id: string`

    ID of the User.

  - `added_at: string`

    RFC 3339 datetime string indicating when the User joined the Organization.

    format: date-time

  - `email: string`

    Email of the User.

  - `name: string`

    Name of the User.

  - `role: OrganizationRole`

    Organization role of the User.

    - `"admin"`

    - `"billing"`

    - `"claude_code_user"`

    - `"developer"`

    - `"managed"`

    - `"membership_admin"`

    - `"owner"`

    - `"primary_owner"`

    - `"user"`

### User Remove Response

- `UserRemoveResponse object`

  - `type: "user_deleted"`

    Deleted object type.

    For Users, this is always `"user_deleted"`.

    default: user_deleted

  - `user_id: string`

    ID of the User.

  - `id: string`

    **Deprecated**: Use `user_id` instead; `id` always has the same value.

    ID of the User.

## Errors

### cannot_remove_last_member

HTTP status 400

- `error_code: "cannot_remove_last_member"`

  The user is the organization's only member. Add another member before removing this one.

  - `details: CannotRemoveLastMemberErrorDetails`

    - `error_code: "cannot_remove_last_member"`