---
title: Users
url: https://platform.claude.com/docs/en/api/organization/analytics/users
---

# Users

## List User Activity

**GET** `/v1/organizations/analytics/users`

Get per-user activity for a given day or date range, with cursor-based pagination.

Returns activity metrics for each user in the organization, sorted by email
address by default. Use `group_by[]` for per-RBAC-group aggregates, or `filter[]` to
scope results to specific members, groups, or a chat project. Available
to organizations on a Claude Enterprise plan. Requires an API key with
the `read:analytics` scope.
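
A minimal sketch of a single-day request that can be grouped or scoped, assuming the same headers as the example request on this page. The function name `list_user_activity` is hypothetical, and `ANTHROPIC_API_KEY` is assumed to hold a key with the `read:analytics` scope.

```bash
# Hypothetical helper: fetch one page of activity for one UTC day.
# The first argument is the day; remaining arguments are passed to curl.
list_user_activity() {
  day="$1"
  shift
  # -G moves the --data-urlencode pairs into the query string of a GET request.
  curl -sS -G https://api.anthropic.com/v1/organizations/analytics/users \
    -H 'anthropic-version: 2026-10-21' \
    -H "Authorization: Bearer $ANTHROPIC_API_KEY" \
    --data-urlencode "date=$day" \
    "$@"
}
```

For example, `list_user_activity 2026-03-02 --data-urlencode 'group_by[]=rbac_group_id'` asks for one row per RBAC group, and `list_user_activity 2026-03-02 --data-urlencode "filter[]=user_id:$USER_ID"` (with a hypothetical `USER_ID` variable holding a tagged user id) asks for one member. Passing the bracketed names through `--data-urlencode` keeps curl from reading `[]` in the URL as a globbing pattern.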

### Query parameters

- `date: optional string`

  UTC date in YYYY-MM-DD format. The day to get user activity for; no earlier than 2026-01-01. Data is typically available with a 1-day lag (the lag varies by query; the error for a too-recent date names the latest available day) and may be revised by a few percent over the following days.

  format: date

- `ending_date: optional string`

  UTC date in YYYY-MM-DD format. End of the date range (exclusive); only valid with `starting_date`, and at most 366 days after it. Data is typically available with a 1-day lag (the lag varies by query; the error for a too-recent date names the latest available day), so this can be at most today. Defaults to today when omitted; the default is resolved once, when the first page is served, and reused for the rest of the pagination sequence.

  format: date

- `"filter[]": optional array of string`

  Filters in the form `dimension:value`, e.g. `filter[]=rbac_group_id:{id}`. Repeat the parameter to add filters: values within one dimension are combined with OR, and different dimensions are combined with AND. Supported dimensions on this endpoint: `project_id`, `rbac_group_id`, `user_id`. An unsupported dimension returns 400. At most 100 entries.

  Value forms: `project_id` takes a tagged project id (`claude_proj_...`). `rbac_group_id` takes the tagged id (`rbac_group_...`, as emitted in responses and by the spend-limits API) or a bare group UUID, and matches users who held the group at any point during each covered UTC day (time-of-usage attribution). `user_id` takes a tagged user id (`user_...`), as emitted in responses.

  A `project_id` filter limits each member's row to their claude.ai chat activity in that project and cannot be combined with `group_by[]` or an `rbac_group_id` filter. On project-filtered rows, every count in `chat_cowork_unified_metrics.sessions` is 0, because sessions are not measured per project. On any day a member sent a chat message in Chat and Cowork unified, all of that member's project activity for the day is counted in `chat_cowork_unified_metrics.chat` instead of `chat_metrics`.

  maxItems: 100

- `"group_by[]": optional array of AnalyticsUserGroupBy`

  Dimensions to break results out by (e.g. `group_by[]=rbac_group_id`). Supported on this endpoint: `rbac_group_id`. An unsupported dimension returns 400. At most 100 entries. Ungrouped rows are already per member, so this grouping aggregates them per RBAC group instead. Grouped rows carry the requested dimension values as additional fields and paginate via `next_page` like ungrouped responses. `rbac_group_id` attributes a user to every group they held at any point during each covered UTC day, so grouped rows are not an exclusive partition and can sum to more than the org-level totals.

  maxItems: 100

- `limit: optional number`

  Number of results per page (1-1000, default 100).

  minimum: 1, maximum: 1000

- `order: optional AnalyticsOrder`

  Sort direction: `asc` or `desc`. Applies to `order_by`, or to the endpoint's default sort field when `order_by` is omitted. Defaults to `asc` for the default sort field and to `desc` when `order_by` names a metric (a top-N ranking).

  - `"asc"`

  - `"desc"`

- `order_by: optional string`

  Sort field. Defaults to `email_address`. Supported on this endpoint: `email_address`, `chat_cowork_unified_metrics.chat.message_count`, `chat_cowork_unified_metrics.sessions.action_count`, `chat_cowork_unified_metrics.sessions.artifacts_created_count`, `chat_cowork_unified_metrics.sessions.file_edit_count`, `chat_cowork_unified_metrics.sessions.message_count`, `chat_metrics.distinct_skills_used_count`, `chat_metrics.message_count`, `claude_code_metrics.core_metrics.artifacts_created_count`, `claude_code_metrics.core_metrics.commit_count`, `claude_code_metrics.core_metrics.distinct_session_count`, `claude_code_metrics.core_metrics.lines_of_code.added_count`, `claude_code_metrics.core_metrics.lines_of_code.removed_count`, `claude_code_metrics.core_metrics.pull_request_count`, `cowork_metrics.action_count`, `cowork_metrics.artifacts_created_count`, `cowork_metrics.distinct_connectors_used_count`, `cowork_metrics.distinct_plugins_used_count`, `cowork_metrics.distinct_session_count`, `cowork_metrics.file_edit_count`, `cowork_metrics.message_count`, `design_metrics.distinct_projects_used_count`, `design_metrics.distinct_session_count`, `design_metrics.message_count`, `last_activity_date`, `office_metrics.excel.distinct_session_count`, `office_metrics.excel.message_count`, `office_metrics.outlook.distinct_session_count`, `office_metrics.outlook.message_count`, `office_metrics.powerpoint.distinct_session_count`, `office_metrics.powerpoint.message_count`, `office_metrics.word.distinct_session_count`, `office_metrics.word.message_count`, `web_search_count`. An unsupported value returns 400.

  When the request includes `group_by[]`, sending `order_by=email_address`, or sending `order` without `order_by`, returns 400. `last_activity_date` can be used only with `starting_date`. The `chat_cowork_unified_metrics` values can be used only where Chat and Cowork unified is available. With a `project_id` filter, the only metrics supported are `chat_metrics.message_count`, `chat_cowork_unified_metrics.chat.message_count`, and `last_activity_date`.

- `page: optional string`

  Opaque cursor from a previous response's `next_page` field.

- `starting_date: optional string`

  UTC date in YYYY-MM-DD format. Start of a date range (inclusive); no earlier than 2026-01-01. Use either `date` or `starting_date`, not both. Data is typically available with a 1-day lag (the lag varies by query; the error for a too-recent date names the latest available day) and may be revised by a few percent over the following days.

  Enables rollup mode: one row per entity, aggregated over the whole range. Additive counters are summed across days. A distinct count is never summed where summing could double-count; its range value is recomputed exactly over the window, approximated (typical error under 2%), or null. Creation-event counts are summed per day, and that sum is exact because their per-day values cannot overlap. Each field's own description says which rule applies.

  format: date
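
Several of these parameters constrain each other. The sketch below checks some of those combinations locally before a request is sent. The function `check_params` and its messages are hypothetical, it covers only a subset of the documented rules, and the server remains the authority on what is valid.

```bash
# Hypothetical preflight check. Each argument is one name=value query parameter.
# Prints "ok" and returns 0, or prints the violated rule and returns 1.
check_params() {
  has_date=0 has_start=0 has_end=0 has_group=0
  has_project=0 has_rbac_filter=0 has_order=0 order_by=''
  for param in "$@"; do
    case "$param" in
      date=*) has_date=1 ;;
      starting_date=*) has_start=1 ;;
      ending_date=*) has_end=1 ;;
      'group_by[]='*) has_group=1 ;;
      'filter[]=project_id:'*) has_project=1 ;;
      'filter[]=rbac_group_id:'*) has_rbac_filter=1 ;;
      order=*) has_order=1 ;;
      order_by=*) order_by="${param#order_by=}" ;;
    esac
  done

  if [ "$has_date" = 1 ] && [ "$has_start" = 1 ]; then
    echo 'use date or starting_date, not both'; return 1
  fi
  if [ "$has_end" = 1 ] && [ "$has_start" = 0 ]; then
    echo 'ending_date requires starting_date'; return 1
  fi
  if [ "$order_by" = last_activity_date ] && [ "$has_start" = 0 ]; then
    echo 'last_activity_date requires starting_date'; return 1
  fi
  if [ "$has_project" = 1 ] && [ "$has_group$has_rbac_filter" != 00 ]; then
    echo 'project_id cannot be combined with RBAC grouping or filtering'; return 1
  fi
  if [ "$has_group" = 1 ]; then
    # Grouped requests cannot ask for the email sort, explicitly or via order alone.
    if [ "$order_by" = email_address ] || { [ "$has_order" = 1 ] && [ -z "$order_by" ]; }; then
      echo 'grouped rows cannot be sorted by email_address'; return 1
    fi
  fi
  echo ok
}

check_params starting_date=2026-03-01 order_by=last_activity_date  # prints: ok
```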
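
To see why rows grouped by `rbac_group_id` can sum to more than the org-level total, consider a small local model of the attribution rule. The users, group names, and message counts are made up for illustration and are not API output.

```bash
# Made-up rows: user, an RBAC group they held that day, their messages that day.
# user_a held two groups, so their 10 messages are attributed to both.
rows='user_a eng 10
user_a oncall 10
user_b eng 5
user_c oncall 2'

# One aggregated row per group, modeling group_by[]=rbac_group_id.
grouped=$(printf '%s\n' "$rows" |
  awk '{ total[$2] += $3 } END { for (g in total) print g, total[g] }' | sort)

# Adding the grouped rows counts user_a twice.
grouped_sum=$(printf '%s\n' "$grouped" | awk '{ s += $2 } END { print s }')

# Counting each user once gives the org-level total.
org_total=$(printf '%s\n' "$rows" | awk '!seen[$1]++ { s += $3 } END { print s }')

echo "grouped_sum=$grouped_sum org_total=$org_total"  # prints: grouped_sum=27 org_total=17
```

Totals across groups are therefore better taken from ungrouped rows than from a sum of grouped rows.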

### Headers

- `"anthropic-version": optional string`

  The version of the Claude API you want to use.

  Read more about [versioning and the version history](https://platform.claude.com/docs/en/api/versioning?sdk=http).

### Returns

- `data: array of AnalyticsUserActivity`

  - `chat_metrics: AnalyticsChatMetrics`

    Claude.ai activity metrics for a single user on a given day.

    - `connectors_used_count: number`

      Number of MCP connector invocations.

    - `distinct_artifacts_created_count: number`

      Number of distinct artifacts created. Exact in date-range mode: a creation belongs to exactly one day, so the per-day counts never overlap and their sum over the window is the exact count of distinct creations in it.

    - `distinct_connectors_used_count: number or null`

      Distinct claude.ai connectors this user used. Excludes calls whose connector could not be identified and all calls from organizations with zero data retention. Approximate (typical error <2%) in date-range mode. Null on aggregated rows where a distinct count cannot be computed.

    - `distinct_conversation_count: number or null`

      Number of distinct conversations the user participated in. Approximate (typical error <2%) in date-range mode. Null on aggregated rows where a distinct count cannot be computed.

    - `distinct_files_uploaded_count: number or null`

      Number of distinct files linked to the user. This includes files they upload and images Claude's tools return while it works, but usually not files Claude delivers to them in Chat. An image or PDF uploaded to a chat while code execution and file creation is on often counts as two files. Long text pasted into Chat usually counts as one file. Approximate (typical error <2%) in date-range mode. Null on aggregated rows where a distinct count cannot be computed.

    - `distinct_projects_created_count: number`

      Number of distinct projects created. Exact in date-range mode: a creation belongs to exactly one day, so the per-day counts never overlap and their sum over the window is the exact count of distinct creations in it.

    - `distinct_projects_used_count: number or null`

      Number of distinct projects used. Approximate (typical error <2%) in date-range mode. Null on aggregated rows where a distinct count cannot be computed.

    - `distinct_shared_artifacts_viewed_count: number or null`

      Number of distinct shared artifacts the user viewed. Approximate (typical error <2%) in date-range mode. Null on aggregated rows where a distinct count cannot be computed.

    - `distinct_skills_used_count: number or null`

      Number of distinct skills used. Approximate (typical error <2%) in date-range mode. Null on aggregated rows where a distinct count cannot be computed.

    - `message_count: number`

      Number of messages sent.

    - `shared_conversations_viewed_count: number`

      Number of times the user opened a shared conversation in a project.

    - `thinking_message_count: number`

      Number of messages that used extended thinking.

  - `claude_apps_tagged_request_count: number or null`

    Number of the user's requests to Claude models that ran under a tag, across all products. A request in a project counts if the project has a tag. Any other request counts if its chat or session has a tag. The count for a recent day can still grow. Null if tags aren't available to the organization, the date range is longer than 31 days, rows are grouped, the request filters by `rbac_group_id` or `project_id`, or the counts can't be read.

  - `claude_code_metrics: AnalyticsClaudeCodeMetrics`

    Claude Code activity metrics for a single user on a given day.

    - `core_metrics: AnalyticsCoreCodeMetrics`

      Core Claude Code activity metrics for a single user on a given day.

      - `artifacts_created_count: number`

        Number of artifacts created in Claude Code sessions: an artifact counts once, on the day a session first saves it. Counted from 2026-08-17; 0 on earlier days. Exact in date-range mode: a creation belongs to exactly one day, so the per-day counts never overlap and their sum over the window is the exact count of distinct creations in it.

      - `commit_count: number`

        Number of commits made via Claude Code.

      - `distinct_session_count: number or null`

        Number of distinct Claude Code sessions. On aggregated rows and in date-range mode, this is the sum of the per-day distinct counts. A session almost never crosses a UTC day boundary, so in practice the sum is the true distinct count.

      - `lines_of_code: AnalyticsLinesOfCode`

        Lines of code added and removed via Claude Code.

        - `added_count: number`

          Lines of code added.

        - `removed_count: number`

          Lines of code removed.

      - `pull_request_count: number`

        Number of pull requests created via Claude Code.

    - `tool_actions: AnalyticsToolActions`

      Per-tool accepted/rejected counts for Claude Code file modification tools.

      - `edit_tool: AnalyticsToolActionCounts`

        Accepted/rejected counts for a single Claude Code tool type.

        - `accepted_count: number`

          Number of tool proposals accepted.

        - `rejected_count: number`

          Number of tool proposals rejected.

      - `multi_edit_tool: AnalyticsToolActionCounts`

        Accepted/rejected counts for a single Claude Code tool type.

      - `notebook_edit_tool: AnalyticsToolActionCounts`

        Accepted/rejected counts for a single Claude Code tool type.

      - `write_tool: AnalyticsToolActionCounts`

        Accepted/rejected counts for a single Claude Code tool type.

  - `connector_file_download_count: number or null`

    Number of completed connector file downloads by the user, into any product. File content that a connector takes or returns inside a tool call does not count, which excludes the Google Drive, Gmail, and Microsoft 365 connectors. A transfer on a day when the user had no other activity is not reported. Null if the organization has a customer-managed encryption key, the row is filtered by project, no covered day was measured, or the value cannot be read for the request. Counted from 2026-12-14; a date range that starts earlier covers only the days since then.

  - `connector_file_upload_count: number or null`

    Number of completed connector file uploads by the user, from any product. File content that a connector takes or returns inside a tool call does not count, which excludes the Google Drive, Gmail, and Microsoft 365 connectors. A transfer on a day when the user had no other activity is not reported. Null if the organization has a customer-managed encryption key, the row is filtered by project, no covered day was measured, or the value cannot be read for the request. Counted from 2026-12-14; a date range that starts earlier covers only the days since then.

  - `cowork_metrics: AnalyticsCoworkMetrics`

    Cowork activity metrics for a single user on a given day.

    - `action_count: number`

      Number of tool actions completed in Cowork sessions.

    - `artifacts_created_count: number`

      Number of artifacts created in Cowork sessions: an artifact counts once, on the day a session first saves it. Counted from 2026-08-17; 0 on earlier days. Exact in date-range mode: a creation belongs to exactly one day, so the per-day counts never overlap and their sum over the window is the exact count of distinct creations in it.

    - `connectors_used_count: number`

      Total number of connector invocations in Cowork sessions.

    - `dispatch_turn_count: number`

      Number of Dispatch (background agent) turns completed.

    - `distinct_connectors_used_count: number or null`

      Number of distinct connectors used in Cowork sessions. Approximate (typical error <2%) in date-range mode. Null on aggregated rows where a distinct count cannot be computed.

    - `distinct_plugins_used_count: number or null`

      Number of distinct plugins used in Cowork sessions. Null while Cowork plugin-use metrics are not enabled for this organization. Approximate (typical error <2%) in date-range mode. Null on aggregated rows where a distinct count cannot be computed.

    - `distinct_session_count: number or null`

      Number of distinct Cowork sessions. Approximate (typical error <2%) in date-range mode. Null on aggregated rows where a distinct count cannot be computed.

    - `distinct_skills_used_count: number or null`

      Number of distinct skills used in Cowork sessions. Approximate (typical error <2%) in date-range mode. Null on aggregated rows where a distinct count cannot be computed.

    - `edit_tool_count: number or null`

      Number of successful Edit tool calls in Cowork sessions. Null while the file-edit metrics are not enabled for this organization.

    - `file_edit_count: number or null`

      Number of successful file-edit tool calls (Edit, MultiEdit, Write, NotebookEdit) in Cowork sessions. Null, never 0, while the file-edit metrics are not enabled for this organization.

    - `message_count: number`

      Number of messages sent in Cowork sessions.

    - `multi_edit_tool_count: number or null`

      Number of successful MultiEdit tool calls in Cowork sessions. Null while the file-edit metrics are not enabled for this organization.

    - `notebook_edit_tool_count: number or null`

      Number of successful NotebookEdit tool calls in Cowork sessions. Null while the file-edit metrics are not enabled for this organization.

    - `plugins_used_count: number or null`

      Total number of plugin invocations in Cowork sessions. Null while Cowork plugin-use metrics are not enabled for this organization.

    - `sessions_with_file_edits_count: number or null`

      Number of distinct Cowork sessions with at least one successful file-edit tool call. Null while the file-edit metrics are not enabled for this organization. Approximate (typical error <2%) in date-range mode. Null on aggregated rows where a distinct count cannot be computed.

    - `skills_used_count: number`

      Total number of skill invocations in Cowork sessions.

    - `write_tool_count: number or null`

      Number of successful Write tool calls in Cowork sessions. Null while the file-edit metrics are not enabled for this organization.

  - `design_metrics: AnalyticsDesignMetrics`

    Claude Design activity metrics for a single user on a given day.

    - `distinct_projects_created_count: number`

      Number of distinct Claude Design projects created. Exact in date-range mode: a creation belongs to exactly one day, so the per-day counts never overlap and their sum over the window is the exact count of distinct creations in it.

    - `distinct_projects_used_count: number or null`

      Number of distinct Claude Design projects the user worked in. Approximate (typical error <2%) in date-range mode. Null on aggregated rows where a distinct count cannot be computed.

    - `distinct_session_count: number or null`

      Number of distinct Claude Design sessions. Approximate (typical error <2%) in date-range mode. Null on aggregated rows where a distinct count cannot be computed.

    - `message_count: number`

      Number of messages sent in Claude Design sessions.

  - `distinct_user_count: number or null`

    Number of distinct active users represented by this row. Only set for grouped rollups (`group_by[]`); null for per-user rows. In date-range mode, recomputed as an exact distinct count of the group's active members over the requested window, never a sum of per-day values.

  - `office_metrics: AnalyticsOfficeMetrics`

    Office Agent activity metrics for a single user on a given day, broken out by Office product.

    - `excel: AnalyticsOfficeProductMetrics`

      Office Agent activity metrics for a single user on a given day within one Office product.

      - `connectors_used_count: number`

        Number of MCP connector invocations.

      - `distinct_connectors_used_count: number or null`

        Number of distinct MCP connectors used. Approximate (typical error <2%) in date-range mode. Null on aggregated rows where a distinct count cannot be computed.

      - `distinct_session_count: number or null`

        Number of distinct Office Agent sessions. Approximate (typical error <2%) in date-range mode. Null on aggregated rows where a distinct count cannot be computed.

      - `distinct_skills_used_count: number or null`

        Number of distinct skills used. Approximate (typical error <2%) in date-range mode. Null on aggregated rows where a distinct count cannot be computed.

      - `message_count: number`

        Number of messages sent.

      - `skills_used_count: number`

        Number of skill invocations.

    - `outlook: AnalyticsOfficeProductMetrics`

      Office Agent activity metrics for a single user on a given day within one Office product.

    - `powerpoint: AnalyticsOfficeProductMetrics`

      Office Agent activity metrics for a single user on a given day within one Office product.

    - `word: AnalyticsOfficeProductMetrics`

      Office Agent activity metrics for a single user on a given day within one Office product.

  - `science_metrics: AnalyticsScienceMetrics`

    Claude Science activity metrics for a single user on a given day.

    - `delegation_count: number`

      Number of delegations (handoffs to a specialized agent) in Claude Science sessions.

    - `distinct_session_count: number or null`

      Number of distinct Claude Science sessions. Approximate (typical error <2%) in date-range mode. Null on aggregated rows where a distinct count cannot be computed.

    - `message_count: number`

      Number of messages sent in Claude Science sessions.

    - `remote_compute_job_count: number`

      Number of remote compute jobs launched from Claude Science sessions.

    - `skills_used_count: number`

      Total number of skill invocations in Claude Science sessions.

  - `user: AnalyticsUser or null`

    The user this row describes. Null on rows aggregated across users.

    - `type: "user"`

      Object type. Always `user`.

      default: user

    - `id: string`

      Tagged user identifier (e.g. `user_...`).

    - `email_address: string`

      Email address of the user.

  - `web_search_count: number`

    Number of web searches performed.

  - `chat_cowork_unified_metrics: optional AnalyticsChatCoworkUnifiedMetrics or null`

    Activity recorded while the member had Chat and Cowork unified (Cowork's features inside claude.ai chat) turned on, split into `chat` (chat activity) and `sessions` (Cowork activity). Omitted from the response where Chat and Cowork unified is not available.

    - `chat: AnalyticsChatCoworkUnifiedChatMetrics`

      Chat activity recorded while members had Chat and Cowork unified turned
      on.

      - `connectors_used_count: number`

        Same measure as `chat_metrics.connectors_used_count`, for activity recorded while members had Chat and Cowork unified turned on.

      - `distinct_artifacts_created_count: number`

        Same measure as `chat_metrics.distinct_artifacts_created_count`, for activity recorded while members had Chat and Cowork unified turned on. Exact in date-range mode: a creation belongs to exactly one day, so the per-day counts never overlap and their sum over the window is the exact count of distinct creations in it.

      - `distinct_connectors_used_count: number or null`

        Same measure as `chat_metrics.distinct_connectors_used_count`, for activity recorded while members had Chat and Cowork unified turned on. Approximate (typical error <2%) in date-range mode. Null on aggregated rows where a distinct count cannot be computed.

      - `distinct_conversation_count: number or null`

        Number of distinct chat conversations the user participated in while they had Chat and Cowork unified turned on. A chat can be left out on a day when all its messages count in `sessions.message_count`. Approximate (typical error <2%) in date-range mode. Null on aggregated rows where a distinct count cannot be computed.

      - `distinct_files_uploaded_count: number or null`

        Number of distinct files linked to the user while they had Chat and Cowork unified turned on, such as files they upload and images Claude's tools return while it works. Unlike `chat_metrics.distinct_files_uploaded_count`, it often includes files Claude delivers to them in Chat. Long text pasted into Chat usually counts as one file. Approximate (typical error <2%) in date-range mode. Null on aggregated rows where a distinct count cannot be computed.

      - `distinct_projects_created_count: number`

        Same measure as `chat_metrics.distinct_projects_created_count`, for activity recorded while members had Chat and Cowork unified turned on. Exact in date-range mode: a creation belongs to exactly one day, so the per-day counts never overlap and their sum over the window is the exact count of distinct creations in it.

      - `distinct_projects_used_count: number or null`

        Same measure as `chat_metrics.distinct_projects_used_count`, for activity recorded while members had Chat and Cowork unified turned on. Approximate (typical error <2%) in date-range mode. Null on aggregated rows where a distinct count cannot be computed.

      - `distinct_shared_artifacts_viewed_count: number or null`

        Always null: shared-artifact views are not currently measured.

      - `distinct_skills_used_count: number or null`

        Same measure as `chat_metrics.distinct_skills_used_count`, for activity recorded while members had Chat and Cowork unified turned on. Approximate (typical error <2%) in date-range mode. Null on aggregated rows where a distinct count cannot be computed.

      - `message_count: number`

        Number of chat messages sent while members had Chat and Cowork unified
        turned on. A chat can start counting as a Cowork session, for example when
        Claude runs code or edits a file in it. Later messages in that chat can then
        count in `sessions.message_count` instead of here, so this count is not
        directly comparable with `chat_metrics.message_count`.

      - `shared_conversations_viewed_count: number`

        Same measure as `chat_metrics.shared_conversations_viewed_count`, for activity recorded while members had Chat and Cowork unified turned on.

      - `thinking_message_count: number`

        Number of chat messages that used extended thinking while members had
        Chat and Cowork unified turned on. Excludes messages that count in
        `sessions.message_count`; `sessions` has no thinking count of its own.

    - `sessions: AnalyticsChatCoworkUnifiedSessionsMetrics`

      Cowork session activity recorded while members had Chat and Cowork
      unified turned on.

      - `action_count: number`

        Same measure as `cowork_metrics.action_count`, for activity recorded while members had Chat and Cowork unified turned on.

      - `artifacts_created_count: number`

        Same measure as `cowork_metrics.artifacts_created_count`, for activity recorded while members had Chat and Cowork unified turned on. Exact in date-range mode: a creation belongs to exactly one day, so the per-day counts never overlap and their sum over the window is the exact count of distinct creations in it.

      - `connectors_used_count: number`

        Same measure as `cowork_metrics.connectors_used_count`, for activity recorded while members had Chat and Cowork unified turned on.

      - `dispatch_turn_count: number`

        Same measure as `cowork_metrics.dispatch_turn_count`, for activity recorded while members had Chat and Cowork unified turned on.

      - `distinct_connectors_used_count: number or null`

        Same measure as `cowork_metrics.distinct_connectors_used_count`, for activity recorded while members had Chat and Cowork unified turned on. Approximate (typical error <2%) in date-range mode. Null on aggregated rows where a distinct count cannot be computed.

      - `distinct_plugins_used_count: number or null`

        Same measure as `cowork_metrics.distinct_plugins_used_count`, for activity recorded while members had Chat and Cowork unified turned on. Approximate (typical error <2%) in date-range mode. Null on aggregated rows where a distinct count cannot be computed.

      - `distinct_session_count: number or null`

        Same measure as `cowork_metrics.distinct_session_count`, for activity recorded while members had Chat and Cowork unified turned on. Approximate (typical error <2%) in date-range mode. Null on aggregated rows where a distinct count cannot be computed.

      - `distinct_skills_used_count: number or null`

        Same measure as `cowork_metrics.distinct_skills_used_count`, for activity recorded while members had Chat and Cowork unified turned on. Approximate (typical error <2%) in date-range mode. Null on aggregated rows where a distinct count cannot be computed.

      - `edit_tool_count: number or null`

        Same measure as `cowork_metrics.edit_tool_count`, for activity recorded while members had Chat and Cowork unified turned on.

      - `file_edit_count: number or null`

        Same measure as `cowork_metrics.file_edit_count`, for activity recorded while members had Chat and Cowork unified turned on.

      - `message_count: number`

        Same measure as `cowork_metrics.message_count`, for activity recorded while members had Chat and Cowork unified turned on.

      - `multi_edit_tool_count: number or null`

        Same measure as `cowork_metrics.multi_edit_tool_count`, for activity recorded while members had Chat and Cowork unified turned on. Claude no longer has a multi-edit tool, so expect 0 when not null; each edit is now a separate Edit tool call, counted in `edit_tool_count` and `file_edit_count`.

      - `notebook_edit_tool_count: number or null`

        Same measure as `cowork_metrics.notebook_edit_tool_count`, for activity recorded while members had Chat and Cowork unified turned on.

      - `plugins_used_count: number or null`

        Same measure as `cowork_metrics.plugins_used_count`, for activity recorded while members had Chat and Cowork unified turned on.

      - `sessions_with_file_edits_count: number or null`

        Same measure as `cowork_metrics.sessions_with_file_edits_count`, for activity recorded while members had Chat and Cowork unified turned on. Approximate (typical error <2%) in date-range mode. Null on aggregated rows where a distinct count cannot be computed.

      - `skills_used_count: number`

        Same measure as `cowork_metrics.skills_used_count`, for activity recorded while members had Chat and Cowork unified turned on.

      - `write_tool_count: number or null`

        Same measure as `cowork_metrics.write_tool_count`, for activity recorded while members had Chat and Cowork unified turned on.

  - `claude_tag_metrics: optional AnalyticsClaudeTagMetrics or null`

    Claude Tag activity in Slack by a user who has linked a Claude account. Activity by Slack users who have not linked an account appears only in the `/summaries` Claude Tag counts, so these rows do not add up to those counts. Omitted from the response on deployments that do not offer Claude Tag reporting.

    - `active_day_count: number or null`

      1 on a day the user was active in Claude Tag in Slack, otherwise 0. In date-range mode it is summed over the window, giving the number of active days; on grouped rows it is the total of each member's active days. Null when Claude Tag data cannot be read for the request. Otherwise, 0 on a row filtered by project, and null on any other row when no covered day was measured.

    - `active_message_count: number or null`

      Number of the user's Slack messages that made them active: @-mentions, direct messages, requests in group direct messages, and thread posts Claude answered. Other messages are not counted. Null when Claude Tag data cannot be read for the request. Otherwise, 0 on a row filtered by project, and null on any other row when no covered day was measured.

  - `last_activity_date: optional string or null`

    Most recent UTC day (YYYY-MM-DD) within the requested window on which the user had any counted activity. In single-day mode it equals the requested `date`. In date-range rollup mode it is the latest active day from `starting_date` (inclusive) to `ending_date` (exclusive), and is never earlier than the window start. On filtered requests (`filter[]`), only days matching the filter count: with `filter[]=rbac_group_id:{id}` it is the last day the user was active while a member of that group, consistent with the row's other metrics. On grouped (`group_by[]`) rows it is the latest day any member of the group was active (the requested `date` in single-day mode). Omitted from the response while last-activity reporting is not enabled for this organization.

    format: date

  - `rbac_group_id: optional string or null`

    Tagged RBAC group identifier (`rbac_group_...`), in the same form the spend-limits API uses. Present only when the request groups by `rbac_group_id`.

  - `rbac_group_name: optional string or null`

    Resolved RBAC group display name, returned alongside `rbac_group_id` when name resolution is available. Null if the group has been deleted or its name could not be resolved; `rbac_group_id` remains the stable key.

- `next_page: string or null`

  Opaque cursor for the next page, or null if there are no more results.
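
The date-range rules for `last_activity_date` and `active_day_count` can be sketched locally. This is a minimal illustration of the inclusive start, the exclusive end, and the grouped-row totals, not the server's implementation. The helper functions, member names, and dates are hypothetical, and the same days stand in for both general and Claude Tag activity.

```bash
# Hypothetical helpers that mirror the documented rules; they are not part of the API.
# YYYY-MM-DD strings sort chronologically, so string comparison is enough.

# Succeeds when start <= day < end. Usage: in_window DAY START END
in_window() {
  [[ ! "$1" < "$2" && "$1" < "$3" ]]
}

# Latest day inside the window. Usage: last_activity_date START END DAY...
last_activity_date() {
  local start=$1 end=$2 last="" day
  shift 2
  for day in "$@"; do
    if in_window "$day" "$start" "$end" && [[ "$day" > "$last" ]]; then
      last=$day
    fi
  done
  echo "$last"
}

# Number of listed days inside the window. Usage: active_day_count START END DAY...
active_day_count() {
  local start=$1 end=$2 count=0 day
  shift 2
  for day in "$@"; do
    if in_window "$day" "$start" "$end"; then
      count=$((count + 1))
    fi
  done
  echo "$count"
}

# Hypothetical active days for two members of one group.
alice=(2026-02-27 2026-03-02 2026-03-08)
bob=(2026-03-02 2026-03-05)

last_activity_date 2026-03-01 2026-03-08 "${alice[@]}"              # 2026-03-02
last_activity_date 2026-03-01 2026-03-08 "${alice[@]}" "${bob[@]}"  # 2026-03-05
active_day_count 2026-03-01 2026-03-08 "${alice[@]}" "${bob[@]}"    # 3
```

The grouped count is 3 rather than 2 because both members were active on 2026-03-02 and each member's days are totaled separately.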

### Example

```bash
# ANTHROPIC_API_KEY must be an API key with the read:analytics scope.
curl https://api.anthropic.com/v1/organizations/analytics/users \
    -H 'anthropic-version: 2026-10-21' \
    -H "Authorization: Bearer $ANTHROPIC_API_KEY"
```
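
The request above sends no query parameters. A minimal sketch of date-range requests that group or filter by RBAC group, reusing the same URL and headers: the function names are hypothetical, and `group_by[]=rbac_group_id` is assumed from the `rbac_group_id` field description.

```bash
# Hypothetical wrapper: each argument is a name=value query parameter.
# --get moves the data into the query string; --data-urlencode encodes each value.
analytics_users() {
  local args=() param
  for param in "$@"; do
    args+=(--data-urlencode "$param")
  done
  curl --silent --show-error --fail --get \
      https://api.anthropic.com/v1/organizations/analytics/users \
      -H 'anthropic-version: 2026-10-21' \
      -H "Authorization: Bearer $ANTHROPIC_API_KEY" \
      "${args[@]}"
}

# Per-group aggregates over [START, END). Usage: group_rollup START END
# Assumption: rbac_group_id is the value group_by[] expects.
group_rollup() {
  analytics_users "starting_date=$1" "ending_date=$2" 'group_by[]=rbac_group_id'
}

# Per-user rows scoped to one group. Usage: group_members START END GROUP_ID
group_members() {
  analytics_users "starting_date=$1" "ending_date=$2" "filter[]=rbac_group_id:$3"
}
```

For example, `group_rollup 2026-03-01 2026-03-08` covers March 1 through March 7, because `ending_date` is exclusive.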

#### Response (200)

```json
{
  "data": [
    {
      "chat_metrics": {
        "connectors_used_count": 0,
        "distinct_artifacts_created_count": 0,
        "distinct_connectors_used_count": 0,
        "distinct_conversation_count": 0,
        "distinct_files_uploaded_count": 0,
        "distinct_projects_created_count": 0,
        "distinct_projects_used_count": 0,
        "distinct_shared_artifacts_viewed_count": 0,
        "distinct_skills_used_count": 0,
        "message_count": 0,
        "shared_conversations_viewed_count": 0,
        "thinking_message_count": 0
      },
      "claude_apps_tagged_request_count": 0,
      "claude_code_metrics": {
        "core_metrics": {
          "artifacts_created_count": 0,
          "commit_count": 0,
          "distinct_session_count": 0,
          "lines_of_code": {
            "added_count": 0,
            "removed_count": 0
          },
          "pull_request_count": 0
        },
        "tool_actions": {
          "edit_tool": {
            "accepted_count": 0,
            "rejected_count": 0
          },
          "multi_edit_tool": {
            "accepted_count": 0,
            "rejected_count": 0
          },
          "notebook_edit_tool": {
            "accepted_count": 0,
            "rejected_count": 0
          },
          "write_tool": {
            "accepted_count": 0,
            "rejected_count": 0
          }
        }
      },
      "connector_file_download_count": 0,
      "connector_file_upload_count": 0,
      "cowork_metrics": {
        "action_count": 0,
        "artifacts_created_count": 0,
        "connectors_used_count": 0,
        "dispatch_turn_count": 0,
        "distinct_connectors_used_count": 0,
        "distinct_plugins_used_count": 0,
        "distinct_session_count": 0,
        "distinct_skills_used_count": 0,
        "edit_tool_count": 0,
        "file_edit_count": 0,
        "message_count": 0,
        "multi_edit_tool_count": 0,
        "notebook_edit_tool_count": 0,
        "plugins_used_count": 0,
        "sessions_with_file_edits_count": 0,
        "skills_used_count": 0,
        "write_tool_count": 0
      },
      "design_metrics": {
        "distinct_projects_created_count": 0,
        "distinct_projects_used_count": 0,
        "distinct_session_count": 0,
        "message_count": 0
      },
      "distinct_user_count": 0,
      "office_metrics": {
        "excel": {
          "connectors_used_count": 0,
          "distinct_connectors_used_count": 0,
          "distinct_session_count": 0,
          "distinct_skills_used_count": 0,
          "message_count": 0,
          "skills_used_count": 0
        },
        "outlook": {
          "connectors_used_count": 0,
          "distinct_connectors_used_count": 0,
          "distinct_session_count": 0,
          "distinct_skills_used_count": 0,
          "message_count": 0,
          "skills_used_count": 0
        },
        "powerpoint": {
          "connectors_used_count": 0,
          "distinct_connectors_used_count": 0,
          "distinct_session_count": 0,
          "distinct_skills_used_count": 0,
          "message_count": 0,
          "skills_used_count": 0
        },
        "word": {
          "connectors_used_count": 0,
          "distinct_connectors_used_count": 0,
          "distinct_session_count": 0,
          "distinct_skills_used_count": 0,
          "message_count": 0,
          "skills_used_count": 0
        }
      },
      "science_metrics": {
        "delegation_count": 0,
        "distinct_session_count": 0,
        "message_count": 0,
        "remote_compute_job_count": 0,
        "skills_used_count": 0
      },
      "user": {
        "id": "id",
        "email_address": "email_address",
        "type": "user"
      },
      "web_search_count": 0,
      "chat_cowork_unified_metrics": {
        "chat": {
          "connectors_used_count": 0,
          "distinct_artifacts_created_count": 0,
          "distinct_connectors_used_count": 0,
          "distinct_conversation_count": 0,
          "distinct_files_uploaded_count": 0,
          "distinct_projects_created_count": 0,
          "distinct_projects_used_count": 0,
          "distinct_shared_artifacts_viewed_count": 0,
          "distinct_skills_used_count": 0,
          "message_count": 0,
          "shared_conversations_viewed_count": 0,
          "thinking_message_count": 0
        },
        "sessions": {
          "action_count": 0,
          "artifacts_created_count": 0,
          "connectors_used_count": 0,
          "dispatch_turn_count": 0,
          "distinct_connectors_used_count": 0,
          "distinct_plugins_used_count": 0,
          "distinct_session_count": 0,
          "distinct_skills_used_count": 0,
          "edit_tool_count": 0,
          "file_edit_count": 0,
          "message_count": 0,
          "multi_edit_tool_count": 0,
          "notebook_edit_tool_count": 0,
          "plugins_used_count": 0,
          "sessions_with_file_edits_count": 0,
          "skills_used_count": 0,
          "write_tool_count": 0
        }
      },
      "claude_tag_metrics": {
        "active_day_count": 0,
        "active_message_count": 0
      },
      "last_activity_date": "2019-12-27",
      "rbac_group_id": "rbac_group_id",
      "rbac_group_name": "rbac_group_name"
    }
  ],
  "next_page": "next_page"
}
```
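
A minimal sketch of following `next_page` until it is null. It assumes the cursor is sent back in a query parameter named `page`, that the other parameters are repeated on every request, and that the cursor contains no JSON-escaped characters. The `fetch_all_pages` function is hypothetical.

```bash
# Hypothetical helper: prints every page of results for one UTC day.
# Usage: fetch_all_pages YYYY-MM-DD
fetch_all_pages() {
  local day=$1 cursor="" body
  local -a args
  while :; do
    # Assumption: the date is repeated and the cursor is sent as `page`.
    args=(--data-urlencode "date=$day")
    if [[ -n "$cursor" ]]; then
      args+=(--data-urlencode "page=$cursor")
    fi
    body=$(curl --silent --show-error --fail --get \
        https://api.anthropic.com/v1/organizations/analytics/users \
        -H 'anthropic-version: 2026-10-21' \
        -H "Authorization: Bearer $ANTHROPIC_API_KEY" \
        "${args[@]}") || return 1
    printf '%s\n' "$body"
    # Matches only a quoted next_page value, so null yields an empty cursor.
    # Assumption: the cursor contains no JSON-escaped characters.
    cursor=$(sed -n 's/.*"next_page"[[:space:]]*:[[:space:]]*"\([^"]*\)".*/\1/p' <<<"$body")
    [[ -n "$cursor" ]] || break
  done
}
```

Call it as `fetch_all_pages 2026-03-01`. The cursor is opaque, so the loop passes it back unchanged. The `sed` match keeps the sketch dependency-free; a real JSON parser is sturdier in production.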