---
title: Validate External Key
url: https://platform.claude.com/docs/en/api/organization/external_keys/validate
---

# Validate External Key

**POST** `/v1/organizations/external_keys/{external_key_id}/validate`

Validate an external key configuration against the customer's key management service (KMS).

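Anthropic performs an encrypt/decrypt roundtrip against the configured
KMS key and waits up to 30 seconds for the result. The `status` field in
the response body is `success` if the roundtrip succeeded, or `failure`
with an error message if it failed or timed out. A `failure` result can
arrive with HTTP status 200, so check `status` rather than the HTTP code alone.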
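
Because the server can wait up to 30 seconds, a client timeout shorter than that may cut the call off before a result arrives. The following is a minimal sketch of a caller with a longer timeout. The function name `validate_external_key` is hypothetical, and the 45-second limit is an assumed value (30 seconds plus a margin), not a documented recommendation.

```bash
# Hypothetical helper: POST to the validate endpoint and print the response body.
# Usage: validate_external_key <external_key_id>
validate_external_key() {
  # Assumption: 45 s = the 30 s server-side wait plus a 15 s network margin.
  curl --silent --show-error --max-time 45 \
      -X POST \
      -H 'Content-Length: 0' \
      -H 'anthropic-version: 2026-10-21' \
      -H "Authorization: Bearer $ANTHROPIC_API_KEY" \
      "https://api.anthropic.com/v1/organizations/external_keys/$1/validate"
}
```

Call it as `validate_external_key "$EXTERNAL_KEY_ID"`. If the client-side limit is reached, `curl` exits with code 28, which is distinct from a KMS timeout reported as `failure` in the response body.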

## Path parameters

- `external_key_id: string`

  ID of the External Key.

  maxLength: 2048
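
A script can check the ID against this limit before sending a request. This is a minimal sketch: the function name `is_valid_key_id` is hypothetical, and rejecting an empty ID is an assumption (an empty value would produce a malformed path).

```bash
# Hypothetical helper: succeed only if the ID is non-empty and at most 2048 characters.
is_valid_key_id() {
  # The non-empty check is an assumption; 2048 is the documented maxLength.
  [ -n "$1" ] && [ "${#1}" -le 2048 ]
}
```

For example, `is_valid_key_id "$EXTERNAL_KEY_ID" || exit 1` stops a script early. The check covers length only and does not confirm that the key exists.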

## Headers

- `"anthropic-version": optional string`

  The version of the Claude API you want to use.

  For details and the version history, see [versioning](https://platform.claude.com/docs/en/api/versioning?sdk=http).

## Returns

- `type: "external_key_validation"`

  default: `external_key_validation`

- `error: string or null`

  Error message when `status` is `failure`; `null` otherwise.

- `status: "failure" or "success"`

  `success` means the encrypt/decrypt roundtrip succeeded. `failure` means the roundtrip failed or timed out; see `error` for the reason.

  - `"failure"`

  - `"success"`
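
One way to act on these fields is to map `status` to an exit code and report `error` on failure. This is a minimal sketch: the function name `check_validation`, the messages, and the exit codes are hypothetical. It uses `sed` pattern matching in place of a real JSON parser and assumes the error message contains no escaped quotes.

```bash
# Hypothetical helper: read the response JSON on stdin and set an exit code.
# Exit codes (assumed): 0 = success, 1 = failure, 2 = unrecognized body.
check_validation() {
  # Join the body into one line so sed can match across the original line breaks.
  body=$(tr -d '\n')
  result=$(printf '%s\n' "$body" |
    sed -n 's/.*"status"[[:space:]]*:[[:space:]]*"\([^"]*\)".*/\1/p')

  case $result in
    success)
      echo "KMS roundtrip succeeded"
      ;;
    failure)
      # Assumption: the message has no escaped quotes; otherwise it is truncated.
      message=$(printf '%s\n' "$body" |
        sed -n 's/.*"error"[[:space:]]*:[[:space:]]*"\([^"]*\)".*/\1/p')
      echo "KMS roundtrip failed: $message" >&2
      return 1
      ;;
    *)
      echo "Unrecognized response body" >&2
      return 2
      ;;
  esac
}
```

Pipe the `curl` output into `check_validation`. For production scripts, a JSON parser such as `jq` is more robust than pattern matching.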

## Errors

Any method can also return the general [HTTP errors](https://platform.claude.com/docs/en/api/errors?sdk=http).

Each code below is the value of `error.details.error_code` in the response body.

- `sandbox_egress_restricted` (HTTP status 403)

  The request came from a Claude sandbox with restricted network access, and such sandboxes are not allowed to make this request. Send the request from outside the sandbox, or from a sandbox with unrestricted network access.
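
To tell this error apart from other 403 responses, a script can check both the HTTP status and the error code. This is a minimal sketch: the function name `is_sandbox_restricted` is hypothetical, and it assumes `error_code` appears as a key only under `error.details`, so it matches the key by name instead of walking the JSON path.

```bash
# Hypothetical helper: succeed only for a 403 whose code is sandbox_egress_restricted.
# Usage: is_sandbox_restricted <http_status> <response_body>
is_sandbox_restricted() {
  [ "$1" = "403" ] || return 1
  # Assumption: "error_code" occurs as a key only at error.details.error_code.
  code=$(printf '%s\n' "$2" |
    sed -n 's/.*"error_code"[[:space:]]*:[[:space:]]*"\([^"]*\)".*/\1/p')
  [ "$code" = "sandbox_egress_restricted" ]
}
```

The HTTP status can be captured with `curl -w '%{http_code}'`. Retrying from the same restricted sandbox will not help, so a match is a reason to stop and resend from a different environment.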

## Example

```bash
curl "https://api.anthropic.com/v1/organizations/external_keys/$EXTERNAL_KEY_ID/validate" \
    -X POST \
    -H 'Content-Length: 0' \
    -H 'anthropic-version: 2026-10-21' \
    -H "Authorization: Bearer $ANTHROPIC_API_KEY"
```

### Response (200)

```json
{
  "error": "error",
  "status": "failure",
  "type": "external_key_validation"
}
```

## Example (Google Cloud, Anthropic managed)

```bash
curl "https://claude.googleapis.com/v1/projects/$ANTHROPIC_GOOGLE_CLOUD_PROJECT/locations/global/claudeOrganization/invoke/v1/organizations/external_keys/$EXTERNAL_KEY_ID/validate" \
    -X POST \
    -H 'Content-Length: 0' \
    -H 'anthropic-version: 2026-10-21' \
    -H "Authorization: Bearer $(gcloud auth application-default print-access-token)"
```