---
title: Validate Plugin Marketplace Archive
url: https://platform.claude.com/docs/en/api/organization/plugin_marketplaces/validate_archive
---

# Validate Plugin Marketplace Archive

**POST** `/v1/organizations/plugin_marketplaces/validate_archive`

Check whether a plugin marketplace, uploaded as a `.zip` of the marketplace
directory, would synchronize into claude.ai, without connecting or storing it.

To check a public GitHub repository instead, use Validate Plugin Marketplace Repository.

The report says whether `marketplace.json` is well-formed, which plugins a
synchronization would skip and why, and which plugins have warnings. An archive
that cannot be read as a marketplace does not fail the request: the response is
a report with `valid: false`.

Plugin sources outside the marketplace are fetched anonymously from GitHub, so a
private source is reported as not found or as needing a GitHub sign-in. A source
on any other host is not fetched during validation; the report notes that it
will be checked when the marketplace synchronizes.

Nothing is recorded on the Compliance API activity feed.

For a worked example, see [Validate marketplace content](https://platform.claude.com/docs/en/manage-claude/plugins-api?sdk=http#validate-marketplace-content)
in the Plugins API guide.

**Accepted credentials:** an Admin API key with the `read:plugins` or `write:plugins` scope. The `read:org_audit` and `read:compliance_org_data` scopes do not grant access to this endpoint.

**Rate limit:** 10 requests per minute per organization, shared by both validation endpoints. Each request also counts toward the 300 per minute that Plugins API `GET` requests share.
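When validating several archives in a row, one simple way to stay under the limit is to space the calls evenly. This is a minimal sketch, assuming the script is the only client in the organization calling either validation endpoint. The helper names and the fixed-interval pacing are illustrative and not part of the API.

```bash
# Documented limit, shared by both validation endpoints.
VALIDATE_LIMIT_PER_MINUTE=10

# Hypothetical helper: whole seconds to wait between calls, rounded up.
min_interval_seconds() {
  echo $(( (60 + $1 - 1) / $1 ))
}

# Hypothetical helper: run a command once per archive, sleeping between runs.
# Assumption: no other client is using the organization's limit.
# Usage: run_paced SECONDS COMMAND ARCHIVE...
run_paced() {
  interval=$1
  cmd=$2
  shift 2
  first=1
  for archive in "$@"; do
    [ "$first" -eq 1 ] || sleep "$interval"
    first=0
    "$cmd" "$archive"
  done
}

min_interval_seconds "$VALIDATE_LIMIT_PER_MINUTE"  # prints 6
```

If other jobs also validate marketplaces, pass a smaller per-minute figure so that their combined rate stays within 10.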

The `anthropic-beta: ce-plugins-2026-09-01` header is accepted but not required. A request without it must send `anthropic-version`. The Plugins API is available to Claude Enterprise organizations only. It is not available to Claude Platform (Claude Console) organizations, or to organizations with HIPAA readiness enabled.
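The header rule can be sketched as a small wrapper that always sends `anthropic-version`. The function name is hypothetical, and the URL, version value and authorization header are copied from the Example section.

```bash
# Version value copied from the Example section.
VERSION_HEADER='anthropic-version: 2026-10-21'

# Hypothetical wrapper. Usage: validate_archive ARCHIVE
# Always sends anthropic-version.
# ANTHROPIC_API_KEY is assumed to hold an Admin API key with a plugins scope.
validate_archive() {
  # -F sends a multipart file part, and @ makes curl include the filename.
  curl -sS https://api.anthropic.com/v1/organizations/plugin_marketplaces/validate_archive \
    -H "$VERSION_HEADER" \
    -H "Authorization: Bearer $ANTHROPIC_API_KEY" \
    -F "archive=@$1"
}
```

Call it as `validate_archive marketplace.zip`. The filename `marketplace.zip` is a placeholder.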

## Headers

- `"anthropic-version": optional string`

  The version of the Claude API you want to use. Required when the request omits the `anthropic-beta: ce-plugins-2026-09-01` header.

  Read more about [versioning and our version history](https://platform.claude.com/docs/en/api/versioning?sdk=http).

## Body parameters (form-data)

- `archive: file`

  A `.zip` of the marketplace directory, sent as a file part with a filename. Its contents may sit at the archive root or be wrapped in one folder, as a Git host's download produces. The archive must be DEFLATE- or STORE-compressed and at most 32 MB. A part sent without a filename, a second archive part, or any other form field returns a 400; a larger archive returns a 413.

  format: binary
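One possible way to produce a conforming archive and catch an oversized one before uploading is sketched here. It assumes the marketplace directory is the root of a Git checkout and reads 32 MB conservatively as 32,000,000 bytes, since the limit does not say which unit applies. Both helper names are hypothetical.

```bash
# Assumption: 32 MB taken as decimal megabytes, the stricter reading.
MAX_ARCHIVE_BYTES=32000000

# Hypothetical helper. Usage: build_archive REPO_DIR OUTPUT_ZIP
# Zips the files committed at HEAD, with the contents at the archive root.
build_archive() {
  git -C "$1" archive --format=zip HEAD > "$2"
}

# Hypothetical helper: succeed only if the file fits within the limit.
check_archive_size() {
  size=$(( $(wc -c < "$1") ))
  if [ "$size" -gt "$MAX_ARCHIVE_BYTES" ]; then
    echo "$1 is $size bytes; the limit is $MAX_ARCHIVE_BYTES" >&2
    return 1
  fi
}
```

`git archive` leaves out uncommitted changes and stores the commit ID as the ZIP comment, so an archive built this way may come back with `commit_sha` set.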

## Returns

- `PluginMarketplaceValidationReport object`

  The outcome of validating plugin marketplace content: a report, not a
  stored object, so nothing in it can be retrieved afterwards.

  - `type: "plugin_marketplace_validation_report"`

    Always `plugin_marketplace_validation_report`.

    default: plugin_marketplace_validation_report

  - `commit_sha: string or null`

    The full SHA of the commit that was validated. For a repository, the commit that was read. For an uploaded archive, the commit recorded in the archive's comment (as a Git host's download writes it; not verified), or null if the comment records none.

  - `manifest_error: string or null`

    Set when nothing could be validated: the repository or archive could not be read, or marketplace.json is missing, malformed or over a limit. Null otherwise.

  - `manifest_error_code: string or null`

    A stable identifier for `manifest_error`; null when `manifest_error` is null. For these codes, try the same request again later: `marketplace_host_rate_limited`, `marketplace_host_server_error`, `marketplace_host_timeout`, `marketplace_host_unreachable`, `marketplace_repo_access_denied`, `marketplace_validate_deadline_exceeded`, `marketplace_validate_network_error`. `marketplace_validate_deadline_exceeded` can recur when plugin sources outside the marketplace are too many or too large. Any other code usually means something to fix, which `manifest_error` describes. More codes may be added.

  - `plugin_errors: array of PluginMarketplaceValidationPluginErrorObject`

    One entry per plugin a synchronization would skip entirely, identified by the plugin's name in marketplace.json.

    - `error: string`

      Why the plugin would be skipped by a synchronization.

    - `error_code: string`

      A stable identifier for the reason; branch on this value rather than on `error`. For these codes, try the same request again later: `marketplace_host_rate_limited`, `marketplace_host_server_error`, `marketplace_host_timeout`, `marketplace_host_unreachable`, `marketplace_repo_access_denied`, `marketplace_sync_transient_fetch_budget_exhausted`. Any other code usually means something to fix, which `error` describes. More codes may be added.

    - `name: string`

      The plugin's name, as its entry in marketplace.json declares it.

  - `plugin_warnings: array of PluginMarketplaceValidationPluginWarnings`

    One entry per plugin that has warnings, identified by the plugin's name in marketplace.json.

    - `name: string`

      The plugin's name, as its entry in marketplace.json declares it.

    - `warnings: array of PluginMarketplaceValidationPluginWarning`

      The plugin's warnings.

      - `error_code: string`

        A stable identifier for the kind of warning. `message` says what to do, if anything. More codes may be added.

      - `message: string`

        What the warning is about, such as what would be left out and why.

  - `ref: string or null`

    For a repository, the branch that was read by name: the one requested, or else the branch a synchronization of this repository is set to read. Null in three cases: no branch is named or set, so the repository's default branch was read; the request was by commit SHA; or an archive was uploaded.

  - `total_plugin_count: number`

    How many plugins marketplace.json declares; 0 when it could not be read.

  - `valid: boolean`

    True when marketplace.json is well-formed and no plugin would be skipped; warnings never make it false.
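The retry guidance for `manifest_error_code` and `error_code` can be sketched as a decision over `valid` and the reported codes. The codes come from the two lists above. Merging those lists, the helper names and the `ok`/`retry`/`fix` labels are assumptions made for illustration.

```bash
# Hypothetical helper: succeed for codes documented as "try again later".
# Assumption: the manifest-level and plugin-level lists can share one check.
is_retryable() {
  case "$1" in
    marketplace_host_rate_limited | \
    marketplace_host_server_error | \
    marketplace_host_timeout | \
    marketplace_host_unreachable | \
    marketplace_repo_access_denied | \
    marketplace_validate_deadline_exceeded | \
    marketplace_validate_network_error | \
    marketplace_sync_transient_fetch_budget_exhausted) return 0 ;;
    *) return 1 ;;  # includes codes added later
  esac
}

# Hypothetical helper. Usage: next_step VALID [CODE...]
# Pass manifest_error_code (if set) and each plugin_errors[].error_code.
# Warning codes are left out because they never make valid false.
next_step() {
  valid=$1
  shift
  if [ "$valid" = true ]; then echo ok; return 0; fi
  if [ "$#" -eq 0 ]; then echo fix; return 0; fi
  for code in "$@"; do
    if ! is_retryable "$code"; then echo fix; return 0; fi
  done
  echo retry
}

next_step false marketplace_host_timeout                 # prints retry
next_step false marketplace_sync_plugin_missing_manifest # prints fix
```

Treating an unrecognized code as something to fix avoids retrying forever when new codes appear. Capping the number of retries is also sensible, since `marketplace_validate_deadline_exceeded` can recur.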

## Errors

Any method can also return the general [HTTP errors](https://platform.claude.com/docs/en/api/errors?sdk=http).

Each code below is the value of `error.details.error_code` in the response body.

- `unsupported_charset` (HTTP status 400)

  The request's `Content-Type` header names a charset other than UTF-8, ISO-8859-1 or US-ASCII. Send the request with no charset, or with one of these.

- `sandbox_egress_restricted` (HTTP status 403)

  The request came from a Claude sandbox with restricted network access, which is not allowed to make this request. Send it from outside the sandbox, or from a sandbox with unrestricted network access.
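A client can tell these failures apart by pairing the HTTP status with `error.details.error_code`. This is a minimal sketch that also covers the 400 and 413 cases described under the `archive` parameter. The function name and message wording are illustrative.

```bash
# Hypothetical helper. Usage: explain_error HTTP_STATUS [ERROR_CODE]
# ERROR_CODE is error.details.error_code, or empty when the body has none.
explain_error() {
  case "$1:${2:-}" in
    400:unsupported_charset)
      echo "drop the charset, or use UTF-8, ISO-8859-1 or US-ASCII" ;;
    403:sandbox_egress_restricted)
      echo "send from outside the sandbox, or from an unrestricted one" ;;
    400:*)
      # A part without a filename, a second archive part, or any other form field is a 400.
      echo "send one archive part with a filename and no other fields" ;;
    413:*)
      echo "reduce the archive to 32 MB or less" ;;
    *)
      echo "see the general HTTP errors" ;;
  esac
}

explain_error 413  # prints: reduce the archive to 32 MB or less
```

With curl, `-o body.json -w '%{http_code}'` separates the status from the body, and `jq -r '.error.details.error_code // empty' body.json` extracts the code.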

## Example

```bash
# ANTHROPIC_API_KEY must be an Admin API key with read:plugins or write:plugins.
curl https://api.anthropic.com/v1/organizations/plugin_marketplaces/validate_archive \
    -H 'Content-Type: multipart/form-data' \
    -H 'anthropic-version: 2026-10-21' \
    -H "Authorization: Bearer $ANTHROPIC_API_KEY" \
    -F 'archive=@/path/to/archive'
```

### Response (200)

```json
{
  "commit_sha": "9fceb02d0ae598e95dc970b74767f19372d61af8",
  "manifest_error": "manifest_error",
  "manifest_error_code": "marketplace_sync_manifest_not_found",
  "plugin_errors": [
    {
      "error": "error",
      "error_code": "marketplace_sync_plugin_missing_manifest",
      "name": "name"
    }
  ],
  "plugin_warnings": [
    {
      "name": "name",
      "warnings": [
        {
          "error_code": "marketplace_sync_zipball_symlink_dangling",
          "message": "message"
        }
      ]
    }
  ],
  "ref": "main",
  "total_plugin_count": 0,
  "type": "plugin_marketplace_validation_report",
  "valid": false
}
```
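A 200 response means only that a report was produced, so the body still has to be read. This sketch flattens a report into one line per finding, assuming `jq` is installed. The function name and output format are hypothetical.

```bash
# Hypothetical helper: read a report on stdin and print one line per finding.
# Assumes jq is available.
summarize_report() {
  jq -r '
    "valid: \(.valid), plugins declared: \(.total_plugin_count)",
    (select(.manifest_error != null)
      | "manifest: \(.manifest_error_code): \(.manifest_error)"),
    (.plugin_errors[] | "skipped: \(.name): \(.error_code)"),
    (.plugin_warnings[] | .name as $plugin
      | .warnings[] | "warning: \($plugin): \(.error_code)")
  '
}
```

To fail a CI step on an invalid marketplace, save the response body to a file such as `report.json` and run `jq -e '.valid' report.json`, which exits with status 1 when `valid` is false.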