---
title: Validate Plugin Marketplace Repository
url: https://platform.claude.com/docs/en/api/organization/plugin_marketplaces/validate_repository
---

# Validate Plugin Marketplace Repository

**POST** `/v1/organizations/plugin_marketplaces/validate_repository`

Check whether a plugin marketplace held in a public GitHub repository would
synchronize into claude.ai, without connecting or storing it.

To check a `.zip` of the marketplace directory instead, use Validate Plugin Marketplace Archive.

The report says whether `marketplace.json` is well-formed, which plugins a
synchronization would skip and why, and which plugins have warnings. If the
repository is missing or private, or the requested branch or commit does not
exist, the request is not refused: the response is a report with `valid: false`.

Plugin sources outside the marketplace are fetched anonymously from GitHub, so a
private source is reported as not found or as needing a GitHub sign-in. A source
on any other host is not fetched during validation; the report notes that it
will be checked when the marketplace actually synchronizes.

Nothing is recorded on the Compliance API activity feed.

For a worked example, see [Validate marketplace content](https://platform.claude.com/docs/en/manage-claude/plugins-api?sdk=http#validate-marketplace-content)
in the Plugins API guide.

**Accepted credentials:** an Admin API key with the `read:plugins` or `write:plugins` scope. The `read:org_audit` and `read:compliance_org_data` scopes do not grant access to this endpoint.

**Rate limit:** 10 requests per minute per organization, shared by both validation endpoints (repository and archive). Each request also counts toward the limit of 300 requests per minute that Plugins API `GET` requests share.
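
When validating several repositories in a batch, one simple way to stay under the 10-per-minute limit is to space requests evenly. The following is a minimal sketch, assuming that evenly spaced requests stay within the limit (this page does not say how the one-minute window is measured). `pace_interval` and `run_paced` are hypothetical helper names.

```bash
# Limit stated on this page: 10 validation requests per 60 seconds per organization.
VALIDATE_LIMIT=10
WINDOW_SECONDS=60

# Hypothetical helper: seconds each caller waits between requests when
# $1 callers in the same organization share the limit equally.
pace_interval() {
  echo $(( WINDOW_SECONDS * $1 / VALIDATE_LIMIT ))
}

# Hypothetical helper: run command $2 once per remaining argument,
# sleeping between calls (but not before the first one).
# Assumption: even spacing is enough to stay under the limit.
run_paced() {
  callers=$1
  cmd=$2
  shift 2
  first=1
  for url in "$@"; do
    [ "$first" -eq 1 ] || sleep "$(pace_interval "$callers")"
    first=0
    "$cmd" "$url"
  done
}

pace_interval 1  # prints 6
```

Because the limit is per organization, two jobs running at the same time would each need to wait 12 seconds rather than 6.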

The `anthropic-beta: ce-plugins-2026-09-01` header is accepted but not required. A request that omits it must send the `anthropic-version` header.

The Plugins API is available to Claude Enterprise organizations only. It is not available to Claude Platform (Claude Console) organizations, or to organizations with HIPAA readiness enabled.
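
The header rule amounts to sending at least one of the two headers. A minimal sketch, assuming a request that carries the beta header may leave out `anthropic-version`; `version_header` is a hypothetical helper name.

```bash
# Hypothetical helper: print one header line suitable for curl's -H option.
# With an argument, send that API version; without one, fall back to the
# beta header (assumption: the beta header alone is sufficient).
version_header() {
  if [ -n "${1:-}" ]; then
    printf 'anthropic-version: %s\n' "$1"
  else
    printf 'anthropic-beta: ce-plugins-2026-09-01\n'
  fi
}

version_header 2026-10-21  # prints anthropic-version: 2026-10-21
version_header             # prints anthropic-beta: ce-plugins-2026-09-01
```

The output can be passed to curl as `-H "$(version_header 2026-10-21)"`.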

## Headers

- `"anthropic-version": optional string`

  The version of the Claude API you want to use. Required when the request does not send the `anthropic-beta: ce-plugins-2026-09-01` header.

  Read more about [versioning and our version history](https://platform.claude.com/docs/en/api/versioning?sdk=http).

## Body parameters

- `repository_url: string`

  The `https://` URL of a public repository on github.com that holds the marketplace. The request fails with a 400 if the URL:

  - is longer than 2,048 characters
  - uses any other host or scheme
  - specifies a port other than 443 or 80
  - contains credentials
  - does not name exactly `owner/repo` (a trailing `.git` or `/` is accepted)

  A private or missing repository is reported in the response, not refused.

  minLength: 1

- `ref: optional string or null`

  The branch whose tip to validate, or the full 40-character SHA of the commit to validate. When omitted, validation reads the branch a synchronization would read (usually the repository's default branch); if that is not the default branch, the report's `ref` says which branch was read. The request fails with a 400 if the value:

  - is an empty string
  - is longer than 255 characters
  - contains `..`
  - contains a character other than ASCII letters, digits, `.`, `_`, `-`, `+`, and `/`

  Any other value that is not a 40-character SHA is read as a branch name. If the repository has no such branch, the response is a report with `valid: false`, not a 400.

  minLength: 1
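
The 400 rules for both parameters can be checked locally before spending a rate-limited request. This is a minimal sketch of those rules, not the server's validation logic. `check_repository_url` and `classify_ref` are hypothetical helper names.

```bash
# Hypothetical helper: succeed if $1 looks like an accepted repository_url.
check_repository_url() {
  url=$1
  [ "${#url}" -le 2048 ] || return 1
  # https scheme, github.com host, optional port 443 or 80, no credentials,
  # exactly owner/repo with an optional trailing slash (".git" is matched as
  # part of repo).
  printf '%s\n' "$url" |
    grep -Eq '^https://github\.com(:(443|80))?/[^/]+/[^/]+/?$'
}

# Hypothetical helper: print how $1 would be treated: invalid, sha, or branch.
classify_ref() {
  ref=$1
  if [ -z "$ref" ] || [ "${#ref}" -gt 255 ]; then
    echo invalid
    return
  fi
  # Reject ".." and any character outside the allowed set.
  case $ref in
    *..* | *[!A-Za-z0-9._+/-]*)
      echo invalid
      return
      ;;
  esac
  # Only exactly 40 hex digits count as a SHA.
  case $ref in
    *[!0-9a-fA-F]*) echo branch ;;
    *) if [ "${#ref}" -eq 40 ]; then echo sha; else echo branch; fi ;;
  esac
}

classify_ref main     # prints branch
classify_ref 9fceb02  # prints branch
```

An abbreviated SHA such as `9fceb02` is read as a branch name, so unless a branch has that name it yields a report with `valid: false` rather than a 400.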

## Returns

- `PluginMarketplaceValidationReport object`

  The outcome of validating plugin marketplace content. The report is not
  stored, so nothing in it can be retrieved afterwards.

  - `type: "plugin_marketplace_validation_report"`

    Always `plugin_marketplace_validation_report`.

    default: plugin_marketplace_validation_report

  - `commit_sha: string or null`

    The full SHA of the commit that was validated. For a repository, this is the commit that was read. For an uploaded archive, it is the commit recorded in the archive's comment (as a Git host's download writes it; not verified). Null otherwise.

  - `manifest_error: string or null`

    Set when nothing could be validated: the repository or archive could not be read, or `marketplace.json` is missing, malformed, or over a limit. Null otherwise.

  - `manifest_error_code: string or null`

    A stable identifier for `manifest_error`; null when `manifest_error` is null. For these codes, try the same request again later: `marketplace_host_rate_limited`, `marketplace_host_server_error`, `marketplace_host_timeout`, `marketplace_host_unreachable`, `marketplace_repo_access_denied`, `marketplace_validate_deadline_exceeded`, `marketplace_validate_network_error`. Note that `marketplace_validate_deadline_exceeded` can recur when plugin sources outside the marketplace are too many or too large. Any other code usually means there is something to fix, which `manifest_error` describes. More codes may be added.

  - `plugin_errors: array of PluginMarketplaceValidationPluginErrorObject`

    One entry per plugin a synchronization would skip entirely, identified by the plugin's name in `marketplace.json`.

    - `error: string`

      Why a synchronization would skip the plugin.

    - `error_code: string`

      A stable identifier for the reason; branch on this value rather than on `error`. For these codes, try the same request again later: `marketplace_host_rate_limited`, `marketplace_host_server_error`, `marketplace_host_timeout`, `marketplace_host_unreachable`, `marketplace_repo_access_denied`, `marketplace_sync_transient_fetch_budget_exhausted`. Any other code usually means there is something to fix, which `error` describes. More codes may be added.

    - `name: string`

      The plugin's name, as its entry in `marketplace.json` declares it.

  - `plugin_warnings: array of PluginMarketplaceValidationPluginWarnings`

    One entry per plugin that has warnings, identified by the plugin's name in `marketplace.json`.

    - `name: string`

      The plugin's name, as its entry in `marketplace.json` declares it.

    - `warnings: array of PluginMarketplaceValidationPluginWarning`

      The plugin's warnings.

      - `error_code: string`

        A stable identifier for the kind of warning. `message` says what to do, if anything. More codes may be added.

      - `message: string`

        What the warning is about, such as what would be left out and why.

  - `ref: string or null`

    For a repository, the branch that was read by name: the one requested, or else the branch a synchronization of this repository is set to read. Null in three cases: no branch is named or set and the repository's default branch was read, the request named a commit SHA, or the content was an uploaded archive.

  - `total_plugin_count: number`

    How many plugins `marketplace.json` declares; 0 when it could not be read.

  - `valid: boolean`

    True when `marketplace.json` is well-formed and no plugin would be skipped. Warnings never make it false.
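
The retry lists for `manifest_error_code` and for a plugin's `error_code` share five codes and differ in the rest. A minimal sketch of branching on them, assuming that any unlisted or newly added code should be treated as something to fix; `next_action` and its `manifest`/`plugin` scope argument are hypothetical.

```bash
# Hypothetical helper: print "retry" or "fix" for a report error code.
# $1 is "manifest" (manifest_error_code) or "plugin" (plugin_errors[].error_code).
# $2 is the code itself.
next_action() {
  case $1:$2 in
    # Retryable in both fields.
    *:marketplace_host_rate_limited | \
    *:marketplace_host_server_error | \
    *:marketplace_host_timeout | \
    *:marketplace_host_unreachable | \
    *:marketplace_repo_access_denied)
      echo retry ;;
    # Retryable codes listed only for manifest_error_code.
    manifest:marketplace_validate_deadline_exceeded | \
    manifest:marketplace_validate_network_error)
      echo retry ;;
    # Retryable code listed only for plugin errors.
    plugin:marketplace_sync_transient_fetch_budget_exhausted)
      echo retry ;;
    # Assumption: unknown or future codes are treated as something to fix.
    *)
      echo fix ;;
  esac
}

next_action manifest marketplace_host_timeout                # prints retry
next_action plugin marketplace_sync_plugin_missing_manifest  # prints fix
```

A retry loop built on this should cap its attempts, since `marketplace_validate_deadline_exceeded` can recur for the same content.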

## Errors

Like any method, this one can also return the general [HTTP errors](https://platform.claude.com/docs/en/api/errors?sdk=http).

Each code below is the value of `error.details.error_code` in the response body.

- `sandbox_egress_restricted` (HTTP status 403)

  The request came from a Claude sandbox with restricted network access, which is not allowed to make this request. Send it from outside the sandbox, or from a sandbox with unrestricted network access.
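
A refused request and a failed validation need different handling: only a 200 carries a report, even when that report has `valid: false`. A minimal sketch of telling the cases apart; `describe_response` and its messages are hypothetical, and it assumes the caller has already extracted the HTTP status and `error.details.error_code`.

```bash
# Hypothetical helper: describe what to do with a response.
# $1 is the HTTP status; $2 is error.details.error_code (may be empty or absent).
describe_response() {
  case $1:${2:-} in
    200:*) echo "read the report" ;;
    400:*) echo "fix the request" ;;
    403:sandbox_egress_restricted) echo "send from outside the restricted sandbox" ;;
    *) echo "see the general HTTP errors" ;;
  esac
}

describe_response 403 sandbox_egress_restricted  # prints send from outside the restricted sandbox
```

If `jq` is available and the body was saved to a file such as `body.json` (a hypothetical name), `jq -r '.error.details.error_code // empty' body.json` extracts the second argument.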

## Example

```bash
curl https://api.anthropic.com/v1/organizations/plugin_marketplaces/validate_repository \
    -H 'Content-Type: application/json' \
    -H 'anthropic-version: 2026-10-21' \
    -H "Authorization: Bearer $ANTHROPIC_API_KEY" \
    -d '{
          "repository_url": "https://github.com/example-org/example-marketplace",
          "ref": "main"
        }'
```
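
The same request can be wrapped so that `ref` is optional, which covers validating a branch, a pinned commit, or the branch a synchronization would read. A minimal sketch, assuming both values contain no characters that need JSON escaping; `build_body` and `validate_repo` are hypothetical helper names.

```bash
# Hypothetical helper: print the JSON body, leaving out "ref" when $2 is empty
# (an empty string would be a 400).
# Assumption: neither value contains a quote or backslash.
build_body() {
  if [ -n "${2:-}" ]; then
    printf '{"repository_url": "%s", "ref": "%s"}' "$1" "$2"
  else
    printf '{"repository_url": "%s"}' "$1"
  fi
}

# Hypothetical helper: send the validation request and print the response body.
validate_repo() {
  curl -sS https://api.anthropic.com/v1/organizations/plugin_marketplaces/validate_repository \
      -H 'Content-Type: application/json' \
      -H 'anthropic-version: 2026-10-21' \
      -H "Authorization: Bearer $ANTHROPIC_API_KEY" \
      -d "$(build_body "$1" "${2:-}")"
}
```

Passing a full 40-character SHA as the second argument validates exactly that commit, and the report's `ref` is then null.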

### Response (200)

```json
{
  "commit_sha": "9fceb02d0ae598e95dc970b74767f19372d61af8",
  "manifest_error": "manifest_error",
  "manifest_error_code": "marketplace_sync_manifest_not_found",
  "plugin_errors": [
    {
      "error": "error",
      "error_code": "marketplace_sync_plugin_missing_manifest",
      "name": "name"
    }
  ],
  "plugin_warnings": [
    {
      "name": "name",
      "warnings": [
        {
          "error_code": "marketplace_sync_zipball_symlink_dangling",
          "message": "message"
        }
      ]
    }
  ],
  "ref": "main",
  "total_plugin_count": 0,
  "type": "plugin_marketplace_validation_report",
  "valid": false
}
```
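
One way to turn a report into readable lines, for example in a CI log, is sketched here. It assumes `jq` is installed; `summarize_report` and its output format are hypothetical.

```bash
# Hypothetical helper (assumes jq): read a report on stdin and summarize it.
# If manifest_error is set, nothing could be validated, so print only its code.
# Otherwise print one line per skipped plugin, one per warning, then the verdict.
summarize_report() {
  jq -r '
    if .manifest_error != null then
      "unreadable: \(.manifest_error_code)"
    else
      (.plugin_errors[] | "skipped: \(.name) (\(.error_code))"),
      (.plugin_warnings[] | .name as $n | .warnings[] | "warning: \($n) (\(.error_code))"),
      "valid: \(.valid)"
    end'
}
```

To fail a job on an invalid marketplace, `jq -e '.valid'` exits with a nonzero status when `valid` is false. Warnings alone do not trigger it.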