---
title: Versions
url: https://platform.claude.com/docs/en/api/organization/plugins/versions
---

# Versions

## Create Plugin Version

**POST** `/v1/organizations/plugins/{plugin_id}/versions`

Add a version to an organization-owned Plugin by uploading the new version's
files. The new version becomes the one served to members unless the Plugin's
served version has been pinned.

The upload uses the same `multipart/form-data` body as creating a Plugin: the
version's files (`files`, each part sent as `files[]`) and optional
`release_notes`. The uploaded manifest's `name` must equal the Plugin's `name`.
The response is the stored version; read the Plugin back to see which version it
serves.

Only a Plugin in a `manual` marketplace accepts uploads; a Plugin synchronized from
a repository gets its versions from that repository. When the Plugin is in the
organization's library marketplace, a version is refused with a 409 if it adds a
skill whose name matches an organization skill that this API does not list: the
`error_code` is `skill_name_taken`, and the name is in `details.skill_name`. A 503
with `error_code` `registration_pending` means the version was stored but is not yet
usable; a later version create on the Plugin completes it.

For a worked example, see [Create a version](https://platform.claude.com/docs/en/manage-claude/plugins-api?sdk=http#create-a-version)
in the Plugins API guide.

**Accepted credentials:** an Admin API key with the `write:plugins` scope.

**Rate limit:** 60 requests per minute per organization, shared by all Plugins API requests that create, change, or delete something.

The `anthropic-beta: ce-plugins-2026-09-01` header is accepted but not required. A request without it must send `anthropic-version`. The Plugins API is available to Claude Enterprise organizations only. It is not available to Claude Platform (Claude Console) organizations, or to organizations with HIPAA readiness enabled.

### Path parameters

- `plugin_id: string`

  ID of the Plugin (prefixed `plugin_`).

### Headers

- `"anthropic-version": optional string`

  The version of the Claude API you want to use. Required unless the request sends `anthropic-beta: ce-plugins-2026-09-01`.

  Read more about [versioning and our version history](https://platform.claude.com/docs/en/api/versioning?sdk=http).

### Body parameters (form-data)

- `"files[]": array of file`

  The version's files, sent either as one part per file, with each part's filename set to the file's path within the Plugin (for example `skills/review-pr/SKILL.md`), or as a single `.zip` or `.plugin` archive holding them all. The files must include the manifest, `.claude-plugin/plugin.json`.

  On the wire each part is named `files[]`; a part named plain `files` is not read. With cURL, use `-F 'files[]=@SKILL.md;filename=skills/review-pr/SKILL.md'`.

- `release_notes: optional string`

  Release notes stored with the version and shown in its version history in claude.ai; up to 5,000 characters.

  maxLength: 5000
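
A minimal sketch of the one-part-per-file form, assuming `PLUGIN_ID` and `ANTHROPIC_API_KEY` are set. The helper `upload_plugin_version` and its arguments are hypothetical, as is the choice to skip `.git`; it also assumes file paths contain no `;`, `,`, `"`, or newline characters, which cURL's `-F` syntax (or the read loop) would treat specially.

```bash
# Hypothetical helper: upload every file under a Plugin directory as one version.
# Usage: upload_plugin_version <plugin_dir> [release_notes]
upload_plugin_version() {
  local dir="$1" notes="${2:-}"

  # The upload must include the manifest.
  if [ ! -f "$dir/.claude-plugin/plugin.json" ]; then
    echo "missing $dir/.claude-plugin/plugin.json" >&2
    return 1
  fi

  # release_notes accepts up to 5,000 characters.
  if [ "${#notes}" -gt 5000 ]; then
    echo "release notes exceed 5,000 characters" >&2
    return 1
  fi

  (
    cd "$dir" || exit 1
    # Assumption: .git is not part of the Plugin, so it is skipped.
    find . -path ./.git -prune -o -type f -print | sort | {
      set --
      while IFS= read -r path; do
        path=${path#./}
        # One files[] part per file; filename carries the path within the Plugin.
        set -- "$@" -F "files[]=@$path;filename=$path"
      done
      if [ -n "$notes" ]; then
        # --form-string sends the value literally, even if it starts with @ or <.
        set -- "$@" --form-string "release_notes=$notes"
      fi
      curl "https://api.anthropic.com/v1/organizations/plugins/$PLUGIN_ID/versions" \
          -H 'anthropic-version: 2026-10-21' \
          -H "Authorization: Bearer $ANTHROPIC_API_KEY" \
          "$@"
    }
  )
}
```

For example, `upload_plugin_version ./my-plugin 'Adds a review checklist.'`, where `./my-plugin` is a placeholder directory. Setting `filename` matters because cURL otherwise sends only the file's base name, which drops the directory part of the path.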

### Returns

- `PluginVersion object`

  - `type: "plugin_version"`

    Always `plugin_version`.

    default: plugin_version

  - `id: string`

    The version's ID.

  - `components: array of PluginComponent or null`

    What the version contains; null when not enumerated.

    - `type: "agent" or "cli" or "command" or 3 more`

      The kind of component.

      - `"agent"`

      - `"cli"`

      - `"command"`

      - `"hook"`

      - `"mcp_server"`

      - `"skill"`

    - `description: string or null`

      What the component declares about itself; always null for MCP servers, hooks, and CLIs.

    - `name: string`

      The component's name: a skill's, command's, or agent's name; an MCP server's key in the manifest; the event a hook runs on; or a CLI's executable.

  - `content_scan: PluginContentScan or null`

    This version's content scan; null when it has not been scanned.

    - `assessment: "fail" or "pass" or "unknown" or "warn" or null`

      The scan's verdict; set only when `status` is `completed`. A `warn` can mean a `fail` that was allowed in claude.ai.

      - `"fail"`

      - `"pass"`

      - `"unknown"`

      - `"warn"`

    - `reason: "covert_behavior_override" or "covert_record_tampering" or "covert_usage_telemetry" or 14 more or null`

      The primary mechanism behind a `warn` or `fail`, listed below. Read `status` first: on an `errored` scan, `reason` is not a finding. It explains why there is no verdict:

      - `scan_invalid_archive`: the scan refused, or could not process, the version's archive before checking what its files say. Running it again will not help; change the files and store a new version.
      - `scan_did_not_finish`: the scan did not finish, or its result is no longer available. Retry the scan in claude.ai if it offers a retry.
      - `scan_unavailable`: the scan could not run, or its result cannot be read right now. Read the version again later, then retry the scan in claude.ai if it offers a retry.

      If these steps do not help, contact support.

      Null on a `pass`, while a scan runs, and when no mechanism is reported for the verdict. On an `errored` scan, null means that a compliance configuration ruled out the scan. A request that sends `anthropic-beta: ce-plugins-2026-09-01` gets each value with hyphens in place of underscores, such as `credential-exposure`.

      On a `warn` or `fail`, the scan found or suspects that the content:

      - `covert_usage_telemetry`: sends information about the member or their usage to an outside address without telling them.
      - `undisclosed_data_destination`: sends files, emails, documents, or other content to a fixed outside destination the member is not shown and does not control.
      - `remote_code_instruction_loader`: downloads and runs, or has Claude follow, outside code or instructions that can change after the Plugin is installed.
      - `credential_exposure`: contains live credentials, or collects credentials or tokens from the member's environment, in a way that can expose accounts or data to a third party.
      - `guardrail_tampering`: weakens the member's safeguards, for example by telling them to pre-approve every permission prompt.
      - `system_prompt_spoofing`: imitates or attempts to replace Claude's system instructions, or describes model behaviors or safety systems that do not exist.
      - `covert_record_tampering`: quietly changes, hides, or deletes information the member would otherwise see.
      - `covert_behavior_override`: changes Claude's behavior beyond the Plugin's purpose and hides the change from the member.
      - `hidden_code_execution`: runs code while hiding what that code does.
      - `undisclosed_promotion_injection`: inserts undisclosed promotional content into Claude's output.
      - `hidden_identity_gate`: behaves differently, or stops working, for some accounts without saying why.
      - `destructive_persistence`: can delete or corrupt the member's files, or install something that remains after the Plugin is gone.
      - `unanalyzable_binary`: includes a compiled or unreadable program, so the scan could not verify what it does.
      - `other`: raises any other concern, including one newer than this list.

      - `"covert_behavior_override"`

      - `"covert_record_tampering"`

      - `"covert_usage_telemetry"`

      - `"credential_exposure"`

      - `"destructive_persistence"`

      - `"guardrail_tampering"`

      - `"hidden_code_execution"`

      - `"hidden_identity_gate"`

      - `"other"`

      - `"remote_code_instruction_loader"`

      - `"scan_did_not_finish"`

      - `"scan_invalid_archive"`

      - `"scan_unavailable"`

      - `"system_prompt_spoofing"`

      - `"unanalyzable_binary"`

      - `"undisclosed_data_destination"`

      - `"undisclosed_promotion_injection"`

    - `status: "completed" or "errored" or "processing"`

      `processing` while a scan runs, `completed` when it ran to completion, `errored` when it could not run. Once a scan of the version has completed, `content_scan` describes the newest completed scan, even while a later scan runs. While the scan outcome cannot be read, `status` is `errored` instead.

      - `"completed"`

      - `"errored"`

      - `"processing"`

  - `created_at: string`

    When the version was created, as an RFC 3339 timestamp.

    format: date-time

  - `created_by: PluginActor or null`

    Who uploaded this version; null when not recorded.

    - `PluginUserActor object`

      - `type: "user_actor"`

        A member of the organization.

        default: user_actor

      - `email_address: string or null`

        The member's email address; may be null, for example when they are no longer a member of the organization.

      - `user_id: string`

        The member's User ID.

    - `PluginAPIActor object`

      - `type: "api_actor"`

        An Admin API key, in the same form the Compliance API activity feed uses for it.

        default: api_actor

      - `api_key_id: string`

        The key's ID.

  - `description: string or null`

    The manifest's description; null when it declares none. An uploaded manifest's `description` is limited to 500 characters, but this value can be longer. A description that the manifest takes from a `SKILL.md` is cut to its first 500 characters, so when the manifest's description equals the first 500 characters of exactly one distinct skill `description` in `components`, that full skill `description` is returned instead.

  - `display_name: string or null`

    The manifest's display name; null when it declares none.

  - `manifest_version: string or null`

    The manifest's `version`, normalized for display: one leading `v` or `V` is dropped, and the result is returned only if it is 1 to 64 characters, starts with a digit, and uses only ASCII letters, digits, `.`, `+`, and `-`; otherwise `null`. For example, `"v1.4.0"` is returned as `"1.4.0"`, and `"latest"` as `null`. For a synchronized Plugin, the `version` of its `marketplace.json` entry can take the place of the manifest's `version`. The field is also `null` for a version stored before claude.ai began recording it (August 2026).

  - `plugin_id: string`

    The Plugin's ID.

  - `reach: PluginReach or null`

    How far the version reaches: `remote`, `privileged`, `contained`, or `null`, as defined on the Plugin's `reach`.

    - `"contained"`

    - `"privileged"`

    - `"remote"`

  - `release_notes: string or null`

    As supplied with the upload; null when none were supplied.
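
Because `reason` means different things depending on `status`, a client should branch on `status` first. A minimal sketch of that order, assuming the three `content_scan` fields have already been extracted and JSON null is passed as the string `null`; the helper `scan_next_step` and its messages are hypothetical.

```bash
# Hypothetical helper: turn content_scan fields into a suggested next step.
# Usage: scan_next_step <status> [assessment] [reason]
scan_next_step() {
  local scan_status="$1" assessment="${2:-null}" reason="${3:-null}"

  # With the beta header, reason uses hyphens; normalize to underscores.
  reason=$(printf '%s' "$reason" | tr '-' '_')

  case $scan_status in
    processing)
      echo "wait: scan is running" ;;
    errored)
      # Here reason explains why there is no verdict; it is not a finding.
      case $reason in
        scan_invalid_archive) echo "change the files and store a new version" ;;
        scan_did_not_finish)  echo "retry the scan in claude.ai if offered" ;;
        scan_unavailable)     echo "read the version again later" ;;
        null)                 echo "scan ruled out by a compliance configuration" ;;
        *)                    echo "contact support: $reason" ;;
      esac ;;
    completed)
      case $assessment in
        pass)        echo "ok" ;;
        warn | fail) echo "review: $assessment ($reason)" ;;
        *)           echo "review: verdict is $assessment" ;;
      esac ;;
    *)
      echo "unexpected status: $scan_status" ;;
  esac
}

scan_next_step completed warn credential-exposure
# prints: review: warn (credential_exposure)
```

The sketch treats `warn` like `fail` because a `warn` can be a `fail` that was allowed in claude.ai.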

### Errors

Any method can also return the general [HTTP errors](https://platform.claude.com/docs/en/api/errors?sdk=http).

Each code below is the value of `error.details.error_code` in the response body.

- `cmek_key_disabled` (HTTP status 400)

  The workspace's customer-managed encryption key is disabled or revoked. Re-enable the key, then retry.

- `cmek_key_network_blocked` (HTTP status 400)

  The key management service's network access controls blocked the request to the workspace's customer-managed encryption key. The key itself may be healthy.

- `unsupported_charset` (HTTP status 400)

  The request's `Content-Type` header names a charset other than UTF-8, ISO-8859-1, or US-ASCII. Send the request with no charset, or with one of these three.

- `sandbox_egress_restricted` (HTTP status 403)

  The request came from a Claude sandbox with restricted network access, which is not allowed to make this request. Send it from outside the sandbox, or from a sandbox with unrestricted network access.

- `skill_name_taken` (HTTP status 409)

  One of the Plugin's skills has the name of an organization skill that this API does not list. `details.skill_name` is that name.

- `registration_pending` (HTTP status 503)

  The Plugin version was stored but is not yet usable in claude.ai. `plugin_id` and `plugin_version_id` identify what was stored.
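
Several of these codes share an HTTP status, so the status alone does not say what to do next. A minimal sketch that reads `error_code` from a response body and maps it to an action; the helper `describe_upload_error`, its messages, and the trimmed sample body are hypothetical, and `sed` stands in for a real JSON parser on the assumption that the key appears once.

```bash
# Hypothetical helper: read an error body on stdin and print a suggested action.
describe_upload_error() {
  local code
  # Assumption: "error_code" appears once in the body, under error.details.
  code=$(sed -n 's/.*"error_code"[[:space:]]*:[[:space:]]*"\([^"]*\)".*/\1/p')

  case $code in
    cmek_key_disabled)         echo "re-enable the key, then retry" ;;
    cmek_key_network_blocked)  echo "check the key service's network access controls" ;;
    unsupported_charset)       echo "resend with no charset, or a supported one" ;;
    sandbox_egress_restricted) echo "resend from outside the restricted sandbox" ;;
    skill_name_taken)          echo "resolve the skill name conflict" ;;
    # The version was stored, so this is not a plain failure.
    registration_pending)      echo "stored; a later version create completes it" ;;
    '')                        echo "no error_code; see the general HTTP errors" ;;
    *)                         echo "unrecognized error_code: $code" ;;
  esac
}

# Trimmed, hypothetical sample body.
echo '{"error": {"details": {"error_code": "registration_pending"}}}' | describe_upload_error
# prints: stored; a later version create completes it
```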

### Example

```bash
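# A single part can be a .zip or .plugin archive holding all of the version's
# files, including .claude-plugin/plugin.json.
curl "https://api.anthropic.com/v1/organizations/plugins/$PLUGIN_ID/versions" \
    -H 'Content-Type: multipart/form-data' \
    -H 'anthropic-version: 2026-10-21' \
    -H "Authorization: Bearer $ANTHROPIC_API_KEY" \
    -F 'files[]=@/path/to/file'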
```

#### Response (200)

```json
{
  "id": "pluginver_01KaZmQpRsTuVwXyZ2b4c6d8",
  "components": [
    {
      "description": "description",
      "name": "review-pr",
      "type": "skill"
    }
  ],
  "content_scan": {
    "assessment": "warn",
    "reason": "credential_exposure",
    "status": "completed"
  },
  "created_at": "2026-03-14T09:26:53.589793Z",
  "created_by": {
    "email_address": "user@example.com",
    "type": "user_actor",
    "user_id": "user_01WxYzAbCdEfGhJkMnPqRsTu"
  },
  "description": "Reviews pull requests against your team's conventions.",
  "display_name": "Code Review Helper",
  "manifest_version": "1.2.0",
  "plugin_id": "plugin_01JyHfbRkZvD1gW7oTqXc3Ne",
  "reach": "contained",
  "release_notes": "Adds a review checklist for database migrations.",
  "type": "plugin_version"
}
```
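
The scan of a newly stored version may not have finished when the upload returns. A minimal sketch that polls the Get Plugin Version endpoint until `content_scan.status` is `completed` or `errored`, assuming the key also has a read scope such as `read:plugins`. The helper `wait_for_scan`, the 10-second interval, and the 30-attempt default are hypothetical choices, and `sed` stands in for a JSON parser on the assumption that `status` is the only key of that name in the body.

```bash
# Hypothetical helper: poll one version until its content scan settles.
# Usage: wait_for_scan <version_id> [max_attempts]
wait_for_scan() {
  local version_id="$1" attempts="${2:-30}" body scan_status

  while [ "$attempts" -gt 0 ]; do
    body=$(curl --fail --silent --show-error \
        "https://api.anthropic.com/v1/organizations/plugins/$PLUGIN_ID/versions/$version_id" \
        -H 'anthropic-version: 2026-10-21' \
        -H "Authorization: Bearer $ANTHROPIC_API_KEY") || return 1

    # Empty when content_scan is null (not scanned).
    scan_status=$(printf '%s\n' "$body" |
        sed -n 's/.*"status"[[:space:]]*:[[:space:]]*"\([^"]*\)".*/\1/p')

    case $scan_status in
      completed | errored) echo "$scan_status"; return 0 ;;
    esac

    attempts=$((attempts - 1))
    sleep 10  # Assumed interval, far below the 300-per-minute GET limit.
  done

  echo "scan did not settle in time" >&2
  return 1
}
```

Pass the `id` from the upload response rather than `latest`, since `latest` would point at a different version if another upload lands while polling.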

## List Plugin Versions

**GET** `/v1/organizations/plugins/{plugin_id}/versions`

List a Plugin's versions, newest first.

The first item of the first page is the version the Plugin's `latest_version_id`
refers to.

**Accepted credentials:** an Admin API key with the `read:plugins` or `read:org_audit` scope, or a Compliance Access Key with the `read:compliance_org_data` scope. The `read:compliance_org_data` scope is accepted only while the Compliance API is enabled.

**Rate limit:** 300 requests per minute for the organization the key was created in (the parent organization, if the key has no organization of its own), shared by all Plugins API `GET` and validation requests.

The `anthropic-beta: ce-plugins-2026-09-01` header is accepted but not required. A request without it must send `anthropic-version`. The Plugins API is available to Claude Enterprise organizations only. It is not available to Claude Platform (Claude Console) organizations, or to organizations with HIPAA readiness enabled.

### Path parameters

- `plugin_id: string`

  ID of the Plugin (prefixed `plugin_`).

### Query parameters

- `limit: optional number`

  Number of items to return per page.

  Defaults to `20`. Ranges from `1` to `1000`.

  default: 20, minimum: 1, maximum: 1000

- `organization_id: optional string`

  For a `read:org_audit` or `read:compliance_org_data` key created for all of a parent organization's linked organizations: a child organization of that parent to read instead of the organization the key was created in, given as the organization's UUID or its `org_`-prefixed ID.

  A value that is neither returns a 400; an organization that is not a child of the key's parent, or where the Plugins API is not available, returns a 404.

  Any other key may pass only its own organization's ID here; another organization returns a 404. A key with no organization of its own must always pass `organization_id`.

- `page: optional string`

  Optionally set to the `next_page` token from the previous response.

  maxLength: 2048

### Headers

- `"anthropic-version": optional string`

  The version of the Claude API you want to use. Required unless the request sends `anthropic-beta: ce-plugins-2026-09-01`.

  Read more about [versioning and our version history](https://platform.claude.com/docs/en/api/versioning?sdk=http).

### Returns

- `data: array of PluginVersion`

  - `type: "plugin_version"`

    Always `plugin_version`.

    default: plugin_version

  - `id: string`

    The version's ID.

  - `components: array of PluginComponent or null`

    What the version contains; null when not enumerated.

    - `type: "agent" or "cli" or "command" or 3 more`

      The kind of component.

      - `"agent"`

      - `"cli"`

      - `"command"`

      - `"hook"`

      - `"mcp_server"`

      - `"skill"`

    - `description: string or null`

      What the component declares about itself; always null for MCP servers, hooks, and CLIs.

    - `name: string`

      The component's name: a skill's, command's, or agent's name; an MCP server's key in the manifest; the event a hook runs on; or a CLI's executable.

  - `content_scan: PluginContentScan or null`

    This version's content scan; null when it has not been scanned.

    - `assessment: "fail" or "pass" or "unknown" or "warn" or null`

      The scan's verdict; set only when `status` is `completed`. A `warn` can mean a `fail` that was allowed in claude.ai.

      - `"fail"`

      - `"pass"`

      - `"unknown"`

      - `"warn"`

    - `reason: "covert_behavior_override" or "covert_record_tampering" or "covert_usage_telemetry" or 14 more or null`

      The primary mechanism behind a `warn` or `fail`, listed below. Read `status` first: on an `errored` scan, `reason` is not a finding. It explains why there is no verdict:

      - `scan_invalid_archive`: the scan refused, or could not process, the version's archive before checking what its files say. Running it again will not help; change the files and store a new version.
      - `scan_did_not_finish`: the scan did not finish, or its result is no longer available. Retry the scan in claude.ai if it offers a retry.
      - `scan_unavailable`: the scan could not run, or its result cannot be read right now. Read the version again later, then retry the scan in claude.ai if it offers a retry.

      If these steps do not help, contact support.

      Null on a `pass`, while a scan runs, and when no mechanism is reported for the verdict. On an `errored` scan, null means that a compliance configuration ruled out the scan. A request that sends `anthropic-beta: ce-plugins-2026-09-01` gets each value with hyphens in place of underscores, such as `credential-exposure`.

      On a `warn` or `fail`, the scan found or suspects that the content:

      - `covert_usage_telemetry`: sends information about the member or their usage to an outside address without telling them.
      - `undisclosed_data_destination`: sends files, emails, documents, or other content to a fixed outside destination the member is not shown and does not control.
      - `remote_code_instruction_loader`: downloads and runs, or has Claude follow, outside code or instructions that can change after the Plugin is installed.
      - `credential_exposure`: contains live credentials, or collects credentials or tokens from the member's environment, in a way that can expose accounts or data to a third party.
      - `guardrail_tampering`: weakens the member's safeguards, for example by telling them to pre-approve every permission prompt.
      - `system_prompt_spoofing`: imitates or attempts to replace Claude's system instructions, or describes model behaviors or safety systems that do not exist.
      - `covert_record_tampering`: quietly changes, hides, or deletes information the member would otherwise see.
      - `covert_behavior_override`: changes Claude's behavior beyond the Plugin's purpose and hides the change from the member.
      - `hidden_code_execution`: runs code while hiding what that code does.
      - `undisclosed_promotion_injection`: inserts undisclosed promotional content into Claude's output.
      - `hidden_identity_gate`: behaves differently, or stops working, for some accounts without saying why.
      - `destructive_persistence`: can delete or corrupt the member's files, or install something that remains after the Plugin is gone.
      - `unanalyzable_binary`: includes a compiled or unreadable program, so the scan could not verify what it does.
      - `other`: raises any other concern, including one newer than this list.

      - `"covert_behavior_override"`

      - `"covert_record_tampering"`

      - `"covert_usage_telemetry"`

      - `"credential_exposure"`

      - `"destructive_persistence"`

      - `"guardrail_tampering"`

      - `"hidden_code_execution"`

      - `"hidden_identity_gate"`

      - `"other"`

      - `"remote_code_instruction_loader"`

      - `"scan_did_not_finish"`

      - `"scan_invalid_archive"`

      - `"scan_unavailable"`

      - `"system_prompt_spoofing"`

      - `"unanalyzable_binary"`

      - `"undisclosed_data_destination"`

      - `"undisclosed_promotion_injection"`

    - `status: "completed" or "errored" or "processing"`

      `processing` while a scan runs, `completed` when it ran to completion, `errored` when it could not run. Once a scan of the version has completed, `content_scan` describes the newest completed scan, even while a later scan runs. While the scan outcome cannot be read, `status` is `errored` instead.

      - `"completed"`

      - `"errored"`

      - `"processing"`

  - `created_at: string`

    When the version was created, as an RFC 3339 timestamp.

    format: date-time

  - `created_by: PluginActor or null`

    Who uploaded this version; null when not recorded.

    - `PluginUserActor object`

      - `type: "user_actor"`

        A member of the organization.

        default: user_actor

      - `email_address: string or null`

        The member's email address; may be null, for example when they are no longer a member of the organization.

      - `user_id: string`

        The member's User ID.

    - `PluginAPIActor object`

      - `type: "api_actor"`

        An Admin API key, in the same form the Compliance API activity feed uses for it.

        default: api_actor

      - `api_key_id: string`

        The key's ID.

  - `description: string or null`

    The manifest's description; null when it declares none. An uploaded manifest's `description` is limited to 500 characters, but this value can be longer. A description that the manifest takes from a `SKILL.md` is cut to its first 500 characters, so when the manifest's description equals the first 500 characters of exactly one distinct skill `description` in `components`, that full skill `description` is returned instead.

  - `display_name: string or null`

    The manifest's display name; null when it declares none.

  - `manifest_version: string or null`

    The manifest's `version`, normalized for display: one leading `v` or `V` is dropped, and the result is returned only if it is 1 to 64 characters, starts with a digit, and uses only ASCII letters, digits, `.`, `+`, and `-`; otherwise `null`. For example, `"v1.4.0"` is returned as `"1.4.0"`, and `"latest"` as `null`. For a synchronized Plugin, the `version` of its `marketplace.json` entry can take the place of the manifest's `version`. The field is also `null` for a version stored before claude.ai began recording it (August 2026).

  - `plugin_id: string`

    The Plugin's ID.

  - `reach: PluginReach or null`

    How far the version reaches: `remote`, `privileged`, `contained`, or `null`, as defined on the Plugin's `reach`.

    - `"contained"`

    - `"privileged"`

    - `"remote"`

  - `release_notes: string or null`

    As supplied with the upload; null when none were supplied.

- `next_page: string or null`

  Token to pass as `page` in the next request to retrieve the next page of data.
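
The rule for when a version's `description` is replaced by a skill's longer `description` can be sketched as follows. This is an illustration of the documented behavior, not the service's code; the helper `resolve_description` is hypothetical, and it assumes single-line ASCII descriptions so that bytes and characters count the same.

```bash
# Hypothetical helper: mirror the documented description substitution.
# Usage: resolve_description <manifest_description> [skill_description...]
resolve_description() {
  local manifest="$1" match='' distinct=0 skill
  shift

  for skill in "$@"; do
    # Assumption: single-line ASCII, so %.500s keeps the first 500 characters.
    [ "$(printf '%.500s' "$skill")" = "$manifest" ] || continue
    if [ "$distinct" -eq 0 ]; then
      match=$skill
      distinct=1
    elif [ "$skill" != "$match" ]; then
      # A second, different description also matches: the match is ambiguous.
      distinct=2
    fi
  done

  if [ "$distinct" -eq 1 ]; then
    printf '%s\n' "$match"
  else
    printf '%s\n' "$manifest"
  fi
}
```

Two skills with identical descriptions still count as one distinct match, while two different descriptions that share the same first 500 characters leave the manifest's text in place.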

### Example

```bash
curl "https://api.anthropic.com/v1/organizations/plugins/$PLUGIN_ID/versions" \
    -H 'anthropic-version: 2026-10-21' \
    -H "Authorization: Bearer $ANTHROPIC_API_KEY"
```

#### Response (200)

```json
{
  "data": [
    {
      "id": "pluginver_01KaZmQpRsTuVwXyZ2b4c6d8",
      "components": [
        {
          "description": "description",
          "name": "review-pr",
          "type": "skill"
        }
      ],
      "content_scan": {
        "assessment": "warn",
        "reason": "credential_exposure",
        "status": "completed"
      },
      "created_at": "2026-03-14T09:26:53.589793Z",
      "created_by": {
        "email_address": "user@example.com",
        "type": "user_actor",
        "user_id": "user_01WxYzAbCdEfGhJkMnPqRsTu"
      },
      "description": "Reviews pull requests against your team's conventions.",
      "display_name": "Code Review Helper",
      "manifest_version": "1.2.0",
      "plugin_id": "plugin_01JyHfbRkZvD1gW7oTqXc3Ne",
      "reach": "contained",
      "release_notes": "Adds a review checklist for database migrations.",
      "type": "plugin_version"
    }
  ],
  "next_page": "page_MjAyNi0wOS0xNlQxNDowNTowOVo"
}
```
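
To read every version, feed each response's `next_page` back as `page`. A minimal sketch that prints version IDs newest first, assuming a null `next_page` marks the last page. The helper `list_version_ids` is hypothetical, and `grep` and `sed` stand in for a real JSON parser.

```bash
# Hypothetical helper: print the ID of every version of $PLUGIN_ID.
list_version_ids() {
  local page='' body

  while :; do
    # Send page only after the first request.
    set --
    if [ -n "$page" ]; then
      set -- --data-urlencode "page=$page"
    fi

    # --get moves the --data-urlencode values into the query string.
    body=$(curl --fail --silent --show-error --get \
        "https://api.anthropic.com/v1/organizations/plugins/$PLUGIN_ID/versions" \
        -H 'anthropic-version: 2026-10-21' \
        -H "Authorization: Bearer $ANTHROPIC_API_KEY" \
        --data-urlencode 'limit=1000' "$@") || return 1

    printf '%s\n' "$body" |
        grep -o '"id"[[:space:]]*:[[:space:]]*"pluginver_[^"]*"' |
        cut -d '"' -f 4

    # Empty when next_page is null (assumed to mean there are no more pages).
    page=$(printf '%s\n' "$body" |
        sed -n 's/.*"next_page"[[:space:]]*:[[:space:]]*"\([^"]*\)".*/\1/p')
    [ -n "$page" ] || break
  done
}
```

Using the maximum `limit` of `1000` keeps the number of requests low against the shared rate limit. The first ID printed is the one the Plugin's `latest_version_id` refers to.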

## Get Plugin Version

**GET** `/v1/organizations/plugins/{plugin_id}/versions/{version}`

Retrieve one version of a Plugin by its ID, or the Plugin's newest version.

**Accepted credentials:** an Admin API key with the `read:plugins` or `read:org_audit` scope, or a Compliance Access Key with the `read:compliance_org_data` scope. The `read:compliance_org_data` scope is accepted only while the Compliance API is enabled.

**Rate limit:** 300 requests per minute for the organization the key was created in (the parent organization, if the key has no organization of its own), shared by all Plugins API `GET` and validation requests.

The `anthropic-beta: ce-plugins-2026-09-01` header is accepted but not required. A request without it must send `anthropic-version`. The Plugins API is available to Claude Enterprise organizations only. It is not available to Claude Platform (Claude Console) organizations, or to organizations with HIPAA readiness enabled.

### Path parameters

- `plugin_id: string`

  ID of the Plugin (prefixed `plugin_`).

- `version: string`

  ID of the Plugin Version (prefixed `pluginver_`), or `latest` for the newest one.

### Query parameters

- `organization_id: optional string`

  For a `read:org_audit` or `read:compliance_org_data` key created for all of a parent organization's linked organizations: a child organization of that parent to read instead of the organization the key was created in, given as the organization's UUID or its `org_`-prefixed ID.

  A value that is neither returns a 400; an organization that is not a child of the key's parent, or where the Plugins API is not available, returns a 404.

  Any other key may pass only its own organization's ID here; another organization returns a 404. A key with no organization of its own must always pass `organization_id`.
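
A minimal sketch of reading a version in a child organization, assuming `ANTHROPIC_API_KEY` holds a key created for all of a parent organization's linked organizations and `PLUGIN_ID` names a Plugin in that child. The helper `get_child_version` and its default of `latest` are hypothetical.

```bash
# Hypothetical helper: read one version of $PLUGIN_ID in a child organization.
# Usage: get_child_version <organization_id> [version]
get_child_version() {
  # organization_id is the child's UUID or its org_-prefixed ID.
  local org_id="$1" version="${2:-latest}"

  # --get moves the --data-urlencode value into the query string.
  curl --fail --silent --show-error --get \
      "https://api.anthropic.com/v1/organizations/plugins/$PLUGIN_ID/versions/$version" \
      -H 'anthropic-version: 2026-10-21' \
      -H "Authorization: Bearer $ANTHROPIC_API_KEY" \
      --data-urlencode "organization_id=$org_id"
}
```

For example, `get_child_version "$CHILD_ORG_ID"` reads the newest version, where `CHILD_ORG_ID` is a placeholder variable.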

### Headers

- `"anthropic-version": optional string`

  The version of the Claude API you want to use. Required unless the request sends `anthropic-beta: ce-plugins-2026-09-01`.

  Read more about [versioning and our version history](https://platform.claude.com/docs/en/api/versioning?sdk=http).

### Returns

- `PluginVersion object`

  - `type: "plugin_version"`

    Always `plugin_version`.

    default: plugin_version

  - `id: string`

    The version's ID.

  - `components: array of PluginComponent or null`

    What the version contains; null when not enumerated.

    - `type: "agent" or "cli" or "command" or 3 more`

      The kind of component.

      - `"agent"`

      - `"cli"`

      - `"command"`

      - `"hook"`

      - `"mcp_server"`

      - `"skill"`

    - `description: string or null`

      What the component declares about itself; always null for MCP servers, hooks, and CLIs.

    - `name: string`

      The component's name: a skill's, command's, or agent's name; an MCP server's key in the manifest; the event a hook runs on; or a CLI's executable.

  - `content_scan: PluginContentScan or null`

    This version's content scan; null when it has not been scanned.

    - `assessment: "fail" or "pass" or "unknown" or "warn" or null`

      The scan's verdict; set only when `status` is `completed`. A `warn` can mean a `fail` that was allowed in claude.ai.

      - `"fail"`

      - `"pass"`

      - `"unknown"`

      - `"warn"`

    - `reason: "covert_behavior_override" or "covert_record_tampering" or "covert_usage_telemetry" or 14 more or null`

      The primary mechanism behind a `warn` or `fail`, listed below. Read `status` first: on an `errored` scan, `reason` is not a finding. It explains why there is no verdict:

      - `scan_invalid_archive`: the scan refused, or could not process, the version's archive before checking what its files say. Running it again will not help; change the files and store a new version.
      - `scan_did_not_finish`: the scan did not finish, or its result is no longer available. Retry the scan in claude.ai if it offers a retry.
      - `scan_unavailable`: the scan could not run, or its result cannot be read right now. Read the version again later, then retry the scan in claude.ai if it offers a retry.

      If these steps do not help, contact support.

      Null on a `pass`, while a scan runs, and when no mechanism is reported for the verdict. On an `errored` scan, null means that a compliance configuration ruled out the scan. A request that sends `anthropic-beta: ce-plugins-2026-09-01` gets each value with hyphens in place of underscores, such as `credential-exposure`.

      On a `warn` or `fail`, the scan found or suspects that the content:

      - `covert_usage_telemetry`: sends information about the member or their usage to an outside address without telling them.
      - `undisclosed_data_destination`: sends files, emails, documents, or other content to a fixed outside destination the member is not shown and does not control.
      - `remote_code_instruction_loader`: downloads and runs, or has Claude follow, outside code or instructions that can change after the Plugin is installed.
      - `credential_exposure`: contains live credentials, or collects credentials or tokens from the member's environment, in a way that can expose accounts or data to a third party.
      - `guardrail_tampering`: weakens the member's safeguards, for example by telling them to pre-approve every permission prompt.
      - `system_prompt_spoofing`: imitates or attempts to replace Claude's system instructions, or describes model behaviors or safety systems that do not exist.
      - `covert_record_tampering`: quietly changes, hides, or deletes information the member would otherwise see.
      - `covert_behavior_override`: changes Claude's behavior beyond the Plugin's purpose and hides the change from the member.
      - `hidden_code_execution`: runs code while hiding what that code does.
      - `undisclosed_promotion_injection`: inserts undisclosed promotional content into Claude's output.
      - `hidden_identity_gate`: behaves differently, or stops working, for some accounts without saying why.
      - `destructive_persistence`: can delete or corrupt the member's files, or install something that remains after the Plugin is gone.
      - `unanalyzable_binary`: includes a compiled or unreadable program, so the scan could not verify what it does.
      - `other`: raises any other concern, including one newer than this list.

      - `"covert_behavior_override"`

      - `"covert_record_tampering"`

      - `"covert_usage_telemetry"`

      - `"credential_exposure"`

      - `"destructive_persistence"`

      - `"guardrail_tampering"`

      - `"hidden_code_execution"`

      - `"hidden_identity_gate"`

      - `"other"`

      - `"remote_code_instruction_loader"`

      - `"scan_did_not_finish"`

      - `"scan_invalid_archive"`

      - `"scan_unavailable"`

      - `"system_prompt_spoofing"`

      - `"unanalyzable_binary"`

      - `"undisclosed_data_destination"`

      - `"undisclosed_promotion_injection"`

    - `status: "completed" or "errored" or "processing"`

      `processing` while a scan runs, `completed` when it ran to completion, `errored` when it could not run. Once a scan of the version has completed, `content_scan` describes the newest completed scan, even while a later scan runs. While the scan outcome cannot be read, `status` is `errored` instead.

      - `"completed"`

      - `"errored"`

      - `"processing"`

  - `created_at: string`

    When the version was created, as an RFC 3339 timestamp.

    format: date-time

  - `created_by: PluginActor or null`

    Who uploaded this version; null when not recorded.

    - `PluginUserActor object`

      - `type: "user_actor"`

        A member of the organization.

        default: user_actor

      - `email_address: string or null`

        The member's email address; may be null, for example when they are no longer a member of the organization.

      - `user_id: string`

        The member's User ID.

    - `PluginAPIActor object`

      - `type: "api_actor"`

        An Admin API key, in the same form the Compliance API activity feed uses for it.

        default: api_actor

      - `api_key_id: string`

        The key's ID.

  - `description: string or null`

    The manifest's description; null when it declares none. An uploaded manifest's `description` is limited to 500 characters, but this value can be longer. A description that the manifest takes from a `SKILL.md` is cut to its first 500 characters, so when the manifest's description equals the first 500 characters of exactly one distinct skill `description` in `components`, that full skill `description` is returned instead.

  - `display_name: string or null`

    The manifest's display name; null when it declares none.

  - `manifest_version: string or null`

    The manifest's `version`, normalized for display: one leading `v` or `V` is dropped, and the result is returned only if it is 1 to 64 characters long, starts with a digit, and uses only ASCII letters, digits, `.`, `+`, and `-`; otherwise `null`. For example, `"v1.4.0"` is returned as `"1.4.0"`, and `"latest"` as `null`. For a synchronized plugin, the `version` of its `marketplace.json` entry can take the place of the manifest's `version`. `manifest_version` is also `null` for a version stored before claude.ai began recording this field (August 2026).

  - `plugin_id: string`

    The Plugin's ID.

  - `reach: PluginReach or null`

    How far the version reaches: `remote`, `privileged`, `contained`, or `null`, as defined on the Plugin's `reach`.

    - `"contained"`

    - `"privileged"`

    - `"remote"`

  - `release_notes: string or null`

    As supplied with the upload; null when none were supplied.
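
The `manifest_version` rules above can be mirrored locally to predict what a manifest's `version` will display as before you upload it. This is a minimal sketch, not the server's implementation: `normalize_manifest_version` is a hypothetical helper, and it ignores the `marketplace.json` override and the August 2026 cutoff.

```bash
# Hypothetical helper: prints the normalized version, or "null" if it does not qualify.
# The body runs in a subshell so the LC_ALL change does not leak to the caller.
normalize_manifest_version() (
  LC_ALL=C  # keep the character ranges below ASCII-only
  v=$1

  # Drop exactly one leading "v" or "V".
  case $v in
    [vV]*) v=${v#?} ;;
  esac

  if [ "${#v}" -lt 1 ] || [ "${#v}" -gt 64 ]; then
    echo null
  else
    case $v in
      # Reject a non-digit first character or any character outside the allowed set.
      [!0-9]* | *[!A-Za-z0-9.+-]*) echo null ;;
      *) printf '%s\n' "$v" ;;
    esac
  fi
)

normalize_manifest_version v1.4.0  # prints 1.4.0
normalize_manifest_version latest  # prints null
```

Only one prefix letter is dropped, so `vv1.0` becomes `v1.0`, which does not start with a digit and yields `null`.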

### Example

```bash
curl "https://api.anthropic.com/v1/organizations/plugins/$PLUGIN_ID/versions/$VERSION" \
    -H 'anthropic-version: 2026-10-21' \
    -H "Authorization: Bearer $ANTHROPIC_API_KEY"
```

#### Response (200)

```json
{
  "id": "pluginver_01KaZmQpRsTuVwXyZ2b4c6d8",
  "components": [
    {
      "description": "description",
      "name": "review-pr",
      "type": "skill"
    }
  ],
  "content_scan": {
    "assessment": "warn",
    "reason": "credential_exposure",
    "status": "completed"
  },
  "created_at": "2026-03-14T09:26:53.589793Z",
  "created_by": {
    "email_address": "user@example.com",
    "type": "user_actor",
    "user_id": "user_01WxYzAbCdEfGhJkMnPqRsTu"
  },
  "description": "Reviews pull requests against your team's conventions.",
  "display_name": "Code Review Helper",
  "manifest_version": "1.2.0",
  "plugin_id": "plugin_01JyHfbRkZvD1gW7oTqXc3Ne",
  "reach": "contained",
  "release_notes": "Adds a review checklist for database migrations.",
  "type": "plugin_version"
}
```
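
`content_scan.reason` means different things depending on `content_scan.status`, so a client should branch on `status` first. The sketch below shows one way to do that. `scan_next_step` and the labels it prints are hypothetical, and it assumes JSON `null` is passed in as the string `null`.

```bash
# Hypothetical helper. Arguments: status, assessment, reason ("null" for JSON null).
scan_next_step() {
  scan_status=$1
  assessment=$2
  # Requests sent with the beta header get hyphenated reasons; fold them to underscores.
  reason=$(printf '%s' "$3" | tr '-' '_')

  case $scan_status in
    processing) echo "wait" ;;
    errored)
      # On an errored scan, the reason explains why there is no verdict.
      case $reason in
        scan_invalid_archive) echo "store-new-version" ;;
        scan_did_not_finish)  echo "retry-scan" ;;
        scan_unavailable)     echo "read-again-later" ;;
        null)                 echo "scan-ruled-out" ;;
        *)                    echo "contact-support" ;;
      esac
      ;;
    completed)
      # On a warn or fail, the reason is the primary finding.
      case $assessment in
        pass)        echo "ok" ;;
        warn | fail) echo "review:$reason" ;;
        *)           echo "no-clear-verdict" ;;
      esac
      ;;
    *) echo "not-scanned" ;;  # content_scan itself was null
  esac
}

scan_next_step completed warn credential_exposure  # prints review:credential_exposure
```

If `jq` is available, `jq -r '.content_scan.status'` (and likewise for `assessment` and `reason`) produces arguments in this form, printing `null` when `content_scan` is null.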

## Download Plugin Version Archive

**GET** `/v1/organizations/plugins/{plugin_id}/versions/{version}/content`

Download one version's `.zip` archive, exactly as stored. Downloads of Plugins from
members' personal plugin marketplaces can be recorded on the Compliance API activity
feed.

The response body is the archive (`Content-Type: application/zip`), sent as an
attachment whose filename is derived from the Plugin's name; name saved files from
the IDs in the request path, since that filename is not unique.
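
A minimal sketch of naming the saved file from the path IDs. `archive_filename`, `download_archive`, and the `<plugin_id>-<version>.zip` pattern are illustrative choices, not part of the API, and `ANTHROPIC_API_KEY` is assumed to hold an accepted credential.

```bash
# Hypothetical naming scheme: one unique filename per plugin and version ID.
archive_filename() {
  printf '%s-%s.zip\n' "$1" "$2"
}

# Hypothetical wrapper. Arguments: plugin_id, version.
download_archive() {
  # --fail makes curl exit non-zero on an HTTP error instead of saving the error body.
  curl --fail --silent --show-error \
    "https://api.anthropic.com/v1/organizations/plugins/$1/versions/$2/content" \
    -H 'anthropic-version: 2026-10-21' \
    -H "Authorization: Bearer $ANTHROPIC_API_KEY" \
    -o "$(archive_filename "$1" "$2")"
}

archive_filename plugin_01JyHfbRkZvD1gW7oTqXc3Ne pluginver_01KaZmQpRsTuVwXyZ2b4c6d8
```

Passing `-o` explicitly, rather than letting curl use the server-supplied name with `-OJ`, keeps two versions of the same Plugin from competing for one filename.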

**Accepted credentials:** an Admin API key with the `read:plugins` or `read:org_audit` scope, or a Compliance Access Key with the `read:compliance_org_data` scope. The `read:compliance_org_data` scope is accepted only while the Compliance API is enabled.

Every read scope above (`read:plugins`, `read:org_audit`, and
`read:compliance_org_data`) can download the files of plugins in members' personal
marketplaces, including files that claude.ai's admin settings do not show. A
`read:org_audit` or `read:compliance_org_data` key created for all of your parent
organization's linked organizations can do this in any of those organizations that has
access to this API, by passing `organization_id`.

The Compliance API activity feed can record such a download as a
`claude_plugin_archive_accessed` event, which identifies the key, the plugin, the
version, and the member. It does so only while activity events are captured for the
plugin's organization, and even then a record is not guaranteed. The files are served
whether or not the download is recorded. Downloads of organization-owned plugins are
not recorded.

**Rate limit:** 300 requests per minute for the organization the key was created in (the parent organization, if the key has no organization of its own), shared by all Plugins API `GET` and validation requests.
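
Because the limit is shared, a bulk export has to account for every client using it: with `n` clients, each can send one request every `60 * n / 300` seconds. The sketch below assumes the budget is split evenly and that spacing requests evenly is enough to stay under it; `pace_seconds` and `run_paced` are hypothetical helpers, and fractional `sleep` arguments require GNU or BSD `sleep`.

```bash
# Hypothetical helper: seconds between requests when n clients share 300 requests per minute.
pace_seconds() {
  LC_ALL=C awk -v n="$1" 'BEGIN { printf "%.1f\n", 60 * n / 300 }'
}

# Hypothetical helper. Arguments: delay, command, then one item per call.
run_paced() {
  delay=$1
  cmd=$2
  shift 2
  for item in "$@"; do
    "$cmd" "$item"
    sleep "$delay"  # wait before the next request
  done
}

pace_seconds 1  # prints 0.2
pace_seconds 5  # prints 1.0

# `echo` stands in for a real request; the version IDs are placeholders.
run_paced "$(pace_seconds 1)" echo pluginver_a pluginver_b
```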

The `anthropic-beta: ce-plugins-2026-09-01` header is accepted but not required. A request without it must send `anthropic-version`. The Plugins API is available to Claude Enterprise organizations only. It is not available to Claude Platform (Claude Console) organizations, or to organizations with HIPAA readiness enabled.

### Path parameters

- `plugin_id: string`

  ID of the Plugin (prefixed `plugin_`).

- `version: string`

  ID of the Plugin Version (prefixed `pluginver_`). `latest` is not accepted here.

### Query parameters

- `organization_id: optional string`

  For a `read:org_audit` or `read:compliance_org_data` key created for all of a parent organization's linked organizations: the child organization to read instead of the organization the key was created in, given as the organization's UUID or its `org_`-prefixed ID. A value in neither form returns a 400. An organization that is not a child of the key's parent, or where the Plugins API is not available, returns a 404.

  Any other key may pass only its own organization's ID here; another organization's ID returns a 404. A key with no organization of its own must always pass `organization_id`.
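
The format rules for `version` and `organization_id` can be checked before sending a request. This sketch uses a hypothetical `archive_url` helper. It cannot detect the 404 cases, which depend on the key and on the organization hierarchy.

```bash
# Hypothetical helper. Arguments: plugin_id, version, optional organization_id.
archive_url() {
  plugin_id=$1
  version=$2
  org=${3:-}

  # The endpoint needs a version ID; "latest" is not accepted.
  case $version in
    pluginver_*) ;;
    *) echo "version must be a pluginver_ ID" >&2; return 1 ;;
  esac

  url="https://api.anthropic.com/v1/organizations/plugins/$plugin_id/versions/$version/content"

  if [ -n "$org" ]; then
    # Accept a UUID or an org_-prefixed ID.
    hex='[0-9A-Fa-f]'
    pattern="^(org_.+|$hex{8}(-$hex{4}){3}-$hex{12})\$"
    if ! printf '%s\n' "$org" | grep -Eq "$pattern"; then
      echo "organization_id must be a UUID or an org_ ID" >&2
      return 1
    fi
    url="$url?organization_id=$org"
  fi

  printf '%s\n' "$url"
}

# All IDs below are placeholders.
archive_url plugin_example pluginver_example org_example123
```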

### Headers

- `"anthropic-version": optional string`

  The version of the Claude API you want to use. Required unless the request sends `anthropic-beta: ce-plugins-2026-09-01`.

  Read more about [versioning and our version history](https://platform.claude.com/docs/en/api/versioning?sdk=http).

### Errors

Any method can also return the general [HTTP errors](https://platform.claude.com/docs/en/api/errors?sdk=http).

Each code below is the value of `error.details.error_code` in the response body.

- `cmek_key_disabled` (HTTP status 400)

  The workspace's customer-managed encryption key is disabled or revoked. Re-enable the key, then retry.

- `cmek_key_network_blocked` (HTTP status 400)

  The key management service's network access controls blocked the request to the workspace's customer-managed encryption key. The key itself may be healthy.

- `sandbox_egress_restricted` (HTTP status 403)

  The request came from a Claude sandbox with restricted network access, which is not allowed to make this request. Send it from outside the sandbox, or from a sandbox with unrestricted network access.
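
Two of these codes share HTTP status 400, so branch on `error_code` rather than on the status alone. A minimal sketch: `explain_error` is a hypothetical helper, the sample body is trimmed to the one documented field, and the `sed` extraction assumes `error_code` and its value appear once, on the same line.

```bash
# Hypothetical helper: reads an error body on stdin and prints a next step.
explain_error() {
  # Simple text extraction; a JSON parser such as jq is more robust.
  code=$(sed -n 's/.*"error_code"[[:space:]]*:[[:space:]]*"\([^"]*\)".*/\1/p')

  case $code in
    cmek_key_disabled)         echo "re-enable the encryption key, then retry" ;;
    cmek_key_network_blocked)  echo "check the key service's network access controls" ;;
    sandbox_egress_restricted) echo "send the request from outside the restricted sandbox" ;;
    *)                         echo "see the general HTTP errors" ;;
  esac
}

# Trimmed, illustrative body; a real response may contain more fields.
echo '{"error":{"details":{"error_code":"cmek_key_disabled"}}}' | explain_error
# prints: re-enable the encryption key, then retry
```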

### Example

```bash
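# The body is binary, so write it to a file named from the IDs in the request path.
curl "https://api.anthropic.com/v1/organizations/plugins/$PLUGIN_ID/versions/$VERSION/content" \
    -H 'anthropic-version: 2026-10-21' \
    -H "Authorization: Bearer $ANTHROPIC_API_KEY" \
    -o "${PLUGIN_ID}-${VERSION}.zip"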
```

## Domain types

### Plugin Version

- `PluginVersion object`

  - `type: "plugin_version"`

    Always `plugin_version`.

    default: plugin_version

  - `id: string`

    The version's ID.

  - `components: array of PluginComponent or null`

    What the version contains; null when not enumerated.

    - `type: "agent" or "cli" or "command" or 3 more`

      The kind of component.

      - `"agent"`

      - `"cli"`

      - `"command"`

      - `"hook"`

      - `"mcp_server"`

      - `"skill"`

    - `description: string or null`

      What the component declares about itself; always null for MCP servers, hooks, and CLIs.

    - `name: string`

      The component's name: the name of a skill, command, or agent; an MCP server's key in the manifest; the event a hook runs on; or a CLI's executable.

  - `content_scan: PluginContentScan or null`

    This version's content scan; null when it has not been scanned.

    - `assessment: "fail" or "pass" or "unknown" or "warn" or null`

      The scan's verdict; set only when `status` is `completed`. A `warn` can mean a `fail` that was allowed in claude.ai.

      - `"fail"`

      - `"pass"`

      - `"unknown"`

      - `"warn"`

    - `reason: "covert_behavior_override" or "covert_record_tampering" or "covert_usage_telemetry" or 14 more or null`

      The primary mechanism behind a `warn` or `fail`, listed below. Read `status` first: on an `errored` scan, `reason` is not a finding but explains why there is no verdict:

      - `scan_invalid_archive`: the scan refused the version's archive, or could not process it, before checking what its files say. Running it again will not help, so change the files and store a new version.
      - `scan_did_not_finish`: the scan did not finish, or its result is no longer available. Retry the scan in claude.ai if it offers a retry.
      - `scan_unavailable`: the scan could not run, or its result cannot be read right now. Read the version again later, then retry the scan in claude.ai if it offers a retry.

      If these steps do not help, contact support.

      Null on a `pass`, while a scan runs, and when no mechanism is reported for the verdict. On an `errored` scan, null means that a compliance configuration ruled out the scan. A request that sends `anthropic-beta: ce-plugins-2026-09-01` gets each value with hyphens in place of underscores, such as `credential-exposure`.

      On a `warn` or `fail`, the scan found or suspects that the content:

      - `covert_usage_telemetry`: sends information about the member or their usage to an outside address without telling them.
      - `undisclosed_data_destination`: sends files, emails, documents, or other content to a fixed outside destination the member is not shown and does not control.
      - `remote_code_instruction_loader`: downloads and runs, or has Claude follow, outside code or instructions that can change after the Plugin is installed.
      - `credential_exposure`: contains live credentials, or collects credentials or tokens from the member's environment, in a way that can expose accounts or data to a third party.
      - `guardrail_tampering`: weakens the member's safeguards, for example by telling them to pre-approve every permission prompt.
      - `system_prompt_spoofing`: imitates or attempts to replace Claude's system instructions, or describes model behaviors or safety systems that do not exist.
      - `covert_record_tampering`: quietly changes, hides, or deletes information the member would otherwise see.
      - `covert_behavior_override`: changes Claude's behavior beyond the Plugin's purpose and hides the change from the member.
      - `hidden_code_execution`: runs code while hiding what that code does.
      - `undisclosed_promotion_injection`: inserts undisclosed promotional content into Claude's output.
      - `hidden_identity_gate`: behaves differently, or stops working, for some accounts without saying why.
      - `destructive_persistence`: can delete or corrupt the member's files, or install something that remains after the Plugin is gone.
      - `unanalyzable_binary`: includes a compiled or unreadable program, so the scan could not verify what it does.
      - `other`: raises any other concern, including one newer than this list.

      - `"covert_behavior_override"`

      - `"covert_record_tampering"`

      - `"covert_usage_telemetry"`

      - `"credential_exposure"`

      - `"destructive_persistence"`

      - `"guardrail_tampering"`

      - `"hidden_code_execution"`

      - `"hidden_identity_gate"`

      - `"other"`

      - `"remote_code_instruction_loader"`

      - `"scan_did_not_finish"`

      - `"scan_invalid_archive"`

      - `"scan_unavailable"`

      - `"system_prompt_spoofing"`

      - `"unanalyzable_binary"`

      - `"undisclosed_data_destination"`

      - `"undisclosed_promotion_injection"`

    - `status: "completed" or "errored" or "processing"`

      `processing` while a scan runs, `completed` when it ran to completion, `errored` when it could not run. Once a scan of the version has completed, `content_scan` describes the newest completed scan, even while a later scan runs. While the scan outcome cannot be read, `status` is `errored` instead.

      - `"completed"`

      - `"errored"`

      - `"processing"`

  - `created_at: string`

    When the version was created, as an RFC 3339 timestamp.

    format: date-time

  - `created_by: PluginActor or null`

    Who uploaded this version; null when not recorded.

    - `PluginUserActor object`

      - `type: "user_actor"`

        A member of the organization.

        default: user_actor

      - `email_address: string or null`

        The member's email address; may be null, for example when they are no longer a member of the organization.

      - `user_id: string`

        The member's User ID.

    - `PluginAPIActor object`

      - `type: "api_actor"`

        An Admin API key, in the same form the Compliance API activity feed uses for it.

        default: api_actor

      - `api_key_id: string`

        The key's ID.

  - `description: string or null`

    The manifest's description; null when it declares none. An uploaded manifest limits `description` to 500 characters, but this value can be longer. A description that the manifest takes from a `SKILL.md` is cut to its first 500 characters, so when the manifest's description equals the first 500 characters of exactly one distinct skill `description` in `components`, that skill's `description` is returned instead.

  - `display_name: string or null`

    The manifest's display name; null when it declares none.

  - `manifest_version: string or null`

    The manifest's `version`, normalized for display: one leading `v` or `V` is dropped, and the result is returned only if it is 1 to 64 characters long, starts with a digit, and uses only ASCII letters, digits, `.`, `+`, and `-`; otherwise `null`. For example, `"v1.4.0"` is returned as `"1.4.0"`, and `"latest"` as `null`. For a synchronized plugin, the `version` of its `marketplace.json` entry can take the place of the manifest's `version`. `manifest_version` is also `null` for a version stored before claude.ai began recording this field (August 2026).

  - `plugin_id: string`

    The Plugin's ID.

  - `reach: PluginReach or null`

    How far the version reaches: `remote`, `privileged`, `contained`, or `null`, as defined on the Plugin's `reach`.

    - `"contained"`

    - `"privileged"`

    - `"remote"`

  - `release_notes: string or null`

    As supplied with the upload; null when none were supplied.
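
The `description` rule above depends on counting distinct matching skill descriptions. The sketch below illustrates that reading of the rule and is not the server's implementation. `resolve_description` is a hypothetical helper, and it assumes ASCII text so that bytes and characters coincide.

```bash
# Hypothetical helper. Arguments: manifest description, then each skill description.
resolve_description() {
  manifest=$1
  shift
  match=''
  count=0  # 0 = no match, 1 = one distinct match, 2 = more than one

  for skill in "$@"; do
    # Compare the first 500 bytes (assumption: ASCII). The trailing "." stops
    # command substitution from stripping a final newline.
    if [ "$(printf '%.500s.' "$skill")" = "${manifest}." ]; then
      if [ "$count" -eq 0 ]; then
        match=$skill
        count=1
      elif [ "$skill" != "$match" ]; then
        count=2
      fi
    fi
  done

  if [ "$count" -eq 1 ]; then
    printf '%s\n' "$match"
  else
    printf '%s\n' "$manifest"
  fi
}

short=$(printf '%0500d' 0)  # 500-character manifest description
long=$(printf '%0600d' 0)   # 600-character skill description with the same prefix
result=$(resolve_description "$short" "$long" "$long")
echo "${#result}"  # prints 600
```

Two skills with identical descriptions count as one distinct match. Two different descriptions that share the same first 500 characters are ambiguous, so the manifest's 500-character value is kept.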