---
title: Workspaces
url: https://platform.claude.com/docs/en/api/organization/federation/rules/workspaces
---

# Workspaces

## Add Federation Rule Workspace

**POST** `/v1/organizations/federation_rules/{federation_rule_id}/workspaces`

**Requires an OAuth access token with the `org:admin` scope**, from `ant auth login --scope org:admin` or a workload identity federation rule; Admin API keys are not accepted. See [Manage WIF with the Admin API](https://platform.claude.com/docs/en/manage-claude/wif-admin-api?sdk=http).

Enable a federation rule for a workspace.

Idempotent; re-enabling returns the existing enablement. The rule and
workspace must both belong to your organization, and archived rules are
rejected with 400.

Enablement does not check whether the rule's target service account is a
member of this workspace. That check happens later: token exchange into this
workspace is rejected unless the target is a member (it is implicitly a
member of the default workspace).

With an OAuth token, you can manage rules whose `oauth_scope` is
`workspace:developer` or `workspace:inference`. For other scopes, you may
need a Console session. See [Permissions and constraints](https://platform.claude.com/docs/en/manage-claude/wif-admin-api?sdk=http#permissions-and-constraints).
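
The scope and membership conditions can be modeled locally as a preflight check. This is a minimal sketch, not the API's own logic: the function names and workspace IDs are hypothetical, and it assumes you already know the default workspace ID and the workspaces the service account belongs to.

```bash
# Hypothetical helpers; the API performs the authoritative checks.

# Succeeds if the given oauth_scope is one an OAuth token can manage.
oauth_can_manage() {
  case "$1" in
    workspace:developer|workspace:inference) return 0 ;;
    *) return 1 ;;  # other scopes may need a Console session
  esac
}

# Usage: membership_ok TARGET_WS DEFAULT_WS [MEMBER_WS...]
# Succeeds if the service account meets the membership requirement.
membership_ok() {
  local target="$1" default_ws="$2" ws
  shift 2
  # Membership of the default workspace is implicit.
  if [ "$target" = "$default_ws" ]; then return 0; fi
  for ws in "$@"; do
    if [ "$ws" = "$target" ]; then return 0; fi
  done
  return 1
}

# Placeholder IDs: the account is a member of wrkspc_b only.
membership_ok wrkspc_a wrkspc_default wrkspc_b ||
  echo "enablement can succeed, but token exchange would be rejected"
```

Checking membership up front is useful because a 200 from this endpoint says nothing about whether token exchange will succeed.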

### Path parameters

- `federation_rule_id: string`

  ID of the federation rule.

### Headers

- `"anthropic-version": optional string`

  The version of the Claude API you want to use.

  Read more about [versioning and our version history](https://platform.claude.com/docs/en/api/versioning?sdk=http).

### Body parameters

- `workspace_id: string`

  Tagged ID of the workspace to enable this rule for.

### Returns

- `FederationRuleWorkspace object`

  - `type: "federation_rule_workspace"`

    default: federation_rule_workspace

  - `created_at: string`

    When this workspace was enabled for the rule.

    format: date-time

  - `created_by_actor_id: string or null`

    Tagged ID (`user_...` or `svac_...`) of the actor that enabled this workspace for the rule, if known.

  - `federation_rule_id: string`

    Tagged ID of the federation rule.

  - `workspace_id: string`

    Tagged ID of the workspace this rule is enabled for.

  - `workspace_name: string or null`

    Workspace display name. Populated when listing; null in the enable response.

### Errors

Any method can also return the general [HTTP errors](https://platform.claude.com/docs/en/api/errors?sdk=http).

Each code below is the value of `error.details.error_code` in the response body.

- `sandbox_egress_restricted` (HTTP status 403)

  The request came from a Claude sandbox with restricted network access; such sandboxes are not allowed to make this request. Send it from outside the sandbox, or from a sandbox with unrestricted network access.
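
A client can branch on the HTTP status together with `error.details.error_code`. The sketch below is one way to do that; the function names and messages are hypothetical, and the sample body is trimmed to the one field it reads. It assumes `error_code` appears only once in the body, so a text match stands in for a real JSON parser.

```bash
# Hypothetical helper: print the error_code string from a JSON body on stdin.
# Assumption: "error_code" occurs only under error.details.
error_code() {
  sed -n 's/.*"error_code"[[:space:]]*:[[:space:]]*"\([^"]*\)".*/\1/p' | head -n 1
}

# Usage: explain_failure HTTP_STATUS BODY
# Hypothetical helper: map a failed response to a short hint.
explain_failure() {
  local http_status="$1" code
  code=$(printf '%s\n' "$2" | error_code)
  if [ "$http_status" = 403 ] && [ "$code" = sandbox_egress_restricted ]; then
    echo "resend from outside the restricted sandbox"
  elif [ "$http_status" = 400 ]; then
    echo "bad request; check whether the rule is archived"
  else
    echo "general HTTP error $http_status"
  fi
}

# Trimmed sample body, not a full error response.
explain_failure 403 '{"error":{"details":{"error_code":"sandbox_egress_restricted"}}}'
```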

### Example

```bash
curl https://api.anthropic.com/v1/organizations/federation_rules/$FEDERATION_RULE_ID/workspaces \
    -H 'Content-Type: application/json' \
    -H 'anthropic-version: 2026-10-21' \
    -H "Authorization: Bearer $ANTHROPIC_API_KEY" \
    -d '{
          "workspace_id": "wrkspc_01AbCdEfGhJkLmNpQrStUvWx"
        }'
```

#### Response (200)

```json
{
  "created_at": "2024-10-30T23:58:27.427722Z",
  "created_by_actor_id": "created_by_actor_id",
  "federation_rule_id": "federation_rule_id",
  "type": "federation_rule_workspace",
  "workspace_id": "workspace_id",
  "workspace_name": "workspace_name"
}
```
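
The request body takes a single `workspace_id`, so enabling a rule for several workspaces means one call per workspace. A minimal sketch, assuming a hypothetical `enable_rule` function and a placeholder `ACCESS_TOKEN` variable holding an `org:admin` OAuth token:

```bash
# Usage: enable_rule RULE_ID WORKSPACE_ID...
# Hypothetical helper; ACCESS_TOKEN is an assumed variable name.
# Prints "workspace_id http_status" per call; fails if any call was not 200.
enable_rule() {
  local rule="$1" ws http_status rc=0
  shift
  for ws in "$@"; do
    # Discard the body and keep only the status code.
    http_status=$(curl -sS -o /dev/null -w '%{http_code}' \
      "https://api.anthropic.com/v1/organizations/federation_rules/$rule/workspaces" \
      -H 'Content-Type: application/json' \
      -H 'anthropic-version: 2026-10-21' \
      -H "Authorization: Bearer $ACCESS_TOKEN" \
      -d "{\"workspace_id\": \"$ws\"}") || true
    echo "$ws $http_status"
    [ "$http_status" = 200 ] || rc=1
  done
  return "$rc"
}
```

Because the endpoint is idempotent, you can rerun the same command after a partial failure without first working out which workspaces succeeded.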

## List Federation Rule Workspaces

**GET** `/v1/organizations/federation_rules/{federation_rule_id}/workspaces`

**Requires an OAuth access token with the `org:admin` scope**, from `ant auth login --scope org:admin` or a workload identity federation rule; Admin API keys are not accepted. See [Manage WIF with the Admin API](https://platform.claude.com/docs/en/manage-claude/wif-admin-api?sdk=http).

List workspaces where this federation rule is enabled.

Returns all workspace enablements in a single response; the `limit` and
`page` parameters are accepted but have no effect, and `next_page` is
always `null`. Returns explicit per-workspace enablements only; for
rules with `applies_to_all_workspaces` or a legacy single
`workspace_id`, check those fields on the rule itself.
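
An empty list therefore does not mean the rule applies nowhere. The sketch below combines the three sources to decide whether a rule covers a workspace. The function name and IDs are hypothetical, and treating the sources as a simple union is an assumption.

```bash
# Usage: rule_covers TARGET_WS APPLIES_TO_ALL LEGACY_WS [ENABLED_WS...]
# Hypothetical helper. APPLIES_TO_ALL and LEGACY_WS come from the rule itself
# (pass "" if there is no legacy workspace_id); ENABLED_WS come from this list.
# Assumption: any one source is enough to cover the workspace.
rule_covers() {
  local target="$1" applies_to_all="$2" legacy_ws="$3" ws
  shift 3
  if [ "$applies_to_all" = true ]; then return 0; fi
  if [ -n "$legacy_ws" ] && [ "$legacy_ws" = "$target" ]; then return 0; fi
  for ws in "$@"; do
    if [ "$ws" = "$target" ]; then return 0; fi
  done
  return 1
}

# No explicit enablements, but the rule applies to all workspaces.
if rule_covers wrkspc_a true ""; then echo "covered"; fi
```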

### Path parameters

- `federation_rule_id: string`

  ID of the federation rule.

### Query parameters

- `limit: optional number`

  Number of results per page. Accepted but has no effect on this endpoint.

  default: 20, minimum: 1, maximum: 100

- `page: optional string`

  Opaque cursor from a previous response's `next_page`. Accepted but has no effect on this endpoint.

### Headers

- `"anthropic-version": optional string`

  The version of the Claude API you want to use.

  Read more about [versioning and our version history](https://platform.claude.com/docs/en/api/versioning?sdk=http).

### Returns

- `data: array of FederationRuleWorkspace`

  - `type: "federation_rule_workspace"`

    default: federation_rule_workspace

  - `created_at: string`

    When this workspace was enabled for the rule.

    format: date-time

  - `created_by_actor_id: string or null`

    Tagged ID (`user_...` or `svac_...`) of the actor that enabled this workspace for the rule, if known.

  - `federation_rule_id: string`

    Tagged ID of the federation rule.

  - `workspace_id: string`

    Tagged ID of the workspace this rule is enabled for.

  - `workspace_name: string or null`

    Workspace display name. Populated when listing; null in the enable response.

- `next_page: string or null`

  Opaque cursor for the next page. Always null for this endpoint, because all results are returned in a single response.

### Example

```bash
curl https://api.anthropic.com/v1/organizations/federation_rules/$FEDERATION_RULE_ID/workspaces \
    -H 'anthropic-version: 2026-10-21' \
    -H "Authorization: Bearer $ANTHROPIC_API_KEY"
```

#### Response (200)

```json
{
  "data": [
    {
      "created_at": "2024-10-30T23:58:27.427722Z",
      "created_by_actor_id": "created_by_actor_id",
      "federation_rule_id": "federation_rule_id",
      "type": "federation_rule_workspace",
      "workspace_id": "workspace_id",
      "workspace_name": "workspace_name"
    }
  ],
  "next_page": "next_page"
}
```
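
Since every enablement arrives in one response, a single request with no pagination loop is enough to collect the workspace IDs. A minimal sketch, assuming a hypothetical `list_enabled_workspaces` function and a placeholder `ACCESS_TOKEN` variable; it uses a text match in place of a JSON parser to stay dependency-free.

```bash
# Usage: list_enabled_workspaces RULE_ID
# Hypothetical helper; ACCESS_TOKEN is an assumed variable name.
# Prints one workspace_id per line.
list_enabled_workspaces() {
  local body
  # -f makes curl exit non-zero on HTTP 4xx/5xx responses.
  body=$(curl -fsS \
    "https://api.anthropic.com/v1/organizations/federation_rules/$1/workspaces" \
    -H 'anthropic-version: 2026-10-21' \
    -H "Authorization: Bearer $ACCESS_TOKEN") || return 1
  # Match each "workspace_id": "..." pair and keep the value.
  printf '%s\n' "$body" |
    grep -o '"workspace_id"[[:space:]]*:[[:space:]]*"[^"]*"' |
    cut -d'"' -f4
}
```

Capturing the body before parsing keeps a failed request from looking like an empty list.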

## Remove Federation Rule Workspace

**DELETE** `/v1/organizations/federation_rules/{federation_rule_id}/workspaces/{workspace_id}`

**Requires an OAuth access token with the `org:admin` scope**, from `ant auth login --scope org:admin` or a workload identity federation rule; Admin API keys are not accepted. See [Manage WIF with the Admin API](https://platform.claude.com/docs/en/manage-claude/wif-admin-api?sdk=http).

Disable a federation rule for a workspace.

Idempotent; succeeds even if the enablement was already removed.

With an OAuth token, you can manage rules whose `oauth_scope` is
`workspace:developer` or `workspace:inference`. For other scopes, you may
need a Console session. See [Permissions and constraints](https://platform.claude.com/docs/en/manage-claude/wif-admin-api?sdk=http#permissions-and-constraints).
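
Idempotence makes the request safe to retry when the outcome of an attempt is unknown. A minimal sketch, assuming a hypothetical `disable_rule` function, a placeholder `ACCESS_TOKEN` variable, and an illustrative retry policy (three attempts, retrying only on connection failures, 429, and 5xx):

```bash
# Usage: disable_rule RULE_ID WORKSPACE_ID
# Hypothetical helper; ACCESS_TOKEN and the retry policy are assumptions.
disable_rule() {
  local rule="$1" ws="$2" attempt http_status
  for attempt in 1 2 3; do
    http_status=$(curl -sS -o /dev/null -w '%{http_code}' -X DELETE \
      "https://api.anthropic.com/v1/organizations/federation_rules/$rule/workspaces/$ws" \
      -H 'anthropic-version: 2026-10-21' \
      -H "Authorization: Bearer $ACCESS_TOKEN") || true
    case "$http_status" in
      200) return 0 ;;
      000|429|5??)
        # curl reports 000 when no HTTP response was received.
        if [ "$attempt" -lt 3 ]; then sleep "$attempt"; fi ;;
      *) echo "not retrying HTTP $http_status" >&2; return 1 ;;
    esac
  done
  return 1
}
```

A 200 confirms the explicit enablement is gone, but not that it existed before the call.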

### Path parameters

- `federation_rule_id: string`

  ID of the federation rule.

- `workspace_id: string`

  ID of the workspace to disable this rule for.

### Headers

- `"anthropic-version": optional string`

  The version of the Claude API you want to use.

  Read more about [versioning and our version history](https://platform.claude.com/docs/en/api/versioning?sdk=http).

### Returns

- `type: "federation_rule_workspace_deleted"`

  default: federation_rule_workspace_deleted

- `federation_rule_id: string`

  Tagged ID of the federation rule.

- `workspace_id: string`

  Tagged ID of the workspace named in the delete request. Removal is idempotent.

### Errors

Any method can also return the general [HTTP errors](https://platform.claude.com/docs/en/api/errors?sdk=http).

Each code below is the value of `error.details.error_code` in the response body.

- `sandbox_egress_restricted` (HTTP status 403)

  The request came from a Claude sandbox with restricted network access; such sandboxes are not allowed to make this request. Send it from outside the sandbox, or from a sandbox with unrestricted network access.

### Example

```bash
curl https://api.anthropic.com/v1/organizations/federation_rules/$FEDERATION_RULE_ID/workspaces/$WORKSPACE_ID \
    -X DELETE \
    -H 'anthropic-version: 2026-10-21' \
    -H "Authorization: Bearer $ANTHROPIC_API_KEY"
```

#### Response (200)

```json
{
  "federation_rule_id": "federation_rule_id",
  "type": "federation_rule_workspace_deleted",
  "workspace_id": "workspace_id"
}
```

## Domain types

### Workspace Remove Response

- `WorkspaceRemoveResponse object`

  - `type: "federation_rule_workspace_deleted"`

    default: federation_rule_workspace_deleted

  - `federation_rule_id: string`

    Tagged ID of the federation rule.

  - `workspace_id: string`

    Tagged ID of the workspace named in the delete request. Removal is idempotent.