---
title: Workspaces
url: https://platform.claude.com/docs/en/api/organization/service_accounts/workspaces
---

# Workspaces

## Add Workspace To Service Account

**POST** `/v1/organizations/service_accounts/{service_account_id}/workspaces`

**Requires an OAuth access token with the `org:admin` scope**, from `ant auth login --scope org:admin` or a workload identity federation rule; Admin API keys are not accepted. See [Manage WIF with the Admin API](https://platform.claude.com/docs/en/manage-claude/wif-admin-api?sdk=http).

Add a service account to a workspace with the given `workspace_role`.

This endpoint mirrors `POST /workspaces/{workspace_id}/service_accounts`,
addressed from the service-account side; both create the same membership.
If the service account is already an explicit member of the workspace, its
`workspace_role` is replaced with the value supplied here.

Requests that target an archived workspace return 400. Archived service
accounts cannot be added, and such requests are rejected.
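
Because a repeat call replaces the role of an explicit member, one request can serve both to add a service account and to change its role. The following is a minimal sketch of that pattern. The helper name `set_workspace_role` and the variable `ANTHROPIC_OAUTH_TOKEN` are hypothetical, and the sketch assumes the IDs contain no characters that need JSON escaping.

```bash
# Hypothetical helper: add a service account to a workspace, or replace its role.
# Assumption: ANTHROPIC_OAUTH_TOKEN (placeholder name) holds an org:admin OAuth token.
set_workspace_role() {
  local service_account_id="$1" workspace_id="$2" role="$3"

  # --fail makes curl exit non-zero on HTTP 400 and above,
  # for example when the workspace is archived.
  # Assumption: the ID and role need no JSON escaping.
  curl --silent --show-error --fail \
    "https://api.anthropic.com/v1/organizations/service_accounts/${service_account_id}/workspaces" \
    -H 'Content-Type: application/json' \
    -H 'anthropic-version: 2026-10-21' \
    -H "Authorization: Bearer ${ANTHROPIC_OAUTH_TOKEN}" \
    -d "{\"workspace_id\": \"${workspace_id}\", \"workspace_role\": \"${role}\"}"
}
```

Calling `set_workspace_role "$SERVICE_ACCOUNT_ID" "$WORKSPACE_ID" workspace_user` and then repeating it with `workspace_developer` should leave a single membership with the `workspace_developer` role.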

### Path parameters

- `service_account_id: string`

  ID of the service account.

### Headers

- `"anthropic-version": optional string`

  The version of the Claude API you want to use.

  See [versioning and version history](https://platform.claude.com/docs/en/api/versioning?sdk=http) for details.

### Body parameters

- `workspace_id: string`

  Tagged workspace ID to add the service account to.

- `workspace_role: NoBillingWorkspaceRole`

  Role to assign to the service account in this workspace.

  - `"workspace_admin"`

  - `"workspace_developer"`

  - `"workspace_restricted_developer"`

  - `"workspace_user"`
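
A client can check the role against these four values before sending the request, which catches `workspace_billing` (a role service accounts cannot hold) without a round trip. This is a minimal sketch; `membership_body` is a hypothetical helper, and it assumes the workspace ID needs no JSON escaping.

```bash
# Hypothetical helper: print the JSON request body, or fail on an unsupported role.
membership_body() {
  local workspace_id="$1" role="$2"

  # Accept only the NoBillingWorkspaceRole values.
  case "$role" in
    workspace_admin | workspace_developer | workspace_restricted_developer | workspace_user) ;;
    *)
      echo "unsupported role: ${role}" >&2
      return 1
      ;;
  esac

  # Assumption: the workspace ID contains no quotes or backslashes.
  printf '{"workspace_id": "%s", "workspace_role": "%s"}\n' "$workspace_id" "$role"
}
```

The output can be captured with `body=$(membership_body "$WORKSPACE_ID" workspace_user)` and passed to curl as `-d "$body"`.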

### Returns

- `ServiceAccountWorkspaceMember object`

  - `type: "service_account_workspace_member"`

    default: service_account_workspace_member

  - `created_by_actor_id: string or null`

    Tagged ID (`user_...`/`svac_...`) of the actor who created this membership.

  - `implicit: boolean or null`

    True when this is the implicit default-workspace membership, which every service account has unless it holds an explicit membership in the default workspace. Implicit memberships have role `workspace_user` and cannot be removed.

  - `service_account_id: string`

    Tagged service account ID (`svac_...`).

  - `workspace_id: string`

    Tagged workspace ID (`wrkspc_...`).

  - `workspace_role: WorkspaceRole`

    Role of the service account in this workspace. Service accounts cannot hold the `workspace_billing` role.

    - `"workspace_admin"`

    - `"workspace_billing"`

    - `"workspace_developer"`

    - `"workspace_restricted_developer"`

    - `"workspace_user"`

### Errors

Any method can also return the general [HTTP errors](https://platform.claude.com/docs/en/api/errors?sdk=http).

Each code below is the value of `error.details.error_code` in the response body.

- `sandbox_egress_restricted` (HTTP status 403)

  The request came from a Claude sandbox with restricted network access, and such a sandbox is not allowed to make this request. Send it from outside the sandbox, or from a sandbox with unrestricted network access.
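
One way to tell this error apart from other 403 responses is to read `error.details.error_code` alongside the HTTP status. The sketch below assumes `jq` is installed; the helper name `explain_api_error` and its messages are hypothetical.

```bash
# Hypothetical helper: summarize a failed response from its status and body.
# Assumption: jq is available on PATH.
explain_api_error() {
  local status="$1" body="$2" code

  # Use an empty code when the field is absent or the body is not valid JSON.
  code=$(printf '%s' "$body" | jq -r '.error.details.error_code // empty' 2>/dev/null) || code=''

  if [ "$status" = 403 ] && [ "$code" = sandbox_egress_restricted ]; then
    echo "blocked by sandbox: resend from outside the restricted sandbox"
  else
    echo "HTTP ${status}: see the general HTTP errors"
  fi
}
```

Retrying from the same restricted sandbox would hit the same restriction, so this case is worth separating from errors that a retry might resolve.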

### Example

```bash
curl https://api.anthropic.com/v1/organizations/service_accounts/$SERVICE_ACCOUNT_ID/workspaces \
    -H 'Content-Type: application/json' \
    -H 'anthropic-version: 2026-10-21' \
    -H "Authorization: Bearer $ANTHROPIC_API_KEY" \
    -d '{
          "workspace_id": "workspace_id",
          "workspace_role": "workspace_admin"
        }'
```

#### Response (200)

```json
{
  "created_by_actor_id": "created_by_actor_id",
  "implicit": true,
  "service_account_id": "service_account_id",
  "type": "service_account_workspace_member",
  "workspace_id": "workspace_id",
  "workspace_role": "workspace_admin"
}
```

## List Workspaces For Service Account

**GET** `/v1/organizations/service_accounts/{service_account_id}/workspaces`

**Requires an OAuth access token with the `org:admin` scope**, from `ant auth login --scope org:admin` or a workload identity federation rule; Admin API keys are not accepted. See [Manage WIF with the Admin API](https://platform.claude.com/docs/en/manage-claude/wif-admin-api?sdk=http).

List the workspaces a service account is a member of.

Each entry includes the service account's `workspace_role` in that
workspace. Use `limit` and the `next_page` cursor to paginate.

When the service account has no explicit default-workspace membership, the
implicit (`implicit: true`) membership is returned as the first entry on
the first page. With `limit=1`, the first page may therefore return up to 2
entries (the implicit entry plus one explicit membership) so that a
pagination cursor can be derived.

Memberships are returned only while the service account is active. Without
a `page` cursor, an archived service account returns an empty list.

A `page` cursor that does not match an active membership returns a 400
invalid-request error. A cursor stops matching when the membership is
removed, the workspace is deleted, or the service account is archived. To
recover, restart pagination from the first page.
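
The pagination and recovery rules can be sketched as a loop that buffers pages and starts over when a cursor is rejected. The helper name `list_memberships`, the variable `ANTHROPIC_OAUTH_TOKEN`, and the limit of three restarts are assumptions, as are the use of `jq` and treating any 400 on a cursor request as a stale cursor.

```bash
# Hypothetical helper: print all memberships as one JSON array.
# Assumptions: jq is installed; ANTHROPIC_OAUTH_TOKEN (placeholder name)
# holds an org:admin OAuth token.
list_memberships() {
  local service_account_id="$1" page='' pages='' restarts=0 response status body

  while :; do
    # --write-out appends the HTTP status on its own line after the body.
    # The page parameter is sent only when a cursor is set.
    response=$(curl --silent --show-error --get --write-out '\n%{http_code}' \
      "https://api.anthropic.com/v1/organizations/service_accounts/${service_account_id}/workspaces" \
      -H 'anthropic-version: 2026-10-21' \
      -H "Authorization: Bearer ${ANTHROPIC_OAUTH_TOKEN}" \
      --data-urlencode 'limit=100' \
      ${page:+--data-urlencode "page=${page}"}) || return 1
    status=$(printf '%s\n' "$response" | tail -n 1)
    body=$(printf '%s\n' "$response" | sed '$d')

    # Assumption: a 400 on a cursor request means the cursor is stale.
    # Discard buffered pages and restart, at most three times.
    if [ "$status" = 400 ] && [ -n "$page" ] && [ "$restarts" -lt 3 ]; then
      page=''
      pages=''
      restarts=$((restarts + 1))
      continue
    fi

    if [ "$status" != 200 ]; then
      printf '%s\n' "$body" >&2
      return 1
    fi

    pages="${pages}${body}"
    page=$(printf '%s' "$body" | jq -r '.next_page // empty')
    [ -n "$page" ] || break
  done

  # Slurp the buffered pages and flatten their data arrays.
  printf '%s' "$pages" | jq -s '[.[].data[]]'
}
```

Buffering the pages until the end keeps a restart from emitting the same membership twice.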

### Path parameters

- `service_account_id: string`

  ID of the service account.

### Query parameters

- `limit: optional number`

  Number of results per page.

  default: 20, minimum: 1, maximum: 100

- `page: optional string`

  Opaque cursor from a previous response's `next_page`.

### Headers

- `"anthropic-version": optional string`

  The version of the Claude API you want to use.

  See [versioning and version history](https://platform.claude.com/docs/en/api/versioning?sdk=http) for details.

### Returns

- `data: array of ServiceAccountWorkspaceMember`

  - `type: "service_account_workspace_member"`

    default: service_account_workspace_member

  - `created_by_actor_id: string or null`

    Tagged ID (`user_...`/`svac_...`) of the actor who created this membership.

  - `implicit: boolean or null`

    True when this is the implicit default-workspace membership, which every service account has unless it holds an explicit membership in the default workspace. Implicit memberships have role `workspace_user` and cannot be removed.

  - `service_account_id: string`

    Tagged service account ID (`svac_...`).

  - `workspace_id: string`

    Tagged workspace ID (`wrkspc_...`).

  - `workspace_role: WorkspaceRole`

    Role of the service account in this workspace. Service accounts cannot hold the `workspace_billing` role.

    - `"workspace_admin"`

    - `"workspace_billing"`

    - `"workspace_developer"`

    - `"workspace_restricted_developer"`

    - `"workspace_user"`

- `next_page: string or null`

  Opaque cursor for the next page, or null if there are no more results.
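
Since implicit memberships cannot be removed, it can help to filter them out of a page. This is a minimal sketch using `jq`; the helper name `explicit_memberships` is hypothetical.

```bash
# Hypothetical helper: read one list response on stdin and print
# "workspace_id<TAB>workspace_role" for each membership whose implicit field is not true.
# Requires jq.
explicit_memberships() {
  jq -r '.data[] | select(.implicit != true) | [.workspace_id, .workspace_role] | @tsv'
}
```

Piping the output of the list request into `explicit_memberships` handles one page at a time; repeat it for each `next_page` cursor.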

### Example

```bash
curl https://api.anthropic.com/v1/organizations/service_accounts/$SERVICE_ACCOUNT_ID/workspaces \
    -H 'anthropic-version: 2026-10-21' \
    -H "Authorization: Bearer $ANTHROPIC_API_KEY"
```

#### Response (200)

```json
{
  "data": [
    {
      "created_by_actor_id": "created_by_actor_id",
      "implicit": true,
      "service_account_id": "service_account_id",
      "type": "service_account_workspace_member",
      "workspace_id": "workspace_id",
      "workspace_role": "workspace_admin"
    }
  ],
  "next_page": "next_page"
}
```

## Remove Workspace From Service Account

**DELETE** `/v1/organizations/service_accounts/{service_account_id}/workspaces/{workspace_id}`

**Requires an OAuth access token with the `org:admin` scope**, from `ant auth login --scope org:admin` or a workload identity federation rule; Admin API keys are not accepted. See [Manage WIF with the Admin API](https://platform.claude.com/docs/en/manage-claude/wif-admin-api?sdk=http).

Remove a service account from a workspace.

This endpoint mirrors `DELETE /workspaces/{workspace_id}/service_accounts/{service_account_id}`,
addressed from the service-account side. Removal is idempotent: it returns
200 even if the membership was already removed.

A DELETE against the implicit default-workspace membership returns 200 but
is a no-op, and the membership persists. Deleting an explicit
default-workspace membership reverts the service account to the implicit
`workspace_user` membership. Requests that target an archived workspace
return 400.
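
A 200 response therefore does not by itself show that the service account has left the workspace. One way to check is to follow the DELETE with a one-item list request, since the implicit membership is returned as the first entry on the first page. In this minimal sketch, `remove_membership`, its messages, and `ANTHROPIC_OAUTH_TOKEN` are hypothetical names; it assumes `jq` is installed and the service account is active.

```bash
# Hypothetical helper: remove a membership, then report whether the implicit one remains.
# Assumptions: jq is installed; the service account is active;
# ANTHROPIC_OAUTH_TOKEN (placeholder name) holds an org:admin OAuth token.
remove_membership() {
  local service_account_id="$1" workspace_id="$2" first_page
  local base="https://api.anthropic.com/v1/organizations/service_accounts/${service_account_id}/workspaces"

  # Idempotent delete; --fail exits non-zero on HTTP 400 and above.
  curl --silent --show-error --fail --output /dev/null -X DELETE "${base}/${workspace_id}" \
    -H 'anthropic-version: 2026-10-21' \
    -H "Authorization: Bearer ${ANTHROPIC_OAUTH_TOKEN}" || return 1

  # The implicit membership, when present, is on the first page.
  first_page=$(curl --silent --show-error --fail "${base}?limit=1" \
    -H 'anthropic-version: 2026-10-21' \
    -H "Authorization: Bearer ${ANTHROPIC_OAUTH_TOKEN}") || return 1

  # jq -e exits 0 only when the filter's result is neither false nor null.
  if printf '%s' "$first_page" | jq -e --arg id "$workspace_id" \
    'any(.data[]; .implicit == true and .workspace_id == $id)' >/dev/null; then
    echo "implicit workspace_user membership remains"
  else
    echo "membership removed"
  fi
}
```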

### Path parameters

- `service_account_id: string`

  ID of the service account.

- `workspace_id: string`

  ID of the workspace.

### Headers

- `"anthropic-version": optional string`

  The version of the Claude API you want to use.

  See [versioning and version history](https://platform.claude.com/docs/en/api/versioning?sdk=http) for details.

### Returns

- `type: "service_account_workspace_member_deleted"`

  default: service_account_workspace_member_deleted

- `service_account_id: string`

  Tagged service account ID (`svac_...`) named in the delete request. Removal is idempotent; see the endpoint description for the implicit-membership no-op.

- `workspace_id: string`

  Tagged workspace ID (`wrkspc_...`) named in the delete request.

### Errors

Any method can also return the general [HTTP errors](https://platform.claude.com/docs/en/api/errors?sdk=http).

Each code below is the value of `error.details.error_code` in the response body.

- `sandbox_egress_restricted` (HTTP status 403)

  The request came from a Claude sandbox with restricted network access, and such a sandbox is not allowed to make this request. Send it from outside the sandbox, or from a sandbox with unrestricted network access.

### Example

```bash
curl https://api.anthropic.com/v1/organizations/service_accounts/$SERVICE_ACCOUNT_ID/workspaces/$WORKSPACE_ID \
    -X DELETE \
    -H 'anthropic-version: 2026-10-21' \
    -H "Authorization: Bearer $ANTHROPIC_API_KEY"
```

#### Response (200)

```json
{
  "service_account_id": "service_account_id",
  "type": "service_account_workspace_member_deleted",
  "workspace_id": "workspace_id"
}
```

## Domain types

### Workspace Remove Response

- `WorkspaceRemoveResponse object`

  - `type: "service_account_workspace_member_deleted"`

    default: service_account_workspace_member_deleted

  - `service_account_id: string`

    Tagged service account ID (`svac_...`) named in the delete request. Removal is idempotent; see the endpoint description for the implicit-membership no-op.

  - `workspace_id: string`

    Tagged workspace ID (`wrkspc_...`) named in the delete request.