---
title: Workspaces
url: https://platform.claude.com/docs/en/api/organization/workspaces
---

# Workspaces

## List Workspaces

**GET** `/v1/organizations/workspaces`

Lists the Workspaces in the organization, one page at a time.

### Query parameters

- `after_id: optional string`

  ID of the object to use as a cursor for pagination. When provided, returns the page of results immediately after this object.

- `before_id: optional string`

  ID of the object to use as a cursor for pagination. When provided, returns the page of results immediately before this object.

- `"ids[]": optional array of string`

  Return only the Workspaces with these IDs. At most 100 IDs. `include_archived` and `include_default` still apply, and Workspaces the caller can't list are left out.

- `include_archived: optional boolean`

  Whether to include archived Workspaces in the response.

  default: false

- `include_default: optional boolean`

  Whether to include the organization's default Workspace in the response.

  default: false

- `limit: optional number`

  Number of items to return per page.

  Defaults to `20`. Ranges from `1` to `1000`.

  default: 20, minimum: 1, maximum: 1000

- `"user_profile_ids[]": optional array of string`

  Return only the Workspaces that have one of these user profiles (`uprof_...`) attached. At most 10 IDs. `before_id` isn't accepted with this filter; page forward with `after_id`.

  maxItems: 10
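
A minimal sketch of the `ids[]` filter, assuming array parameters are sent by repeating the key once per value. The function name `list_workspaces_by_id` is hypothetical.

```bash
# Hypothetical helper: list only the Workspaces whose IDs are passed as arguments.
list_workspaces_by_id() {
  if [ "$#" -eq 0 ] || [ "$#" -gt 100 ]; then
    echo 'expected between 1 and 100 IDs' >&2
    return 1
  fi

  # Assumption: each value is sent as its own ids[]=... pair.
  # Append one pair per ID, then drop the original argument.
  for id in "$@"; do
    set -- "$@" --data-urlencode "ids[]=$id"
    shift
  done

  # --get moves the pairs into the query string; --globoff keeps [] literal.
  curl --globoff --get https://api.anthropic.com/v1/organizations/workspaces \
      -H 'anthropic-version: 2026-10-21' \
      -H "Authorization: Bearer $ANTHROPIC_API_KEY" \
      --data-urlencode 'include_archived=true' \
      --data-urlencode 'limit=100' \
      "$@"
}

# Usage: list_workspaces_by_id wrkspc_01AbCdEfGhJkLmNpQrStUvWx
```

The sketch sets `include_archived=true` because that filter still applies to the listed IDs, and raises `limit` to 100 so that the default page size of 20 doesn't split the result.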

### Headers

- `"anthropic-version": optional string`

  The version of the Claude API you want to use.

  Read more about [versioning and our version history](https://platform.claude.com/docs/en/api/versioning?sdk=http).

### Returns

- `data: array of Workspace`

  - `type: "workspace"`

    Object type.

    For Workspaces, this is always `"workspace"`.

    default: workspace

  - `id: string`

    ID of the Workspace.

  - `archived_at: string or null`

    RFC 3339 datetime string indicating when the Workspace was archived, or `null` if the Workspace is not archived.

    format: date-time

  - `compartment_id: string`

    Identifier for this Workspace's encryption compartment. When you configure an
    AWS KMS customer-managed encryption key (CMEK) that isn't bound to a user
    profile, reference this value in your KMS key-policy condition so the key is
    scoped to this compartment. On GCP and Azure, Anthropic enforces the compartment
    binding automatically; you do not need to reference this value in your key
    configuration. See the CMEK integration guide for the required key
    configuration. Unless your organization is on Claude Platform on AWS, that
    configuration includes a separate value used during key validation. On Claude
    Platform on AWS there is no separate validation value: your organization's own
    key is validated against this Workspace's `compartment_id` when it is attached,
    so if the key policy uses the compartment condition, add this value to the
    policy before attaching the key.

  - `created_at: string`

    RFC 3339 datetime string indicating when the Workspace was created.

    format: date-time

  - `data_residency: DataResidency`

    Data residency configuration.

    - `allowed_inference_geos: array of AllowedInferenceGeo or "unrestricted"`

      Permitted inference geo values. `"unrestricted"` means all geos are allowed.

      - `Geos = array of AllowedInferenceGeo`

        - `"global"`

        - `"us"`

      - `"unrestricted"`

    - `default_inference_geo: "global" or "us"`

      Default inference geo applied when requests omit the parameter.

      - `"global"`

      - `"us"`

    - `workspace_geo: "us"`

      Geographic region for Workspace data storage. Immutable after creation.

  - `display_color: string`

    Hex color code representing the Workspace in the Anthropic Console.

  - `external_key_id: string or null`

    ID of the customer-managed encryption key (CMEK) configuration to use for this
    Workspace. Setting this field requires CMEK to be enabled for your
    organization. When set, data stored for this Workspace is encrypted with the
    referenced key. Create key configurations with the External Keys API. On
    Claude Platform on AWS the value for an AWS KMS key is the key's ARN, and your
    organization's own key must be a single-Region key in the same Region as the
    Workspace. If that key is outside the Workspace's AWS account, it can be attached
    only by updating an active Workspace. On that platform the key is validated
    against this Workspace when it is attached, so a key-policy problem is reported
    as an error on the request that attaches it. This field is write-once: once a key
    is attached to a Workspace, it cannot be detached or replaced. To rotate key material, rotate
    the underlying key on your cloud KMS; the `external_key_id` stays the same.

  - `name: string`

    Name of the Workspace.

  - `tags: map[string]`

    User-defined tags as string key-value pairs. Keys may not begin with `anthropic`.

  - `user_profile_id: string or null`

    ID of the user profile attached to the Workspace, or `null` if it has none. Every inference request through a Workspace that has a user profile must name that profile.

- `first_id: string or null`

  First ID in the `data` list. Can be used as the `before_id` for the previous page.

- `has_more: boolean`

  Indicates if there are more results in the requested page direction.

- `last_id: string or null`

  Last ID in the `data` list. Can be used as the `after_id` for the next page.
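
The `has_more` and `last_id` fields can drive forward pagination. The following is a minimal sketch; the function name `list_all_workspaces` and the page size of 100 are illustrative choices, and `grep` and `sed` stand in for a real JSON parser.

```bash
# Hypothetical helper: print every page of Workspaces, paging forward.
list_all_workspaces() {
  after_id=''
  while :; do
    # after_id is sent only once a cursor is known (omitted on the first page).
    page=$(curl --silent --fail --get \
        https://api.anthropic.com/v1/organizations/workspaces \
        -H 'anthropic-version: 2026-10-21' \
        -H "Authorization: Bearer $ANTHROPIC_API_KEY" \
        --data-urlencode 'limit=100' \
        ${after_id:+--data-urlencode "after_id=$after_id"}) || return 1
    printf '%s\n' "$page"

    # Stop when the API reports no further results in this direction.
    printf '%s\n' "$page" | grep -Eq '"has_more": *true' || break

    # Assumption: no tag is named last_id, so this matches only the cursor field.
    after_id=$(printf '%s\n' "$page" | sed -n 's/.*"last_id": *"\([^"]*\)".*/\1/p')
    [ -n "$after_id" ] || break
  done
}
```

Paging backward should work the same way, with `first_id` passed as `before_id`, except when filtering by `user_profile_ids[]`.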

### Example

```bash
curl https://api.anthropic.com/v1/organizations/workspaces \
    -H 'anthropic-version: 2026-10-21' \
    -H "Authorization: Bearer $ANTHROPIC_API_KEY"
```

#### Response (200)

```json
{
  "data": [
    {
      "id": "wrkspc_01AbCdEfGhJkLmNpQrStUvWx",
      "archived_at": "2024-11-01T23:59:27.427722Z",
      "compartment_id": "f8a7b6c5-4d3e-4f1a-8b9c-0d1e2f3a4b5c",
      "created_at": "2024-10-30T23:58:27.427722Z",
      "data_residency": {
        "allowed_inference_geos": "unrestricted",
        "default_inference_geo": "global",
        "workspace_geo": "us"
      },
      "display_color": "#6C5BB9",
      "external_key_id": "ekey_01SDCCSbTxrXDpWc1phhtcfK",
      "name": "Workspace Name",
      "tags": {
        "env": "prod",
        "team": "platform"
      },
      "type": "workspace",
      "user_profile_id": "uprof_01SDCCSbTxrXDpWc1phhtcfK"
    }
  ],
  "first_id": "first_id",
  "has_more": true,
  "last_id": "last_id"
}
```

### Example (Claude Platform on AWS)

```bash
curl https://aws-external-anthropic.$AWS_REGION.api.aws/v1/organizations/workspaces \
    -H 'anthropic-version: 2026-10-21' \
    --aws-sigv4 "aws:amz:$AWS_REGION:aws-external-anthropic" \
    --user "$AWS_ACCESS_KEY_ID:$AWS_SECRET_ACCESS_KEY" \
    -H "x-amz-security-token: $AWS_SESSION_TOKEN" \
    -H "anthropic-workspace-id: $ANTHROPIC_AWS_WORKSPACE_ID"
```

### Example (Google Cloud, Anthropic managed)

```bash
curl https://claude.googleapis.com/v1/projects/$ANTHROPIC_GOOGLE_CLOUD_PROJECT/locations/global/claudeOrganization/invoke/v1/organizations/workspaces \
    -H 'anthropic-version: 2026-10-21' \
    -H "Authorization: Bearer $(gcloud auth application-default print-access-token)"
```

## Create Workspace

**POST** `/v1/organizations/workspaces`

Creates a Workspace in the organization.

### Headers

- `"anthropic-version": optional string`

  The version of the Claude API you want to use.

  Read more about [versioning and our version history](https://platform.claude.com/docs/en/api/versioning?sdk=http).

### Body parameters

- `name: string`

  Name of the Workspace.

  minLength: 1, maxLength: 255

- `data_residency: optional DataResidencyCreateConfig or null`

  Data residency configuration for the Workspace. If omitted, defaults to `workspace_geo: "us"`, `allowed_inference_geos: "unrestricted"`, and `default_inference_geo: "global"`.

  - `allowed_inference_geos: optional array of AllowedInferenceGeo or "unrestricted" or null`

    Permitted inference geo values. Use the string `"unrestricted"` to allow all geos, or a list of specific geos. Defaults to `"unrestricted"` if omitted.

    - `Geos = array of AllowedInferenceGeo`

      - `"global"`

      - `"us"`

    - `"unrestricted"`

  - `default_inference_geo: optional "global" or "us" or null`

    Default inference geo applied when requests omit the parameter. Defaults to `"global"` if omitted. Must be a member of `allowed_inference_geos` unless `allowed_inference_geos` is `"unrestricted"`.

    - `"global"`

    - `"us"`

  - `workspace_geo: optional "us" or null`

    Geographic region for Workspace data storage. Immutable after creation. Defaults to `"us"` if omitted.

- `display_color: optional string or null`

  Hex color code representing the Workspace in the Anthropic Console.

  maxLength: 7, pattern: ^#[0-9A-Fa-f]{6}$

- `external_key_id: optional string or null`

  ID of the customer-managed encryption key (CMEK) configuration to use for this
  Workspace. Setting this field requires CMEK to be enabled for your
  organization. When set, data stored for this Workspace is encrypted with the
  referenced key. Create key configurations with the External Keys API. On
  Claude Platform on AWS the value for an AWS KMS key is the key's ARN, and your
  organization's own key must be a single-Region key in the same Region as the
  Workspace. If that key is outside the Workspace's AWS account, it can be attached
  only by updating an active Workspace. On that platform the key is validated
  against this Workspace when it is attached, so a key-policy problem is reported
  as an error on the request that attaches it. This field is write-once: once a key
  is attached to a Workspace, it cannot be detached or replaced. To rotate key material, rotate
  the underlying key on your cloud KMS; the `external_key_id` stays the same.

- `tags: optional map[string] or null`

  User-defined tags as string key-value pairs. Keys may not begin with `anthropic`.

- `user_profile_id: optional string or null`

  ID of a user profile to attach to the Workspace. Every inference request through the Workspace must then name this user profile; the API rejects a request that names none or a different one. The user profile can't be replaced or removed later, and it can't be deleted until every Workspace that has it is archived.
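
A minimal sketch of how the `data_residency` fields fit together when inference is limited to the US. The function name `create_us_only_workspace` and the Workspace name are hypothetical.

```bash
# Hypothetical helper: create a Workspace that allows only the "us" inference geo.
create_us_only_workspace() {
  # default_inference_geo must be a member of allowed_inference_geos,
  # so it is set to "us" instead of being left at its "global" default.
  curl https://api.anthropic.com/v1/organizations/workspaces \
      -H 'Content-Type: application/json' \
      -H 'anthropic-version: 2026-10-21' \
      -H "Authorization: Bearer $ANTHROPIC_API_KEY" \
      -d '{
            "name": "US-only Workspace",
            "data_residency": {
              "workspace_geo": "us",
              "allowed_inference_geos": ["us"],
              "default_inference_geo": "us"
            }
          }'
}
```

Setting `default_inference_geo` explicitly avoids relying on the documented default, `"global"`, which is not a member of `["us"]`.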

### Returns

- `Workspace object`

  - `type: "workspace"`

    Object type.

    For Workspaces, this is always `"workspace"`.

    default: workspace

  - `id: string`

    ID of the Workspace.

  - `archived_at: string or null`

    RFC 3339 datetime string indicating when the Workspace was archived, or `null` if the Workspace is not archived.

    format: date-time

  - `compartment_id: string`

    Identifier for this Workspace's encryption compartment. When you configure an
    AWS KMS customer-managed encryption key (CMEK) that isn't bound to a user
    profile, reference this value in your KMS key-policy condition so the key is
    scoped to this compartment. On GCP and Azure, Anthropic enforces the compartment
    binding automatically; you do not need to reference this value in your key
    configuration. See the CMEK integration guide for the required key
    configuration. Unless your organization is on Claude Platform on AWS, that
    configuration includes a separate value used during key validation. On Claude
    Platform on AWS there is no separate validation value: your organization's own
    key is validated against this Workspace's `compartment_id` when it is attached,
    so if the key policy uses the compartment condition, add this value to the
    policy before attaching the key.

  - `created_at: string`

    RFC 3339 datetime string indicating when the Workspace was created.

    format: date-time

  - `data_residency: DataResidency`

    Data residency configuration.

    - `allowed_inference_geos: array of AllowedInferenceGeo or "unrestricted"`

      Permitted inference geo values. `"unrestricted"` means all geos are allowed.

      - `Geos = array of AllowedInferenceGeo`

        - `"global"`

        - `"us"`

      - `"unrestricted"`

    - `default_inference_geo: "global" or "us"`

      Default inference geo applied when requests omit the parameter.

      - `"global"`

      - `"us"`

    - `workspace_geo: "us"`

      Geographic region for Workspace data storage. Immutable after creation.

  - `display_color: string`

    Hex color code representing the Workspace in the Anthropic Console.

  - `external_key_id: string or null`

    ID of the customer-managed encryption key (CMEK) configuration to use for this
    Workspace. Setting this field requires CMEK to be enabled for your
    organization. When set, data stored for this Workspace is encrypted with the
    referenced key. Create key configurations with the External Keys API. On
    Claude Platform on AWS the value for an AWS KMS key is the key's ARN, and your
    organization's own key must be a single-Region key in the same Region as the
    Workspace. If that key is outside the Workspace's AWS account, it can be attached
    only by updating an active Workspace. On that platform the key is validated
    against this Workspace when it is attached, so a key-policy problem is reported
    as an error on the request that attaches it. This field is write-once: once a key
    is attached to a Workspace, it cannot be detached or replaced. To rotate key material, rotate
    the underlying key on your cloud KMS; the `external_key_id` stays the same.

  - `name: string`

    Name of the Workspace.

  - `tags: map[string]`

    User-defined tags as string key-value pairs. Keys may not begin with `anthropic`.

  - `user_profile_id: string or null`

    ID of the user profile attached to the Workspace, or `null` if it has none. Every inference request through a Workspace that has a user profile must name that profile.
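
On Claude Platform on AWS, a key policy that uses the compartment condition needs `compartment_id` before the key is attached. One way to get it, sketched here, is to create the Workspace without a key and read the value from the response. The function name `create_workspace_without_key` is hypothetical, and `sed` stands in for a real JSON parser.

```bash
# Hypothetical helper: create a Workspace with no key, then print its id
# and compartment_id on separate lines.
create_workspace_without_key() {
  response=$(curl --silent --fail \
      "https://aws-external-anthropic.$AWS_REGION.api.aws/v1/organizations/workspaces" \
      -H 'Content-Type: application/json' \
      -H 'anthropic-version: 2026-10-21' \
      --aws-sigv4 "aws:amz:$AWS_REGION:aws-external-anthropic" \
      --user "$AWS_ACCESS_KEY_ID:$AWS_SECRET_ACCESS_KEY" \
      -H "x-amz-security-token: $AWS_SESSION_TOKEN" \
      -H "anthropic-workspace-id: $ANTHROPIC_AWS_WORKSPACE_ID" \
      -d '{"name": "Workspace Name"}') || return 1

  # The request sets no tags, so each key should appear once in the response.
  printf '%s\n' "$response" | sed -n 's/.*"id": *"\([^"]*\)".*/\1/p'
  printf '%s\n' "$response" | sed -n 's/.*"compartment_id": *"\([^"]*\)".*/\1/p'
}
```

After adding the printed `compartment_id` to the key policy, attach the key by sending its ARN as `external_key_id` to Update Workspace.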

### Errors

Any method can also return the general [HTTP errors](https://platform.claude.com/docs/en/api/errors?sdk=http).

Each code below is the value of `error.details.error_code` in the response body.

- `access_transparency_required` (HTTP status 400)

  The request needs Access Transparency, which is off, and the request can't turn it on. The error's `message` says what to do next.

- `external_key_validation_failed` (HTTP status 400)

  The External Key failed Anthropic's validation, so the request was refused. The error's `message` gives the reason, if there is one.

- `external_key_validation_timed_out` (HTTP status 400)

  Anthropic's validation of the External Key did not finish in time, so the request was refused. Wait a moment, then send the request again.

- `key_profile_mismatch` (HTTP status 400)

  After this request, the External Key and the Workspace would not have the same user profile. A key and its Workspace must have the same user profile, or both have none.

- `user_profile_not_found` (HTTP status 400)

  The request depends on a user profile that does not exist in the organization or is no longer active. The request either names this user profile by ID, or names a resource, such as an External Key, that is bound to it.

- `workspace_policy_violation` (HTTP status 400)

  The request breaks the organization's Workspace Policy. The error's `message` says which rule it broke; an organization admin can see and change the policy in the Console.

- `sandbox_egress_restricted` (HTTP status 403)

  The request came from a Claude sandbox with restricted network access, and such a sandbox is not allowed to make this request. Send it from outside the sandbox, or from a sandbox with unrestricted network access.

- `external_key_changed` (HTTP status 409)

  The External Key changed while the request was validating it. Send the request again.

- `workspace_created_incomplete` (HTTP status 503)

  The Workspace was created, but some of what the request asked for did not take effect, or may not have. Don't send the create again. The error's `message` says what to do with the Workspace at `workspace_id`.
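
The codes above differ in whether the create should be sent again. A minimal sketch that maps an error body to a next step; the function name `create_next_step` and its output labels are hypothetical, and `sed` stands in for a real JSON parser.

```bash
# Hypothetical helper: read an error response body ($1) and print a next step.
create_next_step() {
  # Extract error.details.error_code; empty if the body has none.
  code=$(printf '%s\n' "$1" | sed -n 's/.*"error_code": *"\([^"]*\)".*/\1/p')

  case "$code" in
    external_key_validation_timed_out | external_key_changed)
      echo 'retry' ;;           # documented as safe to send again
    workspace_created_incomplete)
      echo 'do-not-retry' ;;    # the Workspace already exists; follow `message`
    '')
      echo 'see-http-errors' ;; # no error_code found; check the general HTTP errors
    *)
      echo 'fix-then-resend' ;; # something must change before sending again
  esac
}
```

`workspace_created_incomplete` is worth handling separately: a client that retries every 503 would resend a create that already produced a Workspace.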

### Example

```bash
curl https://api.anthropic.com/v1/organizations/workspaces \
    -H 'Content-Type: application/json' \
    -H 'anthropic-version: 2026-10-21' \
    -H "Authorization: Bearer $ANTHROPIC_API_KEY" \
    -d '{
          "name": "Workspace Name",
          "display_color": "#6C5BB9",
          "external_key_id": "ekey_01SDCCSbTxrXDpWc1phhtcfK",
          "tags": {
            "env": "prod",
            "team": "platform"
          },
          "user_profile_id": "uprof_01SDCCSbTxrXDpWc1phhtcfK"
        }'
```

#### Response (200)

```json
{
  "id": "wrkspc_01AbCdEfGhJkLmNpQrStUvWx",
  "archived_at": "2024-11-01T23:59:27.427722Z",
  "compartment_id": "f8a7b6c5-4d3e-4f1a-8b9c-0d1e2f3a4b5c",
  "created_at": "2024-10-30T23:58:27.427722Z",
  "data_residency": {
    "allowed_inference_geos": "unrestricted",
    "default_inference_geo": "global",
    "workspace_geo": "us"
  },
  "display_color": "#6C5BB9",
  "external_key_id": "ekey_01SDCCSbTxrXDpWc1phhtcfK",
  "name": "Workspace Name",
  "tags": {
    "env": "prod",
    "team": "platform"
  },
  "type": "workspace",
  "user_profile_id": "uprof_01SDCCSbTxrXDpWc1phhtcfK"
}
```

### Example (Claude Platform on AWS)

```bash
curl https://aws-external-anthropic.$AWS_REGION.api.aws/v1/organizations/workspaces \
    -H 'Content-Type: application/json' \
    -H 'anthropic-version: 2026-10-21' \
    --aws-sigv4 "aws:amz:$AWS_REGION:aws-external-anthropic" \
    --user "$AWS_ACCESS_KEY_ID:$AWS_SECRET_ACCESS_KEY" \
    -H "x-amz-security-token: $AWS_SESSION_TOKEN" \
    -H "anthropic-workspace-id: $ANTHROPIC_AWS_WORKSPACE_ID" \
    -d '{
          "name": "Workspace Name",
          "display_color": "#6C5BB9",
          "external_key_id": "ekey_01SDCCSbTxrXDpWc1phhtcfK",
          "tags": {
            "env": "prod",
            "team": "platform"
          },
          "user_profile_id": "uprof_01SDCCSbTxrXDpWc1phhtcfK"
        }'
```

### Example (Google Cloud, Anthropic managed)

```bash
curl https://claude.googleapis.com/v1/projects/$ANTHROPIC_GOOGLE_CLOUD_PROJECT/locations/global/claudeOrganization/invoke/v1/organizations/workspaces \
    -H 'Content-Type: application/json' \
    -H 'anthropic-version: 2026-10-21' \
    -H "Authorization: Bearer $(gcloud auth application-default print-access-token)" \
    -d '{
          "name": "Workspace Name",
          "display_color": "#6C5BB9",
          "external_key_id": "ekey_01SDCCSbTxrXDpWc1phhtcfK",
          "tags": {
            "env": "prod",
            "team": "platform"
          },
          "user_profile_id": "uprof_01SDCCSbTxrXDpWc1phhtcfK"
        }'
```

## Get Workspace

**GET** `/v1/organizations/workspaces/{workspace_id}`

Retrieves a single Workspace by ID.

### Path parameters

- `workspace_id: string`

  ID of the Workspace.

### Headers

- `"anthropic-version": optional string`

  The version of the Claude API you want to use.

  Read more about [versioning and our version history](https://platform.claude.com/docs/en/api/versioning?sdk=http).

### Returns

- `Workspace object`

  - `type: "workspace"`

    Object type.

    For Workspaces, this is always `"workspace"`.

    default: workspace

  - `id: string`

    ID of the Workspace.

  - `archived_at: string or null`

    RFC 3339 datetime string indicating when the Workspace was archived, or `null` if the Workspace is not archived.

    format: date-time

  - `compartment_id: string`

    Identifier for this Workspace's encryption compartment. When you configure an
    AWS KMS customer-managed encryption key (CMEK) that isn't bound to a user
    profile, reference this value in your KMS key-policy condition so the key is
    scoped to this compartment. On GCP and Azure, Anthropic enforces the compartment
    binding automatically; you do not need to reference this value in your key
    configuration. See the CMEK integration guide for the required key
    configuration. Unless your organization is on Claude Platform on AWS, that
    configuration includes a separate value used during key validation. On Claude
    Platform on AWS there is no separate validation value: your organization's own
    key is validated against this Workspace's `compartment_id` when it is attached,
    so if the key policy uses the compartment condition, add this value to the
    policy before attaching the key.

  - `created_at: string`

    RFC 3339 datetime string indicating when the Workspace was created.

    format: date-time

  - `data_residency: DataResidency`

    Data residency configuration.

    - `allowed_inference_geos: array of AllowedInferenceGeo or "unrestricted"`

      Permitted inference geo values. `"unrestricted"` means all geos are allowed.

      - `Geos = array of AllowedInferenceGeo`

        - `"global"`

        - `"us"`

      - `"unrestricted"`

    - `default_inference_geo: "global" or "us"`

      Default inference geo applied when requests omit the parameter.

      - `"global"`

      - `"us"`

    - `workspace_geo: "us"`

      Geographic region for Workspace data storage. Immutable after creation.

  - `display_color: string`

    Hex color code representing the Workspace in the Anthropic Console.

  - `external_key_id: string or null`

    ID of the customer-managed encryption key (CMEK) configuration to use for this
    Workspace. Setting this field requires CMEK to be enabled for your
    organization. When set, data stored for this Workspace is encrypted with the
    referenced key. Create key configurations with the External Keys API. On
    Claude Platform on AWS the value for an AWS KMS key is the key's ARN, and your
    organization's own key must be a single-Region key in the same Region as the
    Workspace. If that key is outside the Workspace's AWS account, it can be attached
    only by updating an active Workspace. On that platform the key is validated
    against this Workspace when it is attached, so a key-policy problem is reported
    as an error on the request that attaches it. This field is write-once: once a key
    is attached to a Workspace, it cannot be detached or replaced. To rotate key material, rotate
    the underlying key on your cloud KMS; the `external_key_id` stays the same.

  - `name: string`

    Name of the Workspace.

  - `tags: map[string]`

    User-defined tags as string key-value pairs. Keys may not begin with `anthropic`.

  - `user_profile_id: string or null`

    ID of the user profile attached to the Workspace, or `null` if it has none. Every inference request through a Workspace that has a user profile must name that profile.
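
The fields above include no separate status value, so whether a Workspace is archived can be read from `archived_at`. A minimal sketch; the function name `workspace_status` and its output labels are hypothetical, and `grep` stands in for a real JSON parser.

```bash
# Hypothetical helper: print "active" or "archived" for the Workspace ID in $1.
workspace_status() {
  workspace=$(curl --silent --fail \
      "https://api.anthropic.com/v1/organizations/workspaces/$1" \
      -H 'anthropic-version: 2026-10-21' \
      -H "Authorization: Bearer $ANTHROPIC_API_KEY") || return 1

  # archived_at is null for a Workspace that is not archived.
  if printf '%s\n' "$workspace" | grep -Eq '"archived_at": *null'; then
    echo 'active'
  else
    echo 'archived'
  fi
}
```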

### Example

```bash
curl https://api.anthropic.com/v1/organizations/workspaces/$WORKSPACE_ID \
    -H 'anthropic-version: 2026-10-21' \
    -H "Authorization: Bearer $ANTHROPIC_API_KEY"
```

#### Response (200)

```json
{
  "id": "wrkspc_01AbCdEfGhJkLmNpQrStUvWx",
  "archived_at": "2024-11-01T23:59:27.427722Z",
  "compartment_id": "f8a7b6c5-4d3e-4f1a-8b9c-0d1e2f3a4b5c",
  "created_at": "2024-10-30T23:58:27.427722Z",
  "data_residency": {
    "allowed_inference_geos": "unrestricted",
    "default_inference_geo": "global",
    "workspace_geo": "us"
  },
  "display_color": "#6C5BB9",
  "external_key_id": "ekey_01SDCCSbTxrXDpWc1phhtcfK",
  "name": "Workspace Name",
  "tags": {
    "env": "prod",
    "team": "platform"
  },
  "type": "workspace",
  "user_profile_id": "uprof_01SDCCSbTxrXDpWc1phhtcfK"
}
```

### Example (Claude Platform on AWS)

```bash
curl https://aws-external-anthropic.$AWS_REGION.api.aws/v1/organizations/workspaces/$WORKSPACE_ID \
    -H 'anthropic-version: 2026-10-21' \
    --aws-sigv4 "aws:amz:$AWS_REGION:aws-external-anthropic" \
    --user "$AWS_ACCESS_KEY_ID:$AWS_SECRET_ACCESS_KEY" \
    -H "x-amz-security-token: $AWS_SESSION_TOKEN" \
    -H "anthropic-workspace-id: $ANTHROPIC_AWS_WORKSPACE_ID"
```

### Example (Google Cloud, Anthropic managed)

```bash
curl https://claude.googleapis.com/v1/projects/$ANTHROPIC_GOOGLE_CLOUD_PROJECT/locations/global/claudeOrganization/invoke/v1/organizations/workspaces/$WORKSPACE_ID \
    -H 'anthropic-version: 2026-10-21' \
    -H "Authorization: Bearer $(gcloud auth application-default print-access-token)"
```

## Update Workspace

**POST** `/v1/organizations/workspaces/{workspace_id}`

Updates the settings of an existing Workspace.

### Path parameters

- `workspace_id: string`

  ID of the Workspace.

### Headers

- `"anthropic-version": optional string`

  The version of the Claude API you want to use.

  Read more about [versioning and our version history](https://platform.claude.com/docs/en/api/versioning?sdk=http).

### Body parameters

- `data_residency: optional DataResidencyUpdateConfig or null`

  Data residency configuration for the Workspace.

  - `allowed_inference_geos: optional array of AllowedInferenceGeo or "unrestricted" or null`

    Permitted inference geo values. Use `"unrestricted"` to allow all geos, or a list of specific geos.

    - `Geos = array of AllowedInferenceGeo`

      - `"global"`

      - `"us"`

    - `"unrestricted"`

  - `default_inference_geo: optional "global" or "us" or null`

    Default inference geo applied when requests omit the parameter. Must be a member of `allowed_inference_geos` unless `allowed_inference_geos` is `"unrestricted"`.

    - `"global"`

    - `"us"`

- `display_color: optional string`

  Hex color code representing the Workspace in the Anthropic Console.

  maxLength: 7, pattern: ^#[0-9A-Fa-f]{6}$

- `external_key_id: optional string`

  ID of the customer-managed encryption key (CMEK) configuration to use for this
  Workspace. Setting this field requires CMEK to be enabled for your
  organization. When set, data stored for this Workspace is encrypted with the
  referenced key. Create key configurations with the External Keys API. On
  Claude Platform on AWS the value for an AWS KMS key is the key's ARN, and your
  organization's own key must be a single-Region key in the same Region as the
  Workspace. If that key is outside the Workspace's AWS account, it can be attached
  only by updating an active Workspace. On that platform the key is validated
  against this Workspace when it is attached, so a key-policy problem is reported
  as an error on the request that attaches it. This field is write-once: once a key
  is attached to a Workspace, it cannot be detached or replaced. To rotate key material, rotate
  the underlying key on your cloud KMS; the `external_key_id` stays the same.

- `name: optional string`

  Name of the Workspace.

  minLength: 1, maxLength: 255

- `tags: optional map[string] or null`

  User-defined tags as string key-value pairs. Keys may not begin with `anthropic`.

- `user_profile_id: optional string`

  ID of a user profile to attach to the Workspace. Every inference request through the Workspace must then name this user profile; the API rejects a request that names none or a different one. Once set, it can't be replaced or removed (sending the same ID again changes nothing), and the user profile can't be deleted until every Workspace that has it is archived. It can't be set on a Workspace whose External Key isn't bound to this user profile. The default Workspace can't have a user profile.
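
Because `external_key_id` is write-once, a script may want to confirm that no key is attached before sending one. A minimal sketch; the function name `attach_external_key` is hypothetical, and `grep` stands in for a real JSON parser.

```bash
# Hypothetical helper: attach key $2 to Workspace $1 only if it has no key yet.
attach_external_key() {
  url="https://api.anthropic.com/v1/organizations/workspaces/$1"

  current=$(curl --silent --fail "$url" \
      -H 'anthropic-version: 2026-10-21' \
      -H "Authorization: Bearer $ANTHROPIC_API_KEY") || return 1

  # A non-null external_key_id can't be detached or replaced.
  if ! printf '%s\n' "$current" | grep -Eq '"external_key_id": *null'; then
    echo "Workspace $1 already has a key attached" >&2
    return 1
  fi

  curl --silent "$url" \
      -H 'Content-Type: application/json' \
      -H 'anthropic-version: 2026-10-21' \
      -H "Authorization: Bearer $ANTHROPIC_API_KEY" \
      -d "{\"external_key_id\": \"$2\"}"
}
```

The check and the update are separate requests, so the check only produces an earlier, clearer failure; the API remains the authority on whether the key can be attached.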

### Returns

- `Workspace object`

  - `type: "workspace"`

    Object type.

    For Workspaces, this is always `"workspace"`.

    default: workspace

  - `id: string`

    ID of the Workspace.

  - `archived_at: string or null`

    RFC 3339 datetime string indicating when the Workspace was archived, or `null` if the Workspace is not archived.

    format: date-time

  - `compartment_id: string`

    Identifier for this Workspace's encryption compartment. When you configure an
    AWS KMS customer-managed encryption key (CMEK) that isn't bound to a user
    profile, reference this value in your KMS key-policy condition so the key is
    scoped to this compartment. On GCP and Azure, Anthropic enforces the compartment
    binding automatically; you do not need to reference this value in your key
    configuration. See the CMEK integration guide for the required key
    configuration. Unless your organization is on Claude Platform on AWS, that
    configuration includes a separate value used during key validation. On Claude
    Platform on AWS there is no separate validation value: your organization's own
    key is validated against this Workspace's `compartment_id` when it is attached,
    so if the key policy uses the compartment condition, add this value to the
    policy before attaching the key.

  - `created_at: string`

    RFC 3339 datetime string indicating when the Workspace was created.

    format: date-time

  - `data_residency: DataResidency`

    Data residency configuration.

    - `allowed_inference_geos: array of AllowedInferenceGeo or "unrestricted"`

      Permitted inference geo values. `"unrestricted"` means all geos are allowed.

      - `Geos = array of AllowedInferenceGeo`

        - `"global"`

        - `"us"`

      - `"unrestricted"`

    - `default_inference_geo: "global" or "us"`

      Default inference geo applied when requests omit the parameter.

      - `"global"`

      - `"us"`

    - `workspace_geo: "us"`

      Geographic region for Workspace data storage. Immutable after creation.

  - `display_color: string`

    Hex color code representing the Workspace in the Anthropic Console.

  - `external_key_id: string or null`

    ID of the customer-managed encryption key (CMEK) configuration to use for this
    Workspace. Setting this field requires CMEK to be enabled for your
    organization. When set, data stored for this Workspace is encrypted with the
    referenced key. Create key configurations with the External Keys API. On
    Claude Platform on AWS the value for an AWS KMS key is the key's ARN, and your
    organization's own key must be a single-Region key in the same Region as the
    Workspace. If that key is outside the Workspace's AWS account, it can be attached
    only by updating an active Workspace. On that platform the key is validated
    against this Workspace when it is attached, so a key-policy problem is reported
    as an error on the request that attaches it. This field is write-once: once a key
    is attached to a Workspace, it cannot be detached or replaced. To rotate key material, rotate
    the underlying key on your cloud KMS; the `external_key_id` stays the same.

  - `name: string`

    Name of the Workspace.

  - `tags: map[string]`

    User-defined tags as string key-value pairs. Keys may not begin with `anthropic`.

  - `user_profile_id: string or null`

    ID of the user profile attached to the Workspace, or `null` if it has none. Every inference request through a Workspace that has a user profile must name that profile.

### Errors

Any method can also return the general [HTTP errors](https://platform.claude.com/docs/en/api/errors?sdk=http).

Each code below is the value of `error.details.error_code` in the response body.

- `access_transparency_required` (HTTP status 400)

  The request needs Access Transparency, which is off, and the request can't turn it on. The error's `message` says what to do next.

- `baa_confirmation_required` (HTTP status 400)

  The organization has a Business Associate Agreement (BAA), which does not cover Enterprise Frontier Safeguards, so the request changed nothing. Make the change in the Claude Console and confirm that no protected health information (PHI) will be sent to the Workspace.

- `external_key_validation_failed` (HTTP status 400)

  The External Key failed Anthropic's validation, so the request was refused. The error's `message` gives the reason, if there is one.

- `external_key_validation_timed_out` (HTTP status 400)

  Anthropic's validation of the External Key did not finish in time, so the request was refused. Wait a moment, then send the request again.

- `key_profile_mismatch` (HTTP status 400)

  After this request, the External Key and the Workspace would not have the same user profile. A key and its Workspace must have the same user profile, or both have none.

- `storage_profile_mismatch` (HTTP status 400)

  The Workspace's storage and its user profile don't match: the Workspace and its storage must have the same user profile, or both have none.

- `user_profile_cleared` (HTTP status 400)

  A user profile that was attached to the Workspace has since been deleted and removed from it, and a user profile can't be attached to that Workspace again. Create a new Workspace for the user profile.

- `user_profile_not_found` (HTTP status 400)

  The request depends on a user profile that does not exist in the organization or is no longer active. The request either names this user profile by ID, or names a resource, such as an External Key, that is bound to it.

- `workspace_policy_violation` (HTTP status 400)

  The request breaks the organization's Workspace Policy. The error's `message` says which rule it broke; an organization admin can see and change the policy in the Console.

- `sandbox_egress_restricted` (HTTP status 403)

  The request came from a Claude sandbox with restricted network access, which is not allowed to make this request. Send it from outside the sandbox, or from a sandbox with unrestricted network access.

- `external_key_changed` (HTTP status 409)

  The External Key changed while the request was validating it. Send the request again.

- `change_outcome_unknown` (HTTP status 503)

  Some of the request's changes may have been saved and others not. Send the same request again to finish it; changes already saved aren't repeated.
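
Three of the codes above say to send the request again. A minimal sketch of a retry loop for them follows; the helper names, the three-attempt cap, and the backoff delays are assumptions, not part of the API.

```bash
# Hypothetical helper: print error.details.error_code from a JSON body on stdin.
# Assumption: the body has at most one "error_code" key; a JSON parser is more robust.
error_code() {
  sed -n 's/.*"error_code": *"\([^"]*\)".*/\1/p'
}

# Hypothetical helper: succeed only for codes whose description says to resend.
is_retryable() {
  case "$1" in
    external_key_validation_timed_out | external_key_changed | change_outcome_unknown) return 0 ;;
    *) return 1 ;;
  esac
}

# Hypothetical helper: send the JSON body in $1 up to three times (an assumed cap),
# then print the last response body.
update_workspace() {
  attempt=1
  while :; do
    body=$(curl -sS "https://api.anthropic.com/v1/organizations/workspaces/$WORKSPACE_ID" \
      -H 'Content-Type: application/json' \
      -H 'anthropic-version: 2026-10-21' \
      -H "Authorization: Bearer $ANTHROPIC_API_KEY" \
      -d "$1")
    code=$(printf '%s\n' "$body" | error_code)
    if is_retryable "$code" && [ "$attempt" -lt 3 ]; then
      sleep "$attempt" # assumed backoff: 1 second, then 2 seconds
      attempt=$((attempt + 1))
    else
      printf '%s\n' "$body"
      return 0
    fi
  done
}
```

For example, `update_workspace '{"name": "Workspace Name"}'` resends the identical body on each attempt, which is what `change_outcome_unknown` asks for.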

### Example

```bash
curl https://api.anthropic.com/v1/organizations/workspaces/$WORKSPACE_ID \
    -H 'Content-Type: application/json' \
    -H 'anthropic-version: 2026-10-21' \
    -H "Authorization: Bearer $ANTHROPIC_API_KEY" \
    -d '{
          "display_color": "#6C5BB9",
          "external_key_id": "ekey_01SDCCSbTxrXDpWc1phhtcfK",
          "name": "Workspace Name",
          "tags": {
            "env": "prod",
            "team": "platform"
          },
          "user_profile_id": "uprof_01SDCCSbTxrXDpWc1phhtcfK"
        }'
```

#### Response (200)

```json
{
  "id": "wrkspc_01AbCdEfGhJkLmNpQrStUvWx",
  "archived_at": "2024-11-01T23:59:27.427722Z",
  "compartment_id": "f8a7b6c5-4d3e-4f1a-8b9c-0d1e2f3a4b5c",
  "created_at": "2024-10-30T23:58:27.427722Z",
  "data_residency": {
    "allowed_inference_geos": "unrestricted",
    "default_inference_geo": "global",
    "workspace_geo": "us"
  },
  "display_color": "#6C5BB9",
  "external_key_id": "ekey_01SDCCSbTxrXDpWc1phhtcfK",
  "name": "Workspace Name",
  "tags": {
    "env": "prod",
    "team": "platform"
  },
  "type": "workspace",
  "user_profile_id": "uprof_01SDCCSbTxrXDpWc1phhtcfK"
}
```

### Example (Claude Platform on AWS)

```bash
curl https://aws-external-anthropic.$AWS_REGION.api.aws/v1/organizations/workspaces/$WORKSPACE_ID \
    -H 'Content-Type: application/json' \
    -H 'anthropic-version: 2026-10-21' \
    --aws-sigv4 "aws:amz:$AWS_REGION:aws-external-anthropic" \
    --user "$AWS_ACCESS_KEY_ID:$AWS_SECRET_ACCESS_KEY" \
    -H "x-amz-security-token: $AWS_SESSION_TOKEN" \
    -H "anthropic-workspace-id: $ANTHROPIC_AWS_WORKSPACE_ID" \
    -d '{
          "display_color": "#6C5BB9",
          "external_key_id": "ekey_01SDCCSbTxrXDpWc1phhtcfK",
          "name": "Workspace Name",
          "tags": {
            "env": "prod",
            "team": "platform"
          },
          "user_profile_id": "uprof_01SDCCSbTxrXDpWc1phhtcfK"
        }'
```

### Example (Google Cloud, Anthropic managed)

```bash
curl https://claude.googleapis.com/v1/projects/$ANTHROPIC_GOOGLE_CLOUD_PROJECT/locations/global/claudeOrganization/invoke/v1/organizations/workspaces/$WORKSPACE_ID \
    -H 'Content-Type: application/json' \
    -H 'anthropic-version: 2026-10-21' \
    -H "Authorization: Bearer $(gcloud auth application-default print-access-token)" \
    -d '{
          "display_color": "#6C5BB9",
          "external_key_id": "ekey_01SDCCSbTxrXDpWc1phhtcfK",
          "name": "Workspace Name",
          "tags": {
            "env": "prod",
            "team": "platform"
          },
          "user_profile_id": "uprof_01SDCCSbTxrXDpWc1phhtcfK"
        }'
```

## Archive Workspace

**POST** `/v1/organizations/workspaces/{workspace_id}/archive`

Archive Workspace

### Path parameters

- `workspace_id: string`

  ID of the Workspace.

### Headers

- `"anthropic-version": optional string`

  The version of the Claude API you want to use.

  Read more about versioning and our version history [here](https://platform.claude.com/docs/en/api/versioning?sdk=http).

### Returns

- `Workspace object`

  - `type: "workspace"`

    Object type.

    For Workspaces, this is always `"workspace"`.

    default: workspace

  - `id: string`

    ID of the Workspace.

  - `archived_at: string or null`

    RFC 3339 datetime string indicating when the Workspace was archived, or `null` if the Workspace is not archived.

    format: date-time

  - `compartment_id: string`

    Identifier for this Workspace's encryption compartment. When you configure an
    AWS KMS customer-managed encryption key (CMEK) that isn't bound to a user
    profile, reference this value in your KMS key-policy condition so the key is
    scoped to this compartment. On GCP and Azure, Anthropic enforces the compartment
    binding automatically; you do not need to reference this value in your key
    configuration. See the CMEK integration guide for the required key
    configuration. Unless your organization is on Claude Platform on AWS, that
    configuration includes a separate value used during key validation. On Claude
    Platform on AWS there is no separate validation value: your organization's own
    key is validated against this Workspace's `compartment_id` when the key is
    attached. If the key policy uses the compartment condition, add this value to
    the policy before attaching the key.

  - `created_at: string`

    RFC 3339 datetime string indicating when the Workspace was created.

    format: date-time

  - `data_residency: DataResidency`

    Data residency configuration.

    - `allowed_inference_geos: array of AllowedInferenceGeo or "unrestricted"`

      Permitted inference geo values. `"unrestricted"` means all geos are allowed.

      - `Geos = array of AllowedInferenceGeo`

        - `"global"`

        - `"us"`

      - `"unrestricted"`

    - `default_inference_geo: "global" or "us"`

      Default inference geo applied when requests omit the parameter.

      - `"global"`

      - `"us"`

    - `workspace_geo: "us"`

      Geographic region for workspace data storage. Immutable after creation.

  - `display_color: string`

    Hex color code representing the Workspace in the Anthropic Console.

  - `external_key_id: string or null`

    ID of the customer-managed encryption key (CMEK) configuration to use for this
    Workspace. Setting this field requires CMEK to be enabled for your
    organization. When set, data stored for this Workspace is encrypted with the
    referenced key. Create key configurations with the External Keys API. On
    Claude Platform on AWS the value for an AWS KMS key is the key's ARN, and your
    organization's own key must be a single-Region key in the same Region as the
    Workspace. If that key is outside the Workspace's AWS account, it can be attached
    only by updating an active Workspace. On that platform the key is validated
    against this Workspace when it is attached, so a key-policy problem is reported
    as an error on the request that attaches the key. This field is write-once: once
    a key is attached to a Workspace, it cannot be detached or replaced. To rotate
    key material, rotate the underlying key on your cloud KMS; the `external_key_id`
    stays the same.

  - `name: string`

    Name of the Workspace.

  - `tags: map[string]`

    User-defined tags as string key-value pairs. Keys may not begin with `anthropic`.

  - `user_profile_id: string or null`

    ID of the user profile attached to the Workspace, or `null` if it has none. Every inference request through a Workspace that has a user profile must name that profile.

### Errors

Any method can also return the general [HTTP errors](https://platform.claude.com/docs/en/api/errors?sdk=http).

Each code below is the value of `error.details.error_code` in the response body.

- `sandbox_egress_restricted` (HTTP status 403)

  The request came from a Claude sandbox with restricted network access, which is not allowed to make this request. Send it from outside the sandbox, or from a sandbox with unrestricted network access.

- `storage_attached_during_archive` (HTTP status 409)

  The Workspace was archived, but External Storage was attached to it during the archive and is still attached. To detach it, archive the Workspace again as a caller with the `data-controls:external-storage:attach` permission.
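
The recovery for `storage_attached_during_archive` can be sketched as a second archive call made with different credentials. The helper names and `STORAGE_ADMIN_API_KEY` are hypothetical; the sketch assumes that variable holds a credential for a caller with the `data-controls:external-storage:attach` permission.

```bash
# Hypothetical helper: archive the Workspace using the credential in $1.
archive_workspace() {
  curl -sS "https://api.anthropic.com/v1/organizations/workspaces/$WORKSPACE_ID/archive" \
    -X POST \
    -H 'Content-Length: 0' \
    -H 'anthropic-version: 2026-10-21' \
    -H "Authorization: Bearer $1"
}

# Hypothetical helper: archive once, and archive again only if storage is still attached.
archive_and_detach() {
  body=$(archive_workspace "$ANTHROPIC_API_KEY")
  case "$body" in
    *'"storage_attached_during_archive"'*)
      # Assumption: STORAGE_ADMIN_API_KEY has data-controls:external-storage:attach.
      body=$(archive_workspace "$STORAGE_ADMIN_API_KEY")
      ;;
  esac
  printf '%s\n' "$body"
}
```

Using the more privileged credential only for the second call keeps routine archives on the regular key.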

### Example

```bash
curl https://api.anthropic.com/v1/organizations/workspaces/$WORKSPACE_ID/archive \
    -X POST \
    -H 'Content-Length: 0' \
    -H 'anthropic-version: 2026-10-21' \
    -H "Authorization: Bearer $ANTHROPIC_API_KEY"
```

#### Response (200)

```json
{
  "id": "wrkspc_01AbCdEfGhJkLmNpQrStUvWx",
  "archived_at": "2024-11-01T23:59:27.427722Z",
  "compartment_id": "f8a7b6c5-4d3e-4f1a-8b9c-0d1e2f3a4b5c",
  "created_at": "2024-10-30T23:58:27.427722Z",
  "data_residency": {
    "allowed_inference_geos": "unrestricted",
    "default_inference_geo": "global",
    "workspace_geo": "us"
  },
  "display_color": "#6C5BB9",
  "external_key_id": "ekey_01SDCCSbTxrXDpWc1phhtcfK",
  "name": "Workspace Name",
  "tags": {
    "env": "prod",
    "team": "platform"
  },
  "type": "workspace",
  "user_profile_id": "uprof_01SDCCSbTxrXDpWc1phhtcfK"
}
```

### Example (Claude Platform on AWS)

```bash
curl https://aws-external-anthropic.$AWS_REGION.api.aws/v1/organizations/workspaces/$WORKSPACE_ID/archive \
    -X POST \
    -H 'anthropic-version: 2026-10-21' \
    --aws-sigv4 "aws:amz:$AWS_REGION:aws-external-anthropic" \
    --user "$AWS_ACCESS_KEY_ID:$AWS_SECRET_ACCESS_KEY" \
    -H "x-amz-security-token: $AWS_SESSION_TOKEN" \
    -H "anthropic-workspace-id: $ANTHROPIC_AWS_WORKSPACE_ID"
```

### Example (Google Cloud, Anthropic managed)

```bash
curl https://claude.googleapis.com/v1/projects/$ANTHROPIC_GOOGLE_CLOUD_PROJECT/locations/global/claudeOrganization/invoke/v1/organizations/workspaces/$WORKSPACE_ID/archive \
    -X POST \
    -H 'Content-Length: 0' \
    -H 'anthropic-version: 2026-10-21' \
    -H "Authorization: Bearer $(gcloud auth application-default print-access-token)"
```

## Domain types

### Allowed Inference Geo

- `AllowedInferenceGeo = "global" or "us"`

  - `"global"`

  - `"us"`

### BAA Confirmation Required Error Details

- `BAAConfirmationRequiredErrorDetails object`

  - `error_code: "baa_confirmation_required"`

### Data Residency

- `DataResidency object`

  - `allowed_inference_geos: array of AllowedInferenceGeo or "unrestricted"`

    Permitted inference geo values. `"unrestricted"` means all geos are allowed.

    - `Geos = array of AllowedInferenceGeo`

      - `"global"`

      - `"us"`

    - `"unrestricted"`

  - `default_inference_geo: "global" or "us"`

    Default inference geo applied when requests omit the parameter.

    - `"global"`

    - `"us"`

  - `workspace_geo: "us"`

    Geographic region for workspace data storage. Immutable after creation.

### Data Residency Create Config

- `DataResidencyCreateConfig object`

  - `allowed_inference_geos: optional array of AllowedInferenceGeo or "unrestricted" or null`

    Permitted inference geo values. Use the string `"unrestricted"` to allow all geos, or pass a list of specific geos. Defaults to `"unrestricted"` if omitted.

    - `Geos = array of AllowedInferenceGeo`

      - `"global"`

      - `"us"`

    - `"unrestricted"`

  - `default_inference_geo: optional "global" or "us" or null`

    Default inference geo applied when requests omit the parameter. Defaults to `"global"` if omitted. Must be a member of `allowed_inference_geos` unless `allowed_inference_geos` is `"unrestricted"`.

    - `"global"`

    - `"us"`

  - `workspace_geo: optional "us" or null`

    Geographic region for workspace data storage. Immutable after creation. Defaults to `"us"` if omitted.
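
The defaults and the membership rule above interact, so a client-side check before creating a Workspace may be useful. In this minimal sketch, the `check_geos` helper is hypothetical.

```bash
# Hypothetical helper. Usage: check_geos DEFAULT_GEO [ALLOWED_GEO...]
# Pass "" as DEFAULT_GEO when default_inference_geo is omitted.
check_geos() {
  default_geo=${1:-global} # an omitted default_inference_geo becomes "global"
  shift
  # An omitted allowed_inference_geos becomes "unrestricted", which allows any default.
  if [ "$#" -eq 0 ]; then
    return 0
  fi
  for geo in "$@"; do
    if [ "$geo" = unrestricted ] || [ "$geo" = "$default_geo" ]; then
      return 0
    fi
  done
  return 1
}

# Allowing only "us" while omitting the default fails this check
# because "global" is not in the list.
check_geos "" us || echo 'set default_inference_geo to "us"'
```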

### Data Residency Update Config

- `DataResidencyUpdateConfig object`

  - `allowed_inference_geos: optional array of AllowedInferenceGeo or "unrestricted" or null`

    Permitted inference geo values. Use `"unrestricted"` to allow all geos, or pass a list of specific geos.

    - `Geos = array of AllowedInferenceGeo`

      - `"global"`

      - `"us"`

    - `"unrestricted"`

  - `default_inference_geo: optional "global" or "us" or null`

    Default inference geo applied when requests omit the parameter. Must be a member of `allowed_inference_geos` unless `allowed_inference_geos` is `"unrestricted"`.

    - `"global"`

    - `"us"`

### Key Profile Mismatch Error Details

- `KeyProfileMismatchErrorDetails object`

  - `error_code: "key_profile_mismatch"`

### No Billing Workspace Role

- `NoBillingWorkspaceRole = "workspace_admin" or "workspace_developer" or "workspace_restricted_developer" or "workspace_user"`

  - `"workspace_admin"`

  - `"workspace_developer"`

  - `"workspace_restricted_developer"`

  - `"workspace_user"`

### Storage Attached During Archive Error Details

- `StorageAttachedDuringArchiveErrorDetails object`

  - `error_code: "storage_attached_during_archive"`

### Storage Profile Mismatch Error Details

- `StorageProfileMismatchErrorDetails object`

  - `error_code: "storage_profile_mismatch"`

  - `field: string`

    The storage setting that doesn't match the Workspace's user profile.

### User Profile Cleared Error Details

- `UserProfileClearedErrorDetails object`

  - `error_code: "user_profile_cleared"`

### Workspace

- `Workspace object`

  - `type: "workspace"`

    Object type.

    For Workspaces, this is always `"workspace"`.

    default: workspace

  - `id: string`

    ID of the Workspace.

  - `archived_at: string or null`

    RFC 3339 datetime string indicating when the Workspace was archived, or `null` if the Workspace is not archived.

    format: date-time

  - `compartment_id: string`

    Identifier for this Workspace's encryption compartment. When you configure an
    AWS KMS customer-managed encryption key (CMEK) that isn't bound to a user
    profile, reference this value in your KMS key-policy condition so the key is
    scoped to this compartment. On GCP and Azure, Anthropic enforces the compartment
    binding automatically; you do not need to reference this value in your key
    configuration. See the CMEK integration guide for the required key
    configuration. Unless your organization is on Claude Platform on AWS, that
    configuration includes a separate value used during key validation. On Claude
    Platform on AWS there is no separate validation value: your organization's own
    key is validated against this Workspace's `compartment_id` when the key is
    attached. If the key policy uses the compartment condition, add this value to
    the policy before attaching the key.

  - `created_at: string`

    RFC 3339 datetime string indicating when the Workspace was created.

    format: date-time

  - `data_residency: DataResidency`

    Data residency configuration.

    - `allowed_inference_geos: array of AllowedInferenceGeo or "unrestricted"`

      Permitted inference geo values. `"unrestricted"` means all geos are allowed.

      - `Geos = array of AllowedInferenceGeo`

        - `"global"`

        - `"us"`

      - `"unrestricted"`

    - `default_inference_geo: "global" or "us"`

      Default inference geo applied when requests omit the parameter.

      - `"global"`

      - `"us"`

    - `workspace_geo: "us"`

      Geographic region for workspace data storage. Immutable after creation.

  - `display_color: string`

    Hex color code representing the Workspace in the Anthropic Console.

  - `external_key_id: string or null`

    ID of the customer-managed encryption key (CMEK) configuration to use for this
    Workspace. Setting this field requires CMEK to be enabled for your
    organization. When set, data stored for this Workspace is encrypted with the
    referenced key. Create key configurations with the External Keys API. On
    Claude Platform on AWS the value for an AWS KMS key is the key's ARN, and your
    organization's own key must be a single-Region key in the same Region as the
    Workspace. If that key is outside the Workspace's AWS account, it can be attached
    only by updating an active Workspace. On that platform the key is validated
    against this Workspace when it is attached, so a key-policy problem is reported
    as an error on the request that attaches the key. This field is write-once: once
    a key is attached to a Workspace, it cannot be detached or replaced. To rotate
    key material, rotate the underlying key on your cloud KMS; the `external_key_id`
    stays the same.

  - `name: string`

    Name of the Workspace.

  - `tags: map[string]`

    User-defined tags as string key-value pairs. Keys may not begin with `anthropic`.

  - `user_profile_id: string or null`

    ID of the user profile attached to the Workspace, or `null` if it has none. Every inference request through a Workspace that has a user profile must name that profile.

### Workspace Created Incomplete Error Details

- `WorkspaceCreatedIncompleteErrorDetails object`

  - `error_code: "workspace_created_incomplete"`

  - `workspace_id: string`

    ID of the Workspace the request created.

### Workspace Member

- `WorkspaceMember object`

  - `type: "workspace_member"`

    Object type.

    For Workspace Members, this is always `"workspace_member"`.

    default: workspace_member

  - `user_id: string`

    ID of the User.

  - `workspace_id: string`

    ID of the Workspace.

  - `workspace_role: WorkspaceRole`

    Role of the Workspace Member.

    - `"workspace_admin"`

    - `"workspace_billing"`

    - `"workspace_developer"`

    - `"workspace_restricted_developer"`

    - `"workspace_user"`

### Workspace Member Limit Exceeded Error Details

- `WorkspaceMemberLimitExceededErrorDetails object`

  - `error_code: "workspace_member_limit_exceeded"`

### Workspace Policy Field

- `WorkspacePolicyField = "external_key_id"`

### Workspace Policy Violation Error Details

- `WorkspacePolicyViolationErrorDetails object`

  - `error_code: "workspace_policy_violation"`

  - `field: WorkspacePolicyField`

    The request field the broken rule applies to. Other values may be returned.

### Workspace Role

- `WorkspaceRole = "workspace_admin" or "workspace_billing" or "workspace_developer" or 2 more`

  - `"workspace_admin"`

  - `"workspace_billing"`

  - `"workspace_developer"`

  - `"workspace_restricted_developer"`

  - `"workspace_user"`

## Errors

### baa_confirmation_required

HTTP status 400

- `error_code: "baa_confirmation_required"`

  The organization has a Business Associate Agreement (BAA), which does not cover Enterprise Frontier Safeguards, so the request changed nothing. Make the change in the Claude Console and confirm that no protected health information (PHI) will be sent to the Workspace.

  - `details: BAAConfirmationRequiredErrorDetails`

    - `error_code: "baa_confirmation_required"`

### key_profile_mismatch

HTTP status 400

- `error_code: "key_profile_mismatch"`

  After this request, the External Key and the Workspace would not have the same user profile. A key and its Workspace must have the same user profile, or both must have none.

  - `details: KeyProfileMismatchErrorDetails`

    - `error_code: "key_profile_mismatch"`

### storage_profile_mismatch

HTTP status 400

- `error_code: "storage_profile_mismatch"`

  The Workspace's storage doesn't match its user profile. The Workspace and its storage must have the same user profile, or both must have none.

  - `details: StorageProfileMismatchErrorDetails`

    - `error_code: "storage_profile_mismatch"`

    - `field: string`

      The storage setting that doesn't match the Workspace's user profile.

### user_profile_cleared

HTTP status 400

- `error_code: "user_profile_cleared"`

  The Workspace's user profile was deleted earlier, which removed it from the Workspace, and no user profile can be attached to that Workspace again. Create a new Workspace for the user profile.

  - `details: UserProfileClearedErrorDetails`

    - `error_code: "user_profile_cleared"`

### workspace_member_limit_exceeded

HTTP status 400

- `error_code: "workspace_member_limit_exceeded"`

  The Workspace has reached the member limit that Anthropic set for it.

  - `details: WorkspaceMemberLimitExceededErrorDetails`

    - `error_code: "workspace_member_limit_exceeded"`

### workspace_policy_violation

HTTP status 400

- `error_code: "workspace_policy_violation"`

  The request breaks the organization's Workspace Policy. The error's `message` says which rule it broke; an organization admin can see and change the policy in the Console.

  - `details: WorkspacePolicyViolationErrorDetails`

    - `error_code: "workspace_policy_violation"`

    - `field: WorkspacePolicyField`

      The request field the broken rule applies to. Other values may be returned.

### storage_attached_during_archive

HTTP status 409

- `error_code: "storage_attached_during_archive"`

  The Workspace was archived, but External Storage was attached to it during the archive and is still attached. To detach it, archive the Workspace again as a caller with the `data-controls:external-storage:attach` permission.

  - `details: StorageAttachedDuringArchiveErrorDetails`

    - `error_code: "storage_attached_during_archive"`

### workspace_created_incomplete

HTTP status 503

- `error_code: "workspace_created_incomplete"`

  The Workspace was created, but some of what the request asked for did not take effect or may not have taken effect. Don't send the create request again. The error's `message` says what to do with the Workspace identified by `workspace_id`.

  - `details: WorkspaceCreatedIncompleteErrorDetails`

    - `error_code: "workspace_created_incomplete"`

    - `workspace_id: string`

      ID of the Workspace the request created.
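
Because the Workspace already exists when this error is returned, a client should keep the returned ID instead of retrying the create. A minimal sketch follows; the helper name is hypothetical, and the sample body is an abbreviated illustration that includes only the `error.details` fields listed above.

```bash
# Hypothetical helper: print details.workspace_id when the body in $1 reports
# workspace_created_incomplete, and print nothing otherwise.
# Assumption: the body has one "workspace_id" key; a JSON parser is more robust.
incomplete_workspace_id() {
  case "$1" in
    *'"workspace_created_incomplete"'*)
      printf '%s\n' "$1" | sed -n 's/.*"workspace_id": *"\([^"]*\)".*/\1/p'
      ;;
  esac
}

# Abbreviated, illustrative error body; real responses include other fields.
body='{"error":{"details":{"error_code":"workspace_created_incomplete","workspace_id":"wrkspc_01AbCdEfGhJkLmNpQrStUvWx"}}}'

incomplete_workspace_id "$body" # prints wrkspc_01AbCdEfGhJkLmNpQrStUvWx
```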

## Workspaces › Rate Limits

### List Workspace Rate Limits

**GET** `/v1/organizations/workspaces/{workspace_id}/rate_limits`

List a workspace's rate limits.

By default, returns only the groups and limiter types that have a
workspace-level override. With `include_inherited=true`, returns every
group with organization-level limits the workspace can see, listing for
each the values it inherits from the organization as well as its own
overrides. Each value's `source` says whether it is inherited or an override.

When `limit` is omitted, every matching entry is returned in a single
page; when `limit` truncates the result, follow `next_page` to fetch
the remaining entries.
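
Following the cursor can be sketched as a loop that passes each response's `next_page` back as the `page` query parameter. The `list_rate_limits` helper and the page size of 100 are assumptions for illustration.

```bash
# Hypothetical helper: print every page of rate limits, one response body per page.
list_rate_limits() {
  set -- # extra curl arguments; the first request sends no cursor
  while :; do
    # -G sends the --data-urlencode values as a query string; 100 is an assumed page size.
    body=$(curl -sS --fail -G \
      "https://api.anthropic.com/v1/organizations/workspaces/$WORKSPACE_ID/rate_limits" \
      -H 'anthropic-version: 2026-10-21' \
      -H "Authorization: Bearer $ANTHROPIC_API_KEY" \
      --data-urlencode 'include_inherited=true' \
      --data-urlencode 'limit=100' \
      "$@") || return 1
    printf '%s\n' "$body"
    # The pattern matches only a string cursor, so a null next_page yields "".
    # Assumption: the cursor has no escaped quotes; a JSON parser is more robust.
    page=$(printf '%s\n' "$body" | sed -n 's/.*"next_page": *"\([^"]*\)".*/\1/p')
    if [ -z "$page" ]; then
      return 0
    fi
    set -- --data-urlencode "page=$page"
  done
}
```

The cursor is opaque, so the sketch URL-encodes it and passes it back unchanged.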

#### Path parameters

- `workspace_id: string`

  The ID of the workspace.

#### Query parameters

- `group_type: optional "batch" or "files" or "model_group" or 3 more`

  Filter by group type.

  - `"batch"`

  - `"files"`

  - `"model_group"`

  - `"skills"`

  - `"token_count"`

  - `"web_search"`

- `include_inherited: optional boolean`

  Also list the limiter values the workspace inherits from the organization, including groups with no workspace-level override.

  default: false

- `limit: optional number`

  Maximum number of items to return per page. Ranges from `1` to `1000`.

  When omitted, every remaining entry is returned in a single page and `next_page` is `null`.

  minimum: 1, maximum: 1000

- `page: optional string`

  Opaque cursor from a previous response's `next_page`.

#### Headers

- `"anthropic-version": optional string`

  The version of the Claude API you want to use.

  Read more about versioning and our version history [here](https://platform.claude.com/docs/en/api/versioning?sdk=http).

#### Returns

- `data: array of WorkspaceRateLimit`

  Rate-limit entries for the workspace: one per group with at least one override, or, with `include_inherited` set to `true`, one per group the workspace can see that has organization-level limits.

  - `type: "workspace_rate_limit"`

    Object type. Always `workspace_rate_limit` for workspace rate-limit entries.

    default: workspace_rate_limit

  - `group: OrganizationRateLimitModelGroup or OrganizationRateLimitBatchGroup or OrganizationRateLimitTokenCountGroup or 3 more`

    The rate-limit group this entry's limits apply to.

    - `OrganizationRateLimitModelGroup object`

      - `type: "model_group"`

        Always `model_group`: a family of models.

        default: model_group

      - `id: string`

        Opaque identifier of the rate-limit group (for example, `rlg_01VPTCmyiu5ZLsWkcxYG2pY8`). It is the same in every organization and never changes, unlike the entry's own identifier, which differs per organization.

      - `display_name: string`

        Human-readable name of the model group (for example, `Claude Sonnet 4.x`). For display only; it may change.

    - `OrganizationRateLimitBatchGroup object`

      - `type: "batch"`

        Always `batch`: the Message Batches API.

        default: batch

      - `id: string`

        Opaque identifier of the rate-limit group (for example, `rlg_01VPTCmyiu5ZLsWkcxYG2pY8`). It is the same in every organization and never changes, unlike the entry's own identifier, which differs per organization.

    - `OrganizationRateLimitTokenCountGroup object`

      - `type: "token_count"`

        Always `token_count`: the Token Count API.

        default: token_count

      - `id: string`

        Opaque identifier of the rate-limit group (for example, `rlg_01VPTCmyiu5ZLsWkcxYG2pY8`). It is the same in every organization and never changes, unlike the entry's own identifier, which differs per organization.

    - `OrganizationRateLimitFilesGroup object`

      - `type: "files"`

        Always `files`: the Files API.

        default: files

      - `id: string`

        Opaque identifier of the rate-limit group (for example, `rlg_01VPTCmyiu5ZLsWkcxYG2pY8`). It is the same in every organization and never changes, unlike the entry's own identifier, which differs per organization.

    - `OrganizationRateLimitSkillsGroup object`

      - `type: "skills"`

        Always `skills`: the Skills API.

        default: skills

      - `id: string`

        Opaque identifier of the rate-limit group (for example, `rlg_01VPTCmyiu5ZLsWkcxYG2pY8`). It is the same in every organization and never changes, unlike the entry's own identifier, which differs per organization.

    - `OrganizationRateLimitWebSearchGroup object`

      - `type: "web_search"`

        Always `web_search`: the Messages API web search tool.

        default: web_search

      - `id: string`

        Opaque identifier of the rate-limit group (for example, `rlg_01VPTCmyiu5ZLsWkcxYG2pY8`). It is the same in every organization and never changes, unlike the entry's own identifier, which differs per organization.

  - `limits: array of WorkspaceRateLimitValue`

    The workspace's limiter values for this group. By default only the limiter types with a workspace-level override are listed. With `include_inherited` set to `true`, the limiter types the workspace inherits from the organization are listed too, each marked by `source`.

    - `type: string`

      The limiter type (for example, `requests_per_minute` or `input_tokens_per_minute_cache_aware`).

    - `org_limit: number or null`

      The organization-level value for the same limiter type, for reference. `null` when the organization has no limit configured for this limiter type.

    - `source: WorkspaceRateLimitWorkspaceSource or WorkspaceRateLimitOrganizationSource`

      Where `value` comes from. `organization` values are listed only when `include_inherited` is `true`, and then `value` equals `org_limit`.

      - `WorkspaceRateLimitWorkspaceSource object`

        - `type: "workspace"`

          Always `workspace`: a workspace-level override is stored.

          default: workspace

      - `WorkspaceRateLimitOrganizationSource object`

        - `type: "organization"`

          Always `organization`: no workspace-level override is stored, so the organization's value applies.

          default: organization

    - `value: number`

      The workspace's value for this limiter type: the workspace-level override when `source.type` is `workspace`, otherwise the organization's value.

  - `models: array of string or null`

    Model names this entry's limits apply to, including aliases. `null` when `group.type` is not `"model_group"`. The list covers the models this workspace has access to, so it can differ between workspaces.

  - `rate_limit_id: string`

    The `id` of the organization's rate-limit entry that this entry applies to.

  - `workspace_id: string`

    ID of the Workspace this entry applies to.

- `next_page: string or null`

  Opaque cursor for the next page of results, or `null` when no entries remain beyond this response.

#### Example

```bash
curl https://api.anthropic.com/v1/organizations/workspaces/$WORKSPACE_ID/rate_limits \
    -H 'anthropic-version: 2026-10-21' \
    -H "Authorization: Bearer $ANTHROPIC_API_KEY"
```

##### Response (200)

```json
{
  "data": [
    {
      "group": {
        "id": "id",
        "display_name": "display_name",
        "type": "model_group"
      },
      "limits": [
        {
          "org_limit": 0,
          "source": {
            "type": "workspace"
          },
          "type": "type",
          "value": 0
        }
      ],
      "models": [
        "string"
      ],
      "rate_limit_id": "rate_limit_id",
      "type": "workspace_rate_limit",
      "workspace_id": "workspace_id"
    }
  ],
  "next_page": "next_page"
}
```

#### Example (Claude Platform on AWS)

```bash
curl https://aws-external-anthropic.$AWS_REGION.api.aws/v1/organizations/workspaces/$WORKSPACE_ID/rate_limits \
    -H 'anthropic-version: 2026-10-21' \
    --aws-sigv4 "aws:amz:$AWS_REGION:aws-external-anthropic" \
    --user "$AWS_ACCESS_KEY_ID:$AWS_SECRET_ACCESS_KEY" \
    -H "x-amz-security-token: $AWS_SESSION_TOKEN" \
    -H "anthropic-workspace-id: $ANTHROPIC_AWS_WORKSPACE_ID"
```

#### Example (Google Cloud, Anthropic managed)

```bash
curl https://claude.googleapis.com/v1/projects/$ANTHROPIC_GOOGLE_CLOUD_PROJECT/locations/global/claudeOrganization/invoke/v1/organizations/workspaces/$WORKSPACE_ID/rate_limits \
    -H 'anthropic-version: 2026-10-21' \
    -H "Authorization: Bearer $(gcloud auth application-default print-access-token)"
```

### Set Workspace Rate Limits

**POST** `/v1/organizations/workspaces/{workspace_id}/rate_limits/{rate_limit_id}`

Set or clear rate-limit overrides for one rate-limit group in a workspace.

Only the limiter types named in `limits` change: an integer `value` sets
that type's override and `null` clears it. Types not named keep their
current value. A value above the organization's own limit is stored, but
the organization limit still applies, so the lower of the two is
enforced.
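
The enforced value for one limiter type can be sketched as the lower of the two limits. The `enforced_limit` helper and the numbers are hypothetical.

```bash
# Hypothetical helper. Usage: enforced_limit WORKSPACE_OVERRIDE ORG_LIMIT
# Pass "null" for an override that is not set.
enforced_limit() {
  if [ "$1" = null ]; then
    echo "$2" # no override: the organization limit applies
  elif [ "$1" -lt "$2" ]; then
    echo "$1" # the override is the lower of the two limits
  else
    echo "$2" # an override above the organization limit is stored but not enforced
  fi
}

enforced_limit 500 1000  # prints 500
enforced_limit 2000 1000 # prints 1000
enforced_limit null 1000 # prints 1000
```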

Returns the targeted group's entry with this request applied, in the shape
`GET /v1/organizations/workspaces/{workspace_id}/rate_limits` returns.
Changes take effect within about an hour.
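
A single request can set one override and clear another. In this minimal sketch, the helper name and the value `500` are hypothetical, and `RATE_LIMIT_ID` is assumed to hold a `rate_limit_id` returned by the list endpoint.

```bash
# Hypothetical helper: set the requests_per_minute override to 500 (an assumed
# value) and clear the output_tokens_per_minute override. Limiter types not
# named in the body keep their current value.
# Assumption: RATE_LIMIT_ID holds a rate_limit_id from the list endpoint.
set_and_clear_limits() {
  curl -sS "https://api.anthropic.com/v1/organizations/workspaces/$WORKSPACE_ID/rate_limits/$RATE_LIMIT_ID" \
    -H 'Content-Type: application/json' \
    -H 'anthropic-version: 2026-10-21' \
    -H "Authorization: Bearer $ANTHROPIC_API_KEY" \
    -d '{
          "limits": [
            {"type": "requests_per_minute", "value": 500},
            {"type": "output_tokens_per_minute", "value": null}
          ]
        }'
}
```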

#### Path parameters

- `workspace_id: string`

  The ID of the workspace.

- `rate_limit_id: string`

  The `id` of the organization's rate-limit entry to set overrides for.

#### Headers

- `"anthropic-version": optional string`

  The version of the Claude API you want to use.

  Read more about versioning and our version history [here](https://platform.claude.com/docs/en/api/versioning?sdk=http).

#### Body parameters

- `limits: array of WorkspaceRateLimitUpdateValue`

  Limits to set or clear. Unspecified limit types are unchanged.

  minItems: 1, maxItems: 16

  - `type: WorkspaceRateLimitType`

    Rate limiter type. `input_tokens_per_minute` counts every input token, cache reads included. `input_tokens_per_minute_cache_aware` does not count cache reads, and on current models the organization's input-token limit usually has this type. A workspace limit of either type applies alongside the organization's limit, not in place of it. Because cache reads count toward an `input_tokens_per_minute` limit, it can reject requests that read mostly from the cache while the organization's limit still has room.

    - `"fast_itpmca"`

    - `"fast_otpm"`

    - `"input_tokens_per_minute"`

    - `"input_tokens_per_minute_cache_aware"`

    - `"output_tokens_per_minute"`

    - `"requests_per_minute"`

    - `"tokens_per_day"`

    - `"tokens_per_minute"`

    - `"tool_uses_per_second"`

  - `value: number or null`

    New limit value. Set to `null` to clear the workspace override and fall back to the organization limit.

    minimum: 0, maximum: 9007199254740991
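
The difference between the two input-token limiter types can be sketched with a little arithmetic. The helper and token counts below are hypothetical, and the sketch assumes input tokens split cleanly into cache reads and everything else.

```bash
# Hypothetical helper: prints the input tokens counted by a limiter type.
# Usage: counted_input_tokens TYPE OTHER_INPUT_TOKENS CACHE_READ_TOKENS
counted_input_tokens() {
  case $1 in
    input_tokens_per_minute) echo $(( $2 + $3 )) ;;       # cache reads count
    input_tokens_per_minute_cache_aware) echo "$2" ;;     # cache reads do not count
    *) echo "not an input-token limiter handled here: $1" >&2; return 2 ;;
  esac
}

counted_input_tokens input_tokens_per_minute 2000 48000              # prints 50000
counted_input_tokens input_tokens_per_minute_cache_aware 2000 48000  # prints 2000
```

With these numbers, a workspace `input_tokens_per_minute` limit of 40,000 would be exceeded by traffic that uses only 2,000 tokens of a cache-aware limit.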

#### Returns

- `WorkspaceRateLimit object`

  - `type: "workspace_rate_limit"`

    Object type. Always `workspace_rate_limit` for workspace rate-limit entries.

    default: workspace_rate_limit

  - `group: OrganizationRateLimitModelGroup or OrganizationRateLimitBatchGroup or OrganizationRateLimitTokenCountGroup or 3 more`

    The rate-limit group this entry's limits apply to.

    - `OrganizationRateLimitModelGroup object`

      - `type: "model_group"`

        Always `model_group`: a family of models.

        default: model_group

      - `id: string`

        Opaque identifier of the rate-limit group (for example, `rlg_01VPTCmyiu5ZLsWkcxYG2pY8`). It is the same in every organization and never changes, unlike the entry's own identifier, which differs per organization.

      - `display_name: string`

        Human-readable name of the model group (for example, `Claude Sonnet 4.x`). For display only; it may change.

    - `OrganizationRateLimitBatchGroup object`

      - `type: "batch"`

        Always `batch`: the Message Batches API.

        default: batch

      - `id: string`

        Opaque identifier of the rate-limit group (for example, `rlg_01VPTCmyiu5ZLsWkcxYG2pY8`). It is the same in every organization and never changes, unlike the entry's own identifier, which differs per organization.

    - `OrganizationRateLimitTokenCountGroup object`

      - `type: "token_count"`

        Always `token_count`: the Token Count API.

        default: token_count

      - `id: string`

        Opaque identifier of the rate-limit group (for example, `rlg_01VPTCmyiu5ZLsWkcxYG2pY8`). It is the same in every organization and never changes, unlike the entry's own identifier, which differs per organization.

    - `OrganizationRateLimitFilesGroup object`

      - `type: "files"`

        Always `files`: the Files API.

        default: files

      - `id: string`

        Opaque identifier of the rate-limit group (for example, `rlg_01VPTCmyiu5ZLsWkcxYG2pY8`). It is the same in every organization and never changes, unlike the entry's own identifier, which differs per organization.

    - `OrganizationRateLimitSkillsGroup object`

      - `type: "skills"`

        Always `skills`: the Skills API.

        default: skills

      - `id: string`

        Opaque identifier of the rate-limit group (for example, `rlg_01VPTCmyiu5ZLsWkcxYG2pY8`). It is the same in every organization and never changes, unlike the entry's own identifier, which differs per organization.

    - `OrganizationRateLimitWebSearchGroup object`

      - `type: "web_search"`

        Always `web_search`: the Messages API web search tool.

        default: web_search

      - `id: string`

        Opaque identifier of the rate-limit group (for example, `rlg_01VPTCmyiu5ZLsWkcxYG2pY8`). It is the same in every organization and never changes, unlike the entry's own identifier, which differs per organization.

  - `limits: array of WorkspaceRateLimitValue`

    The workspace's limiter values for this group. By default, only the limiter types with a workspace-level override are listed. When `include_inherited` is `true`, the limiter types the workspace inherits from the organization are also listed, and `source` identifies where each value comes from.

    - `type: string`

      The limiter type (for example, `requests_per_minute` or `input_tokens_per_minute_cache_aware`).

    - `org_limit: number or null`

      The organization-level value for the same limiter type, for reference. `null` when the organization has no limit configured for this limiter type.

    - `source: WorkspaceRateLimitWorkspaceSource or WorkspaceRateLimitOrganizationSource`

      Where `value` comes from. `organization` values are listed only when `include_inherited` is `true`, and then `value` equals `org_limit`.

      - `WorkspaceRateLimitWorkspaceSource object`

        - `type: "workspace"`

          Always `workspace`: a workspace-level override is stored.

          default: workspace

      - `WorkspaceRateLimitOrganizationSource object`

        - `type: "organization"`

          Always `organization`: no workspace-level override is stored, so the organization's value applies.

          default: organization

    - `value: number`

      The workspace's value for this limiter type: the workspace-level override when `source.type` is `workspace`, otherwise the organization's value.

  - `models: array of string or null`

    Model names this entry's limits apply to, including aliases. `null` when `group.type` is not `"model_group"`. The list covers the models this workspace has access to, so it can differ between workspaces.

  - `rate_limit_id: string`

    The `id` of the organization's rate-limit entry that this workspace entry applies to.

  - `workspace_id: string`

    ID of the Workspace this entry applies to.

#### Errors

Any method can also return the general [HTTP errors](https://platform.claude.com/docs/en/api/errors?sdk=http).

Each code below is the value of `error.details.error_code` in the response body.

- `sandbox_egress_restricted` (HTTP status 403)

  The request came from a Claude sandbox with restricted network access, which is not allowed to make this request. Send it from outside the sandbox, or from a sandbox with unrestricted network access.

#### Example

```bash
curl https://api.anthropic.com/v1/organizations/workspaces/$WORKSPACE_ID/rate_limits/$RATE_LIMIT_ID \
    -H 'Content-Type: application/json' \
    -H 'anthropic-version: 2026-10-21' \
    -H "Authorization: Bearer $ANTHROPIC_API_KEY" \
    -d '{
          "limits": [
            {
              "type": "fast_itpmca",
              "value": 0
            }
          ]
        }'
```

##### Response (200)

```json
{
  "group": {
    "id": "id",
    "display_name": "display_name",
    "type": "model_group"
  },
  "limits": [
    {
      "org_limit": 0,
      "source": {
        "type": "workspace"
      },
      "type": "type",
      "value": 0
    }
  ],
  "models": [
    "string"
  ],
  "rate_limit_id": "rate_limit_id",
  "type": "workspace_rate_limit",
  "workspace_id": "workspace_id"
}
```

#### Example (Claude Platform on AWS)

```bash
curl https://aws-external-anthropic.$AWS_REGION.api.aws/v1/organizations/workspaces/$WORKSPACE_ID/rate_limits/$RATE_LIMIT_ID \
    -H 'Content-Type: application/json' \
    -H 'anthropic-version: 2026-10-21' \
    --aws-sigv4 "aws:amz:$AWS_REGION:aws-external-anthropic" \
    --user "$AWS_ACCESS_KEY_ID:$AWS_SECRET_ACCESS_KEY" \
    -H "x-amz-security-token: $AWS_SESSION_TOKEN" \
    -H "anthropic-workspace-id: $ANTHROPIC_AWS_WORKSPACE_ID" \
    -d '{
          "limits": [
            {
              "type": "fast_itpmca",
              "value": 0
            }
          ]
        }'
```

## Workspaces › Members

### List Workspace Members

**GET** `/v1/organizations/workspaces/{workspace_id}/members`

List the members of a Workspace.

#### Path parameters

- `workspace_id: string`

  ID of the Workspace.

#### Query parameters

- `after_id: optional string`

  ID of the object to use as a cursor for pagination. When provided, returns the page of results immediately after this object.

- `before_id: optional string`

  ID of the object to use as a cursor for pagination. When provided, returns the page of results immediately before this object.

- `limit: optional number`

  Number of items to return per page.

  Defaults to `20`. Ranges from `1` to `1000`.

  default: 20, minimum: 1, maximum: 1000

#### Headers

- `"anthropic-version": optional string`

  The version of the Claude API you want to use.

  Read more about versioning and our version history [here](https://platform.claude.com/docs/en/api/versioning?sdk=http).

#### Returns

- `data: array of WorkspaceMember`

  - `type: "workspace_member"`

    Object type.

    For Workspace Members, this is always `"workspace_member"`.

    default: workspace_member

  - `user_id: string`

    ID of the User.

  - `workspace_id: string`

    ID of the Workspace.

  - `workspace_role: WorkspaceRole`

    Role of the Workspace Member.

    - `"workspace_admin"`

    - `"workspace_billing"`

    - `"workspace_developer"`

    - `"workspace_restricted_developer"`

    - `"workspace_user"`

- `first_id: string or null`

  First ID in the `data` list. Can be used as the `before_id` for the previous page.

- `has_more: boolean`

  Indicates whether there are more results in the requested page direction.

- `last_id: string or null`

  Last ID in the `data` list. Can be used as the `after_id` for the next page.
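
A minimal sketch of forward pagination passes each page's `last_id` as the next `after_id` until `has_more` is no longer `true`. The function name is hypothetical, and the `grep`/`sed` field extraction is a shortcut that assumes the response shape described above; a real JSON parser is more robust.

```bash
# Hypothetical helper: prints the user_id of every member, one per line.
list_all_member_ids() {
  after=""
  while :; do
    page=$(curl -sS --fail \
      "https://api.anthropic.com/v1/organizations/workspaces/$WORKSPACE_ID/members?limit=1000${after:+&after_id=$after}" \
      -H 'anthropic-version: 2026-10-21' \
      -H "Authorization: Bearer $ANTHROPIC_API_KEY") || return 1
    # Join the response into one line so the text tools can match fields.
    page=$(printf '%s' "$page" | tr -d '\n')

    printf '%s\n' "$page" | grep -o '"user_id"[[:space:]]*:[[:space:]]*"[^"]*"' | cut -d'"' -f4

    # Stop when there are no more results in this direction.
    printf '%s\n' "$page" | grep -Eq '"has_more"[[:space:]]*:[[:space:]]*true' || break
    after=$(printf '%s\n' "$page" | sed -n 's/.*"last_id"[[:space:]]*:[[:space:]]*"\([^"]*\)".*/\1/p')
    # Guard against looping forever if last_id is null.
    [ -n "$after" ] || break
  done
}
```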

#### Example

```bash
curl https://api.anthropic.com/v1/organizations/workspaces/$WORKSPACE_ID/members \
    -H 'anthropic-version: 2026-10-21' \
    -H "Authorization: Bearer $ANTHROPIC_API_KEY"
```

##### Response (200)

```json
{
  "data": [
    {
      "type": "workspace_member",
      "user_id": "user_01WxYzAbCdEfGhJkMnPqRsTu",
      "workspace_id": "wrkspc_01AbCdEfGhJkLmNpQrStUvWx",
      "workspace_role": "workspace_admin"
    }
  ],
  "first_id": "first_id",
  "has_more": true,
  "last_id": "last_id"
}
```

### Create Workspace Member

**POST** `/v1/organizations/workspaces/{workspace_id}/members`

Add a User to a Workspace with the given `workspace_role`.

#### Path parameters

- `workspace_id: string`

  ID of the Workspace.

#### Headers

- `"anthropic-version": optional string`

  The version of the Claude API you want to use.

  Read more about versioning and our version history [here](https://platform.claude.com/docs/en/api/versioning?sdk=http).

#### Body parameters

- `user_id: string`

  ID of the User.

- `workspace_role: NoBillingWorkspaceRole`

  Role of the new Workspace Member. Cannot be `workspace_billing`.

  - `"workspace_admin"`

  - `"workspace_developer"`

  - `"workspace_restricted_developer"`

  - `"workspace_user"`

#### Returns

- `WorkspaceMember object`

  - `type: "workspace_member"`

    Object type.

    For Workspace Members, this is always `"workspace_member"`.

    default: workspace_member

  - `user_id: string`

    ID of the User.

  - `workspace_id: string`

    ID of the Workspace.

  - `workspace_role: WorkspaceRole`

    Role of the Workspace Member.

    - `"workspace_admin"`

    - `"workspace_billing"`

    - `"workspace_developer"`

    - `"workspace_restricted_developer"`

    - `"workspace_user"`

#### Errors

Any method can also return the general [HTTP errors](https://platform.claude.com/docs/en/api/errors?sdk=http).

Each code below is the value of `error.details.error_code` in the response body.

- `workspace_member_limit_exceeded` (HTTP status 400)

  The workspace has reached the member limit that Anthropic set for it.

- `sandbox_egress_restricted` (HTTP status 403)

  The request came from a Claude sandbox with restricted network access, which is not allowed to make this request. Send it from outside the sandbox, or from a sandbox with unrestricted network access.
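
A client can branch on `error.details.error_code` to handle these cases. The sketch below uses a hypothetical function name and a trimmed sample body that shows only that field; the `sed` extraction assumes `error_code` appears once in the body.

```bash
# Hypothetical helper: prints a short hint for an error response body.
explain_error() {
  code=$(printf '%s' "$1" | tr -d '\n' |
    sed -n 's/.*"error_code"[[:space:]]*:[[:space:]]*"\([^"]*\)".*/\1/p')
  case $code in
    workspace_member_limit_exceeded) echo "workspace is at its member limit" ;;
    sandbox_egress_restricted) echo "send the request from outside the restricted sandbox" ;;
    *) echo "check the general HTTP errors" ;;
  esac
}

# Trimmed sample body (other fields omitted).
explain_error '{"error":{"details":{"error_code":"workspace_member_limit_exceeded"}}}'
# prints: workspace is at its member limit
```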

#### Example

```bash
curl https://api.anthropic.com/v1/organizations/workspaces/$WORKSPACE_ID/members \
    -H 'Content-Type: application/json' \
    -H 'anthropic-version: 2026-10-21' \
    -H "Authorization: Bearer $ANTHROPIC_API_KEY" \
    -d '{
          "user_id": "user_01WxYzAbCdEfGhJkMnPqRsTu",
          "workspace_role": "workspace_admin"
        }'
```

##### Response (200)

```json
{
  "type": "workspace_member",
  "user_id": "user_01WxYzAbCdEfGhJkMnPqRsTu",
  "workspace_id": "wrkspc_01AbCdEfGhJkLmNpQrStUvWx",
  "workspace_role": "workspace_admin"
}
```

### Get Workspace Member

**GET** `/v1/organizations/workspaces/{workspace_id}/members/{user_id}`

Retrieve a User's membership in a Workspace.

#### Path parameters

- `workspace_id: string`

  ID of the Workspace.

- `user_id: string`

  ID of the User.

#### Headers

- `"anthropic-version": optional string`

  The version of the Claude API you want to use.

  Read more about versioning and our version history [here](https://platform.claude.com/docs/en/api/versioning?sdk=http).

#### Returns

- `WorkspaceMember object`

  - `type: "workspace_member"`

    Object type.

    For Workspace Members, this is always `"workspace_member"`.

    default: workspace_member

  - `user_id: string`

    ID of the User.

  - `workspace_id: string`

    ID of the Workspace.

  - `workspace_role: WorkspaceRole`

    Role of the Workspace Member.

    - `"workspace_admin"`

    - `"workspace_billing"`

    - `"workspace_developer"`

    - `"workspace_restricted_developer"`

    - `"workspace_user"`

#### Example

```bash
curl https://api.anthropic.com/v1/organizations/workspaces/$WORKSPACE_ID/members/$USER_ID \
    -H 'anthropic-version: 2026-10-21' \
    -H "Authorization: Bearer $ANTHROPIC_API_KEY"
```

##### Response (200)

```json
{
  "type": "workspace_member",
  "user_id": "user_01WxYzAbCdEfGhJkMnPqRsTu",
  "workspace_id": "wrkspc_01AbCdEfGhJkLmNpQrStUvWx",
  "workspace_role": "workspace_admin"
}
```

### Update Workspace Member

**POST** `/v1/organizations/workspaces/{workspace_id}/members/{user_id}`

Change a User's role in a Workspace.

#### Path parameters

- `workspace_id: string`

  ID of the Workspace.

- `user_id: string`

  ID of the User.

#### Headers

- `"anthropic-version": optional string`

  The version of the Claude API you want to use.

  Read more about versioning and our version history [here](https://platform.claude.com/docs/en/api/versioning?sdk=http).

#### Body parameters

- `workspace_role: WorkspaceRole`

  New workspace role for the User.

  - `"workspace_admin"`

  - `"workspace_billing"`

  - `"workspace_developer"`

  - `"workspace_restricted_developer"`

  - `"workspace_user"`

#### Returns

- `WorkspaceMember object`

  - `type: "workspace_member"`

    Object type.

    For Workspace Members, this is always `"workspace_member"`.

    default: workspace_member

  - `user_id: string`

    ID of the User.

  - `workspace_id: string`

    ID of the Workspace.

  - `workspace_role: WorkspaceRole`

    Role of the Workspace Member.

    - `"workspace_admin"`

    - `"workspace_billing"`

    - `"workspace_developer"`

    - `"workspace_restricted_developer"`

    - `"workspace_user"`

#### Errors

Any method can also return the general [HTTP errors](https://platform.claude.com/docs/en/api/errors?sdk=http).

Each code below is the value of `error.details.error_code` in the response body.

- `workspace_member_limit_exceeded` (HTTP status 400)

  The workspace has reached the member limit that Anthropic set for it.

- `sandbox_egress_restricted` (HTTP status 403)

  The request came from a Claude sandbox with restricted network access, which is not allowed to make this request. Send it from outside the sandbox, or from a sandbox with unrestricted network access.

#### Example

```bash
curl https://api.anthropic.com/v1/organizations/workspaces/$WORKSPACE_ID/members/$USER_ID \
    -H 'Content-Type: application/json' \
    -H 'anthropic-version: 2026-10-21' \
    -H "Authorization: Bearer $ANTHROPIC_API_KEY" \
    -d '{
          "workspace_role": "workspace_admin"
        }'
```

##### Response (200)

```json
{
  "type": "workspace_member",
  "user_id": "user_01WxYzAbCdEfGhJkMnPqRsTu",
  "workspace_id": "wrkspc_01AbCdEfGhJkLmNpQrStUvWx",
  "workspace_role": "workspace_admin"
}
```

### Delete Workspace Member

**DELETE** `/v1/organizations/workspaces/{workspace_id}/members/{user_id}`

Remove a User from a Workspace.

#### Path parameters

- `workspace_id: string`

  ID of the Workspace.

- `user_id: string`

  ID of the User.

#### Headers

- `"anthropic-version": optional string`

  The version of the Claude API you want to use.

  Read more about versioning and our version history [here](https://platform.claude.com/docs/en/api/versioning?sdk=http).

#### Returns

- `type: "workspace_member_deleted"`

  Deleted object type.

  For Workspace Members, this is always `"workspace_member_deleted"`.

  default: workspace_member_deleted

- `user_id: string`

  ID of the User.

- `workspace_id: string`

  ID of the Workspace.

#### Errors

Any method can also return the general [HTTP errors](https://platform.claude.com/docs/en/api/errors?sdk=http).

Each code below is the value of `error.details.error_code` in the response body.

- `sandbox_egress_restricted` (HTTP status 403)

  The request came from a Claude sandbox with restricted network access, which is not allowed to make this request. Send it from outside the sandbox, or from a sandbox with unrestricted network access.

#### Example

```bash
curl https://api.anthropic.com/v1/organizations/workspaces/$WORKSPACE_ID/members/$USER_ID \
    -X DELETE \
    -H 'anthropic-version: 2026-10-21' \
    -H "Authorization: Bearer $ANTHROPIC_API_KEY"
```

##### Response (200)

```json
{
  "type": "workspace_member_deleted",
  "user_id": "user_01WxYzAbCdEfGhJkMnPqRsTu",
  "workspace_id": "wrkspc_01AbCdEfGhJkLmNpQrStUvWx"
}
```

## Workspaces › Service Accounts

### List Service Account Workspace Members

**GET** `/v1/organizations/workspaces/{workspace_id}/service_accounts`

**Requires an OAuth access token with the `org:admin` scope**, from `ant auth login --scope org:admin` or a workload identity federation rule; Admin API keys are not accepted. See [Manage WIF with the Admin API](https://platform.claude.com/docs/en/manage-claude/wif-admin-api?sdk=http).

List the service accounts that are members of a workspace.

Each entry includes the service account's `workspace_role`. Use `limit`
and the `next_page` cursor to paginate. Archived workspaces return 400;
use `GET /service_accounts/{id}/workspaces` to audit memberships of an
archived workspace. The implicit default-workspace membership is not
included in this list. Memberships of archived service accounts are
omitted from the results.
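
A minimal pagination sketch passes each `next_page` value back as `page` until it is `null`. The function name and `ORG_ADMIN_ACCESS_TOKEN` (an OAuth access token with the `org:admin` scope) are placeholders, and the `grep`/`sed` extraction assumes the cursor contains no JSON escape sequences.

```bash
# Hypothetical helper: prints every member service_account_id, one per line.
# ORG_ADMIN_ACCESS_TOKEN is a placeholder name for an org:admin OAuth token.
list_service_account_ids() {
  cursor=""
  while :; do
    # Build the query parameters; the cursor is opaque, so URL-encode it.
    set -- --data-urlencode "limit=100"
    if [ -n "$cursor" ]; then
      set -- "$@" --data-urlencode "page=$cursor"
    fi

    # -G sends the --data-urlencode values as a GET query string.
    page=$(curl -sS --fail -G \
      "https://api.anthropic.com/v1/organizations/workspaces/$WORKSPACE_ID/service_accounts" "$@" \
      -H 'anthropic-version: 2026-10-21' \
      -H "Authorization: Bearer $ORG_ADMIN_ACCESS_TOKEN") || return 1
    page=$(printf '%s' "$page" | tr -d '\n')

    printf '%s\n' "$page" | grep -o '"service_account_id"[[:space:]]*:[[:space:]]*"[^"]*"' | cut -d'"' -f4

    # A null next_page does not match the pattern, which ends the loop.
    cursor=$(printf '%s\n' "$page" | sed -n 's/.*"next_page"[[:space:]]*:[[:space:]]*"\([^"]*\)".*/\1/p')
    [ -n "$cursor" ] || break
  done
}
```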

#### Path parameters

- `workspace_id: string`

  ID of the workspace.

#### Query parameters

- `limit: optional number`

  Number of results per page.

  default: 20, minimum: 1, maximum: 100

- `page: optional string`

  Opaque cursor from a previous response's `next_page`.

#### Headers

- `"anthropic-version": optional string`

  The version of the Claude API you want to use.

  Read more about versioning and our version history [here](https://platform.claude.com/docs/en/api/versioning?sdk=http).

#### Returns

- `data: array of ServiceAccountWorkspaceMember`

  - `type: "service_account_workspace_member"`

    default: service_account_workspace_member

  - `created_by_actor_id: string or null`

    Tagged ID (`user_...`/`svac_...`) of the actor who created this membership.

  - `implicit: boolean or null`

    `true` when this is the implicit default-workspace membership that every service account has when no explicit membership exists. Implicit memberships have role `workspace_user` and cannot be removed.

  - `service_account_id: string`

    Tagged service account ID (`svac_...`).

  - `workspace_id: string`

    Tagged workspace ID (`wrkspc_...`).

  - `workspace_role: WorkspaceRole`

    Role of the service account in this workspace. Service accounts cannot hold the `workspace_billing` role.

    - `"workspace_admin"`

    - `"workspace_billing"`

    - `"workspace_developer"`

    - `"workspace_restricted_developer"`

    - `"workspace_user"`

- `next_page: string or null`

  Opaque cursor for the next page, or `null` if there are no more results.

#### Example

```bash
curl https://api.anthropic.com/v1/organizations/workspaces/$WORKSPACE_ID/service_accounts \
    -H 'anthropic-version: 2026-10-21' \
    -H "Authorization: Bearer $ANTHROPIC_API_KEY"
```

##### Response (200)

```json
{
  "data": [
    {
      "created_by_actor_id": "created_by_actor_id",
      "implicit": true,
      "service_account_id": "service_account_id",
      "type": "service_account_workspace_member",
      "workspace_id": "workspace_id",
      "workspace_role": "workspace_admin"
    }
  ],
  "next_page": "next_page"
}
```

### Create Service Account Workspace Member

**POST** `/v1/organizations/workspaces/{workspace_id}/service_accounts`

**Requires an OAuth access token with the `org:admin` scope**, from `ant auth login --scope org:admin` or a workload identity federation rule; Admin API keys are not accepted. See [Manage WIF with the Admin API](https://platform.claude.com/docs/en/manage-claude/wif-admin-api?sdk=http).

Add a service account to a workspace with the given `workspace_role`.

The role determines what the service account can do in the workspace and
which workspace-scoped permissions it can be granted when authenticating
through federation. Every service account is already an implicit
`workspace_user` member of the default workspace; adding it explicitly
assigns a chosen role. If the service account is already an explicit
member of the workspace, its `workspace_role` is replaced with the
value supplied here. Archived workspaces return 400, and requests to add
an archived service account are rejected.
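
Because the same request adds a new membership or replaces the role on an existing one, a caller does not need to check membership first. This is a sketch; the function name and `ORG_ADMIN_ACCESS_TOKEN` (an OAuth access token with the `org:admin` scope) are placeholders.

```bash
# Hypothetical helper. Usage: assign_service_account_role SERVICE_ACCOUNT_ID ROLE
# ORG_ADMIN_ACCESS_TOKEN is a placeholder name for an org:admin OAuth token.
assign_service_account_role() {
  curl -sS "https://api.anthropic.com/v1/organizations/workspaces/$WORKSPACE_ID/service_accounts" \
    -H 'Content-Type: application/json' \
    -H 'anthropic-version: 2026-10-21' \
    -H "Authorization: Bearer $ORG_ADMIN_ACCESS_TOKEN" \
    -d "{\"service_account_id\": \"$1\", \"workspace_role\": \"$2\"}"
}
```

Calling it first with `workspace_user` and then with `workspace_developer` for the same service account should leave one explicit membership with the `workspace_developer` role.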

#### Path parameters

- `workspace_id: string`

  ID of the workspace.

#### Headers

- `"anthropic-version": optional string`

  The version of the Claude API you want to use.

  Read more about versioning and our version history [here](https://platform.claude.com/docs/en/api/versioning?sdk=http).

#### Body parameters

- `service_account_id: string`

  Tagged service account ID to add.

- `workspace_role: NoBillingWorkspaceRole`

  Role to assign to the service account in this workspace.

  - `"workspace_admin"`

  - `"workspace_developer"`

  - `"workspace_restricted_developer"`

  - `"workspace_user"`

#### Returns

- `ServiceAccountWorkspaceMember object`

  - `type: "service_account_workspace_member"`

    default: service_account_workspace_member

  - `created_by_actor_id: string or null`

    Tagged ID (`user_...`/`svac_...`) of the actor who created this membership.

  - `implicit: boolean or null`

    `true` when this is the implicit default-workspace membership that every service account has when no explicit membership exists. Implicit memberships have role `workspace_user` and cannot be removed.

  - `service_account_id: string`

    Tagged service account ID (`svac_...`).

  - `workspace_id: string`

    Tagged workspace ID (`wrkspc_...`).

  - `workspace_role: WorkspaceRole`

    Role of the service account in this workspace. Service accounts cannot hold the `workspace_billing` role.

    - `"workspace_admin"`

    - `"workspace_billing"`

    - `"workspace_developer"`

    - `"workspace_restricted_developer"`

    - `"workspace_user"`

#### Errors

Any method can also return the general [HTTP errors](https://platform.claude.com/docs/en/api/errors?sdk=http).

Each code below is the value of `error.details.error_code` in the response body.

- `sandbox_egress_restricted` (HTTP status 403)

  The request came from a Claude sandbox with restricted network access, which is not allowed to make this request. Send it from outside the sandbox, or from a sandbox with unrestricted network access.

#### Example

```bash
curl https://api.anthropic.com/v1/organizations/workspaces/$WORKSPACE_ID/service_accounts \
    -H 'Content-Type: application/json' \
    -H 'anthropic-version: 2026-10-21' \
    -H "Authorization: Bearer $ANTHROPIC_API_KEY" \
    -d '{
          "service_account_id": "svac_01SDCCSbTxrXDpWc1phhtcfK",
          "workspace_role": "workspace_admin"
        }'
```

##### Response (200)

```json
{
  "created_by_actor_id": "created_by_actor_id",
  "implicit": true,
  "service_account_id": "service_account_id",
  "type": "service_account_workspace_member",
  "workspace_id": "workspace_id",
  "workspace_role": "workspace_admin"
}
```

### Get Service Account Workspace Member

**GET** `/v1/organizations/workspaces/{workspace_id}/service_accounts/{service_account_id}`

**Requires an OAuth access token with the `org:admin` scope**, from `ant auth login --scope org:admin` or a workload identity federation rule; Admin API keys are not accepted. See [Manage WIF with the Admin API](https://platform.claude.com/docs/en/manage-claude/wif-admin-api?sdk=http).

Retrieve a service account's membership in a workspace.

Returns the membership record, including the service account's
`workspace_role` in this workspace. Archived workspaces return 400. For
the default workspace, returns the implicit (`implicit: true`)
membership when no explicit membership exists; an explicitly added
membership is returned with its assigned role. An archived service
account returns 404.
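
These outcomes can be told apart by the status code and the `implicit` field. In the sketch below, the function name and `ORG_ADMIN_ACCESS_TOKEN` (an OAuth access token with the `org:admin` scope) are placeholders, and the 400 and 404 messages are hints only, since those statuses may have other causes.

```bash
# Hypothetical helper. Usage: describe_membership SERVICE_ACCOUNT_ID
# ORG_ADMIN_ACCESS_TOKEN is a placeholder name for an org:admin OAuth token.
describe_membership() {
  # -w appends the HTTP status code on its own final line.
  response=$(curl -sS -w '\n%{http_code}' \
    "https://api.anthropic.com/v1/organizations/workspaces/$WORKSPACE_ID/service_accounts/$1" \
    -H 'anthropic-version: 2026-10-21' \
    -H "Authorization: Bearer $ORG_ADMIN_ACCESS_TOKEN") || return 1
  http_status=$(printf '%s\n' "$response" | tail -n 1)

  case $http_status in
    200)
      if printf '%s\n' "$response" | grep -Eq '"implicit"[[:space:]]*:[[:space:]]*true'; then
        echo "implicit membership"
      else
        echo "explicit membership"
      fi
      ;;
    400) echo "400: the workspace may be archived" ;;
    404) echo "404: the service account may be archived" ;;
    *) echo "unexpected status $http_status" ;;
  esac
}
```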

#### Path parameters

- `workspace_id: string`

  ID of the workspace.

- `service_account_id: string`

  ID of the service account.

#### Headers

- `"anthropic-version": optional string`

  The version of the Claude API you want to use.

  Read more about versioning and our version history [here](https://platform.claude.com/docs/en/api/versioning?sdk=http).

#### Returns

- `ServiceAccountWorkspaceMember object`

  - `type: "service_account_workspace_member"`

    default: service_account_workspace_member

  - `created_by_actor_id: string or null`

    Tagged ID (`user_...`/`svac_...`) of the actor who created this membership.

  - `implicit: boolean or null`

    `true` when this is the implicit default-workspace membership that every service account has when no explicit membership exists. Implicit memberships have role `workspace_user` and cannot be removed.

  - `service_account_id: string`

    Tagged service account ID (`svac_...`).

  - `workspace_id: string`

    Tagged workspace ID (`wrkspc_...`).

  - `workspace_role: WorkspaceRole`

    Role of the service account in this workspace. Service accounts cannot hold the `workspace_billing` role.

    - `"workspace_admin"`

    - `"workspace_billing"`

    - `"workspace_developer"`

    - `"workspace_restricted_developer"`

    - `"workspace_user"`

#### Example

```bash
curl https://api.anthropic.com/v1/organizations/workspaces/$WORKSPACE_ID/service_accounts/$SERVICE_ACCOUNT_ID \
    -H 'anthropic-version: 2026-10-21' \
    -H "Authorization: Bearer $ANTHROPIC_API_KEY"
```

##### Response (200)

```json
{
  "created_by_actor_id": "created_by_actor_id",
  "implicit": true,
  "service_account_id": "service_account_id",
  "type": "service_account_workspace_member",
  "workspace_id": "workspace_id",
  "workspace_role": "workspace_admin"
}
```

### Update Service Account Workspace Member

**POST** `/v1/organizations/workspaces/{workspace_id}/service_accounts/{service_account_id}`

**Requires an OAuth access token with the `org:admin` scope**, from `ant auth login --scope org:admin` or a workload identity federation rule; Admin API keys are not accepted. See [Manage WIF with the Admin API](https://platform.claude.com/docs/en/manage-claude/wif-admin-api?sdk=http).

Change a service account's role in a workspace.

The new `workspace_role` replaces the current one. Only explicit
memberships can be updated; to set a role on the implicit
default-workspace membership, add the service account explicitly with
`POST /workspaces/{workspace_id}/service_accounts`. Archived workspaces
return 400, and requests to update an archived service account are
rejected.
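
One way to handle both cases is to read the membership first and pick the endpoint from its `implicit` field. This is a sketch; the function name and `ORG_ADMIN_ACCESS_TOKEN` (an OAuth access token with the `org:admin` scope) are placeholders.

```bash
# Hypothetical helper. Usage: set_service_account_role SERVICE_ACCOUNT_ID ROLE
# ORG_ADMIN_ACCESS_TOKEN is a placeholder name for an org:admin OAuth token.
set_service_account_role() {
  base="https://api.anthropic.com/v1/organizations/workspaces/$WORKSPACE_ID/service_accounts"

  current=$(curl -sS --fail "$base/$1" \
    -H 'anthropic-version: 2026-10-21' \
    -H "Authorization: Bearer $ORG_ADMIN_ACCESS_TOKEN") || return 1

  if printf '%s\n' "$current" | grep -Eq '"implicit"[[:space:]]*:[[:space:]]*true'; then
    # Implicit membership: add the service account explicitly.
    url=$base
    body="{\"service_account_id\": \"$1\", \"workspace_role\": \"$2\"}"
  else
    # Explicit membership: update the role in place.
    url="$base/$1"
    body="{\"workspace_role\": \"$2\"}"
  fi

  curl -sS "$url" \
    -H 'Content-Type: application/json' \
    -H 'anthropic-version: 2026-10-21' \
    -H "Authorization: Bearer $ORG_ADMIN_ACCESS_TOKEN" \
    -d "$body"
}
```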

#### Path parameters

- `workspace_id: string`

  ID of the workspace.

- `service_account_id: string`

  ID of the service account.

#### Headers

- `"anthropic-version": optional string`

  The version of the Claude API you want to use.

  Read more about versioning and our version history [here](https://platform.claude.com/docs/en/api/versioning?sdk=http).

#### Body parameters

- `workspace_role: NoBillingWorkspaceRole`

  New role for the service account in this workspace.

  - `"workspace_admin"`

  - `"workspace_developer"`

  - `"workspace_restricted_developer"`

  - `"workspace_user"`

#### Returns

- `ServiceAccountWorkspaceMember object`

  - `type: "service_account_workspace_member"`

    default: service_account_workspace_member

  - `created_by_actor_id: string or null`

    Tagged ID (`user_...`/`svac_...`) of the actor who created this membership.

  - `implicit: boolean or null`

    `true` when this is the implicit default-workspace membership that every service account has when no explicit membership exists. Implicit memberships have role `workspace_user` and cannot be removed.

  - `service_account_id: string`

    Tagged service account ID (`svac_...`).

  - `workspace_id: string`

    Tagged workspace ID (`wrkspc_...`).

  - `workspace_role: WorkspaceRole`

    Role of the service account in this workspace. Service accounts cannot hold the `workspace_billing` role.

    - `"workspace_admin"`

    - `"workspace_billing"`

    - `"workspace_developer"`

    - `"workspace_restricted_developer"`

    - `"workspace_user"`

#### Errors

Any method can also return the general [HTTP errors](https://platform.claude.com/docs/en/api/errors?sdk=http).

Each code below is the value of `error.details.error_code` in the response body.

- `sandbox_egress_restricted` (HTTP status 403)

  The request came from a Claude sandbox with restricted network access, which is not allowed to make this request. Send it from outside the sandbox, or from a sandbox with unrestricted network access.

#### Example

```bash
curl https://api.anthropic.com/v1/organizations/workspaces/$WORKSPACE_ID/service_accounts/$SERVICE_ACCOUNT_ID \
    -H 'Content-Type: application/json' \
    -H 'anthropic-version: 2026-10-21' \
    -H "Authorization: Bearer $ANTHROPIC_API_KEY" \
    -d '{
          "workspace_role": "workspace_admin"
        }'
```

##### Response (200)

```json
{
  "created_by_actor_id": "created_by_actor_id",
  "implicit": true,
  "service_account_id": "service_account_id",
  "type": "service_account_workspace_member",
  "workspace_id": "workspace_id",
  "workspace_role": "workspace_admin"
}
```

### Delete Service Account Workspace Member

**DELETE** `/v1/organizations/workspaces/{workspace_id}/service_accounts/{service_account_id}`

**Requires an OAuth access token with the `org:admin` scope**, from `ant auth login --scope org:admin` or a workload identity federation rule; Admin API keys are not accepted. See [Manage WIF with the Admin API](https://platform.claude.com/docs/en/manage-claude/wif-admin-api?sdk=http).

Remove a service account from a workspace.

Removal is idempotent (returns 200 even if the membership was already
removed). Deleting the implicit default-workspace membership returns 200
but has no effect, and the membership persists. Deleting an explicit
default-workspace membership restores the implicit `workspace_user`
membership. Archived workspaces return 400.
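
Because a 200 response does not mean the service account has lost all access, a caller can read the membership back after deleting it. In this sketch, the function name and `ORG_ADMIN_ACCESS_TOKEN` (an OAuth access token with the `org:admin` scope) are placeholders.

```bash
# Hypothetical helper. Usage: remove_service_account SERVICE_ACCOUNT_ID
# ORG_ADMIN_ACCESS_TOKEN is a placeholder name for an org:admin OAuth token.
remove_service_account() {
  url="https://api.anthropic.com/v1/organizations/workspaces/$WORKSPACE_ID/service_accounts/$1"

  curl -sS --fail -X DELETE -o /dev/null "$url" \
    -H 'anthropic-version: 2026-10-21' \
    -H "Authorization: Bearer $ORG_ADMIN_ACCESS_TOKEN" || return 1

  remaining=$(curl -s "$url" \
    -H 'anthropic-version: 2026-10-21' \
    -H "Authorization: Bearer $ORG_ADMIN_ACCESS_TOKEN")
  role=$(printf '%s' "$remaining" | tr -d '\n' |
    sed -n 's/.*"workspace_role"[[:space:]]*:[[:space:]]*"\([^"]*\)".*/\1/p')
  if [ -n "$role" ]; then
    echo "still a member as $role"
  else
    echo "no membership returned"
  fi
}
```

In the default workspace, this should report the implicit `workspace_user` role.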

#### Path parameters

- `workspace_id: string`

  ID of the workspace.

- `service_account_id: string`

  ID of the service account.

#### Headers

- `"anthropic-version": optional string`

  The version of the Claude API you want to use.

  Read more about versioning and our version history [here](https://platform.claude.com/docs/en/api/versioning?sdk=http).

#### Returns

- `type: "service_account_workspace_member_deleted"`

  default: service_account_workspace_member_deleted

- `service_account_id: string`

  Tagged service account ID (`svac_...`) named in the delete request. Removal is idempotent; see the endpoint description for the implicit-membership no-op.

- `workspace_id: string`

  Tagged workspace ID (`wrkspc_...`) named in the delete request.

#### Errors

Any method can also return the general [HTTP errors](https://platform.claude.com/docs/en/api/errors?sdk=http).

Each code below is the value of `error.details.error_code` in the response body.

- `sandbox_egress_restricted` (HTTP status 403)

  The request came from a Claude sandbox with restricted network access, which is not allowed to make this request. Send it from outside the sandbox, or from a sandbox with unrestricted network access.

#### Example

```bash
curl https://api.anthropic.com/v1/organizations/workspaces/$WORKSPACE_ID/service_accounts/$SERVICE_ACCOUNT_ID \
    -X DELETE \
    -H 'anthropic-version: 2026-10-21' \
    -H "Authorization: Bearer $ANTHROPIC_API_KEY"
```

##### Response (200)

```json
{
  "service_account_id": "service_account_id",
  "type": "service_account_workspace_member_deleted",
  "workspace_id": "workspace_id"
}
```