---
title: Workspaces
url: https://platform.claude.com/docs/en/api/organization/telemetry_destinations/workspaces
---

# Workspaces

## List Telemetry Destination Workspaces

**GET** `/v1/organizations/telemetry_destinations/{destination_id}/workspaces`

List the workspaces on a destination's workspace list, newest entry first.

The list includes archived workspaces. A destination whose `workspaces.type` is `all` doesn't have a list, so the API returns an empty page for it.

See the [OpenTelemetry export guide](https://platform.claude.com/docs/en/manage-claude/opentelemetry/api?sdk=http#choose-workspaces-for-a-destination) to learn more about choosing workspaces for a destination.

### Path parameters

- `destination_id: string`

  ID of the destination (`tdst_...`).

### Query parameters

- `limit: optional number`

  Number of entries to return per page, between 1 and 1,000. Defaults to 20.

  format: int32

- `page: optional string`

  Opaque cursor from a previous response's `next_page`. Leave it out to get the first page.

### Headers

- `"anthropic-version": optional string`

  The version of the Claude API you want to use.

  Read more about [versioning and our version history](https://platform.claude.com/docs/en/api/versioning?sdk=http).

### Returns

- `data: array of TelemetryDestinationWorkspace`

  Entries on this page, newest first.

  - `type: "telemetry_destination_workspace"`

  - `created_at: string`

    Time the workspace was added to the list.

    format: date-time

  - `telemetry_destination_id: string`

    ID of the telemetry destination (`tdst_...`).

  - `workspace_id: string`

    ID of the workspace (`wrkspc_...`).

- `next_page: string or null`

  Cursor for the next page. Null on the last page.
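
To read a whole list, pass each response's `next_page` back as `page` until it comes back null. A minimal sketch, assuming `curl` and `jq` are installed and `ANTHROPIC_API_KEY` is set; the function name `list_destination_workspaces` is hypothetical.

```bash
# Hypothetical helper: print every workspace ID on a destination's list,
# one per line, newest first. Assumes curl and jq are installed.
# Usage: list_destination_workspaces DESTINATION_ID [LIMIT]
list_destination_workspaces() {
  local destination_id="$1" limit="${2:-20}" page="" body
  local url="https://api.anthropic.com/v1/organizations/telemetry_destinations/$destination_id/workspaces"
  while :; do
    # -G sends the encoded fields as query parameters.
    # The page parameter is left out on the first request.
    body=$(curl -fsS -G "$url" \
        --data-urlencode "limit=$limit" \
        ${page:+--data-urlencode "page=$page"} \
        -H 'anthropic-version: 2026-10-21' \
        -H "Authorization: Bearer $ANTHROPIC_API_KEY") || return 1
    printf '%s' "$body" | jq -r '.data[].workspace_id'
    # A null next_page becomes an empty string, which ends the loop.
    page=$(printf '%s' "$body" | jq -r '.next_page // empty')
    [ -n "$page" ] || break
  done
}
```

The cursor is opaque, so the sketch URL-encodes it and never inspects it. Since a list holds at most 1,000 workspaces, `list_destination_workspaces "$DESTINATION_ID" 1000` should usually finish in one request.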

### Example

```bash
curl https://api.anthropic.com/v1/organizations/telemetry_destinations/$DESTINATION_ID/workspaces \
    -H 'anthropic-version: 2026-10-21' \
    -H "Authorization: Bearer $ANTHROPIC_API_KEY"
```

#### Response (200)

```json
{
  "data": [
    {
      "created_at": "2019-12-27T18:11:19.117Z",
      "telemetry_destination_id": "telemetry_destination_id",
      "type": "telemetry_destination_workspace",
      "workspace_id": "workspace_id"
    }
  ],
  "next_page": "next_page"
}
```

### Example (Claude Platform on AWS)

```bash
curl https://aws-external-anthropic.$AWS_REGION.api.aws/v1/organizations/telemetry_destinations/$DESTINATION_ID/workspaces \
    -H 'anthropic-version: 2026-10-21' \
    --aws-sigv4 "aws:amz:$AWS_REGION:aws-external-anthropic" \
    --user "$AWS_ACCESS_KEY_ID:$AWS_SECRET_ACCESS_KEY" \
    -H "x-amz-security-token: $AWS_SESSION_TOKEN" \
    -H "anthropic-workspace-id: $ANTHROPIC_AWS_WORKSPACE_ID"
```

### Example (Google Cloud, Anthropic managed)

```bash
curl https://claude.googleapis.com/v1/projects/$ANTHROPIC_GOOGLE_CLOUD_PROJECT/locations/global/claudeOrganization/invoke/v1/organizations/telemetry_destinations/$DESTINATION_ID/workspaces \
    -H 'anthropic-version: 2026-10-21' \
    -H "Authorization: Bearer $(gcloud auth application-default print-access-token)"
```

## Add a Telemetry Destination Workspace

**POST** `/v1/organizations/telemetry_destinations/{destination_id}/workspaces/{workspace_id}`

Add one workspace to a destination's workspace list.

When the destination's `workspaces.type` is `include`, the workspace's spans start going to the destination. When it is `exclude`, they stop. A list holds at most 1,000 workspaces.
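
Because adding and removing have opposite effects under the two list types, a script that wants to start or stop export for a workspace has to pick the HTTP method from the type. A minimal sketch of that mapping; the function name `method_for` and the `start` and `stop` arguments are hypothetical.

```bash
# Hypothetical helper: print the HTTP method that gives the wanted effect.
# Usage: method_for WORKSPACES_TYPE start|stop
method_for() {
  case "$1:$2" in
    # Adding starts export under include and stops it under exclude.
    include:start | exclude:stop) echo POST ;;
    # Removing does the reverse.
    include:stop | exclude:start) echo DELETE ;;
    # Anything else, including type "all", has no list operation.
    *) echo "no list operation for type '$1' and goal '$2'" >&2; return 1 ;;
  esac
}
```

For example, `method_for exclude start` prints `DELETE`: taking a workspace off an exclude list starts its export.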

Adding a workspace that is already on the list changes nothing and returns the existing entry. You can't add an archived workspace that isn't already on the list. A destination whose `workspaces.type` is `all` doesn't have a list, so the API returns 400. To change which workspaces such a destination covers, update its `workspaces` field.

See the [OpenTelemetry export guide](https://platform.claude.com/docs/en/manage-claude/opentelemetry/api?sdk=http#choose-workspaces-for-a-destination) to learn more about choosing workspaces for a destination.
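
Each request adds one workspace, and repeating an add changes nothing, so a loop over several workspaces can be rerun after a partial failure. A minimal sketch, assuming `curl` is installed, `ANTHROPIC_API_KEY` is set, and any status other than 200 counts as a failure; the function name `add_workspaces` is hypothetical.

```bash
# Hypothetical helper: add each workspace to the destination's list.
# Usage: add_workspaces DESTINATION_ID WORKSPACE_ID...
add_workspaces() {
  local destination_id="$1" workspace_id code failed=0
  shift
  for workspace_id in "$@"; do
    # Discard the body and capture only the HTTP status code.
    code=$(curl -sS -o /dev/null -w '%{http_code}' \
        "https://api.anthropic.com/v1/organizations/telemetry_destinations/$destination_id/workspaces/$workspace_id" \
        -X POST \
        -H 'Content-Length: 0' \
        -H 'anthropic-version: 2026-10-21' \
        -H "Authorization: Bearer $ANTHROPIC_API_KEY") || code=000
    if [ "$code" = 200 ]; then
      echo "$workspace_id is on the list"
    else
      # Assumption: every non-200 status is a failure worth reporting.
      echo "$workspace_id failed with status $code" >&2
      failed=1
    fi
  done
  return "$failed"
}
```

The loop keeps going after an error, so one workspace that can't be added (an archived one, for example) doesn't block the rest.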

### Path parameters

- `destination_id: string`

  ID of the destination (`tdst_...`).

- `workspace_id: string`

  ID of the workspace to add (`wrkspc_...`).

### Headers

- `"anthropic-version": optional string`

  The version of the Claude API you want to use.

  Read more about [versioning and our version history](https://platform.claude.com/docs/en/api/versioning?sdk=http).

### Returns

- `TelemetryDestinationWorkspace object`

  A workspace on a telemetry destination's workspace list.

  Under `include`, the destination covers this workspace. Under `exclude`, the destination covers every workspace except the ones on its list, so it doesn't cover this one. The entry doesn't have an `id`; its `telemetry_destination_id` and `workspace_id` together identify it.

  - `type: "telemetry_destination_workspace"`

  - `created_at: string`

    Time the workspace was added to the list.

    format: date-time

  - `telemetry_destination_id: string`

    ID of the telemetry destination (`tdst_...`).

  - `workspace_id: string`

    ID of the workspace (`wrkspc_...`).
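
Since an entry has no `id`, a client that stores entries needs a key built from both ID fields. A minimal sketch, assuming `jq` is installed and that the IDs never contain `/`; the function name `entry_key` and the key format are hypothetical.

```bash
# Hypothetical helper: read an entry as JSON on stdin and print a
# composite key. Assumes jq is installed and neither ID contains "/".
entry_key() {
  jq -r '"\(.telemetry_destination_id)/\(.workspace_id)"'
}
```

Pipe the response body of an add request into `entry_key`. Adding the same workspace twice yields the same key, because the second request returns the existing entry.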

### Example

```bash
curl https://api.anthropic.com/v1/organizations/telemetry_destinations/$DESTINATION_ID/workspaces/$WORKSPACE_ID \
    -X POST \
    -H 'Content-Length: 0' \
    -H 'anthropic-version: 2026-10-21' \
    -H "Authorization: Bearer $ANTHROPIC_API_KEY"
```

#### Response (200)

```json
{
  "created_at": "2019-12-27T18:11:19.117Z",
  "telemetry_destination_id": "telemetry_destination_id",
  "type": "telemetry_destination_workspace",
  "workspace_id": "workspace_id"
}
```

### Example (Claude Platform on AWS)

```bash
curl https://aws-external-anthropic.$AWS_REGION.api.aws/v1/organizations/telemetry_destinations/$DESTINATION_ID/workspaces/$WORKSPACE_ID \
    -X POST \
    -H 'anthropic-version: 2026-10-21' \
    --aws-sigv4 "aws:amz:$AWS_REGION:aws-external-anthropic" \
    --user "$AWS_ACCESS_KEY_ID:$AWS_SECRET_ACCESS_KEY" \
    -H "x-amz-security-token: $AWS_SESSION_TOKEN" \
    -H "anthropic-workspace-id: $ANTHROPIC_AWS_WORKSPACE_ID"
```

### Example (Google Cloud, Anthropic managed)

```bash
curl https://claude.googleapis.com/v1/projects/$ANTHROPIC_GOOGLE_CLOUD_PROJECT/locations/global/claudeOrganization/invoke/v1/organizations/telemetry_destinations/$DESTINATION_ID/workspaces/$WORKSPACE_ID \
    -X POST \
    -H 'Content-Length: 0' \
    -H 'anthropic-version: 2026-10-21' \
    -H "Authorization: Bearer $(gcloud auth application-default print-access-token)"
```

## Remove a Telemetry Destination Workspace

**DELETE** `/v1/organizations/telemetry_destinations/{destination_id}/workspaces/{workspace_id}`

Remove one workspace from a destination's workspace list.

When the destination's `workspaces.type` is `include`, the workspace's spans stop going to the destination. When it is `exclude`, they start. You can also remove an archived workspace.

The API returns 404 when the workspace isn't on the list. A destination whose `workspaces.type` is `all` doesn't have a list, so the API returns 400.

See the [OpenTelemetry export guide](https://platform.claude.com/docs/en/manage-claude/opentelemetry/api?sdk=http#choose-workspaces-for-a-destination) to learn more about choosing workspaces for a destination.
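
Unlike a repeated add, a repeated remove returns 404. A script that only needs the workspace to be off the list can treat that status as success. A minimal sketch, assuming `curl` is installed, `ANTHROPIC_API_KEY` is set, and the destination ID is valid (a wrong ID might also produce a 404); the function name `ensure_removed` is hypothetical.

```bash
# Hypothetical helper: succeed if the workspace ends up off the list.
# Usage: ensure_removed DESTINATION_ID WORKSPACE_ID
ensure_removed() {
  local code
  # Discard the body and capture only the HTTP status code.
  code=$(curl -sS -o /dev/null -w '%{http_code}' \
      "https://api.anthropic.com/v1/organizations/telemetry_destinations/$1/workspaces/$2" \
      -X DELETE \
      -H 'anthropic-version: 2026-10-21' \
      -H "Authorization: Bearer $ANTHROPIC_API_KEY") || return 1
  case "$code" in
    200) echo "removed" ;;
    # Assumption: the destination exists, so 404 means "not on the list".
    404) echo "already absent" ;;
    # Includes the 400 returned for a destination of type "all".
    *) echo "remove failed with status $code" >&2; return 1 ;;
  esac
}
```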

### Path parameters

- `destination_id: string`

  ID of the destination (`tdst_...`).

- `workspace_id: string`

  ID of the workspace to remove (`wrkspc_...`).

### Headers

- `"anthropic-version": optional string`

  The version of the Claude API you want to use.

  Read more about [versioning and our version history](https://platform.claude.com/docs/en/api/versioning?sdk=http).

### Returns

- `DeletedTelemetryDestinationWorkspace object`

  Confirmation that a workspace was removed from a destination's list.

  - `type: "telemetry_destination_workspace_deleted"`

  - `telemetry_destination_id: string`

    ID of the telemetry destination (`tdst_...`).

  - `workspace_id: string`

    ID of the workspace that was removed (`wrkspc_...`).

### Example

```bash
curl https://api.anthropic.com/v1/organizations/telemetry_destinations/$DESTINATION_ID/workspaces/$WORKSPACE_ID \
    -X DELETE \
    -H 'anthropic-version: 2026-10-21' \
    -H "Authorization: Bearer $ANTHROPIC_API_KEY"
```

#### Response (200)

```json
{
  "telemetry_destination_id": "telemetry_destination_id",
  "type": "telemetry_destination_workspace_deleted",
  "workspace_id": "workspace_id"
}
```

### Example (Claude Platform on AWS)

```bash
curl https://aws-external-anthropic.$AWS_REGION.api.aws/v1/organizations/telemetry_destinations/$DESTINATION_ID/workspaces/$WORKSPACE_ID \
    -X DELETE \
    -H 'anthropic-version: 2026-10-21' \
    --aws-sigv4 "aws:amz:$AWS_REGION:aws-external-anthropic" \
    --user "$AWS_ACCESS_KEY_ID:$AWS_SECRET_ACCESS_KEY" \
    -H "x-amz-security-token: $AWS_SESSION_TOKEN" \
    -H "anthropic-workspace-id: $ANTHROPIC_AWS_WORKSPACE_ID"
```

### Example (Google Cloud, Anthropic managed)

```bash
curl https://claude.googleapis.com/v1/projects/$ANTHROPIC_GOOGLE_CLOUD_PROJECT/locations/global/claudeOrganization/invoke/v1/organizations/telemetry_destinations/$DESTINATION_ID/workspaces/$WORKSPACE_ID \
    -X DELETE \
    -H 'anthropic-version: 2026-10-21' \
    -H "Authorization: Bearer $(gcloud auth application-default print-access-token)"
```

## Domain types

### Deleted Telemetry Destination Workspace

- `DeletedTelemetryDestinationWorkspace object`

  Confirmation that a workspace was removed from a destination's list.

  - `type: "telemetry_destination_workspace_deleted"`

  - `telemetry_destination_id: string`

    ID of the telemetry destination (`tdst_...`).

  - `workspace_id: string`

    ID of the workspace that was removed (`wrkspc_...`).

### Telemetry Destination Workspace

- `TelemetryDestinationWorkspace object`

  A workspace on a telemetry destination's workspace list.

  Under `include`, the destination covers this workspace. Under `exclude`, the destination covers every workspace except the ones on its list, so it doesn't cover this one. The entry doesn't have an `id`; its `telemetry_destination_id` and `workspace_id` together identify it.

  - `type: "telemetry_destination_workspace"`

  - `created_at: string`

    Time the workspace was added to the list.

    format: date-time

  - `telemetry_destination_id: string`

    ID of the telemetry destination (`tdst_...`).

  - `workspace_id: string`

    ID of the workspace (`wrkspc_...`).
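
An entry alone doesn't say whether a workspace is covered; that depends on the destination's `workspaces.type`. A minimal sketch of the rule, assuming `all` covers every workspace and that you already have the listed IDs; the function name `is_covered` is hypothetical.

```bash
# Hypothetical helper: exit 0 if the destination covers the workspace,
# 1 if it doesn't, and 2 for an unknown type.
# Usage: is_covered WORKSPACES_TYPE WORKSPACE_ID [LISTED_ID...]
is_covered() {
  local list_type="$1" workspace_id="$2" id listed=false
  shift 2
  # Check whether the workspace appears among the listed IDs.
  for id in "$@"; do
    if [ "$id" = "$workspace_id" ]; then listed=true; fi
  done
  case "$list_type" in
    all) return 0 ;;                    # assumption: covers every workspace
    include) [ "$listed" = true ] ;;    # covered only when listed
    exclude) [ "$listed" = false ] ;;   # covered only when not listed
    *) return 2 ;;
  esac
}
```

For example, with the placeholder IDs `wrkspc_a` and `wrkspc_b`, `is_covered exclude wrkspc_a wrkspc_b` succeeds because `wrkspc_a` isn't on the exclude list.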